# Anthropic's marketplaces
Source: https://code.claude.com/docs/en/plugins/anthropic-marketplaces

Get Anthropic's official plugin marketplace for Claude Code, browse its plugins, and move off the deprecated marketplaces.

Anthropic's official plugin marketplace for Claude Code is a catalog of plugins in the [`anthropics/claude-plugins-official`](https://github.com/anthropics/claude-plugins-official) GitHub repository. When you install a plugin from it in a Claude Code session, you type the marketplace's name after `@`, as in `/plugin install commit-commands@claude-plugins-official`.

> [!NOTE]
>
> These cases are covered on other pages:
>
> * **How to install a plugin**: see [Install plugins](/docs/en/plugins/install)
> * **A failed install**: see [Troubleshoot plugins](/docs/en/plugins/troubleshooting)

Go to the part of the page you need:

* To keep using a plugin from the community marketplace, see [Deprecated `claude-community` marketplace](#add-the-community-marketplace).
* To find a plugin in the official marketplace, see [Find plugins in the official marketplace](#find-plugins-in-the-official-marketplace).

## Anthropic's marketplaces

A marketplace is a catalog of plugins that a repository defines in its `.claude-plugin/marketplace.json` file. Besides the official `claude-plugins-official` marketplace, Anthropic publishes topic-specific marketplaces, such as `anthropics/skills` and `anthropics/knowledge-work-plugins`. To add one, run `/plugin marketplace add <owner>/<repo>` in a Claude Code session.

Claude Code adds the official marketplace the first time you start an interactive terminal session, unless a [managed policy](/docs/en/plugins/org#allow-the-official-marketplace-and-your-own) or the `CLAUDE_CODE_DISABLE_OFFICIAL_MARKETPLACE_AUTOINSTALL` environment variable blocks it. If the official marketplace is missing, see [Marketplace `claude-plugins-official` not found](/docs/en/plugins/troubleshooting#marketplace-claude-plugins-official-not-found).
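
As a minimal sketch, you might set the variable to `1` in your shell before that first interactive session.

```shell
# Export the variable so that a `claude` process started from this shell inherits it.
# The value 1 turns the automatic install off.
export CLAUDE_CODE_DISABLE_OFFICIAL_MARKETPLACE_AUTOINSTALL=1
```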

### Deprecated `claude-community` marketplace

The community marketplace, `claude-community` in [`anthropics/claude-plugins-community`](https://github.com/anthropics/claude-plugins-community), is deprecated, and plugins you installed from it may stop loading.

If you [sign in to Claude Code with a claude.ai account](/docs/en/plugins/loading#sign-in-requirements-for-terminal-sync), switch to the plugin's copy on claude.ai to keep using it:

1. Add the plugin to your account at [claude.ai/plugins](https://claude.ai/plugins), then start Claude Code again. Claude Code [downloads the plugin in the background](/docs/en/plugins/loading#sync-timing-in-terminal-sessions).
2. To confirm the download, run `claude plugin list` in your shell and look for `<plugin>@synced` under `Synced from claude.ai`. The synced copy can show as not loaded until you disable the community copy.
3. In your shell, run `claude plugin disable <plugin>@claude-community` so that your next session [loads the claude.ai copy](/docs/en/plugins/loading#name-conflicts). For a plugin installed at project scope, run the command in the project directory with `--scope local` to disable the plugin for you alone.
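
Steps 2 and 3 can be combined so that the community copy is disabled only after the synced copy has arrived. This is a sketch: `switch_to_synced_copy` is a hypothetical helper, and it assumes that `claude plugin list` prints `<plugin>@synced` as plain text and that plugin names contain only letters, digits, hyphens, and underscores.

```shell
# Hypothetical helper: disable the community copy only if the synced copy is listed.
# Usage: switch_to_synced_copy <plugin> [--scope local]
switch_to_synced_copy() {
  plugin="$1"
  shift

  listing=$(claude plugin list) || return 1

  # Step 2. Assumption: the listing contains "<plugin>@synced" as plain text.
  # The leading group stops "lint" from matching a longer name such as "my-lint".
  if ! printf '%s\n' "$listing" | grep -Eq "(^|[^[:alnum:]_-])${plugin}@synced"; then
    echo "${plugin}@synced is not listed; the community copy stays enabled" >&2
    return 1
  fi

  # Step 3. Remaining arguments, such as --scope local, are passed through.
  claude plugin disable "${plugin}@claude-community" "$@"
}
```

Checking first avoids disabling the only copy of the plugin you have. For a plugin installed at project scope, you would run `switch_to_synced_copy <plugin> --scope local` in the project.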

If you sign in another way, or the plugin isn't on claude.ai or doesn't sync, look for it in the [official marketplace](#find-plugins-in-the-official-marketplace) or [its author's marketplace](#third-party-marketplaces). After you install it, disable the community copy with the command in step 3.

### Deprecated `claude-code-plugins` marketplace

> [!WARNING]
>
> The `claude-code-plugins` marketplace in `anthropics/claude-code` is deprecated. To add a plugin, run `claude plugin install <plugin>@claude-plugins-official` in your shell, and skip any tutorial step that runs `/plugin marketplace add anthropics/claude-code`.

Unless you have one of the two plugins below, you can leave your `claude-code-plugins` plugins and the marketplace as they are. They update from the `claude-plugins-official` repository.

* **`ralph-wiggum`**: this plugin is now `ralph-loop`, and its commands start with `/ralph-loop:`. If those commands aren't available, run `claude plugin install ralph-loop@claude-plugins-official` in your shell.
* **`claude-opus-4-5-migration`**: this plugin is retired, so remove it by running `claude plugin uninstall claude-opus-4-5-migration@claude-code-plugins` in your shell.

If any other plugin stopped working, see [Plugin installed but not working](/docs/en/plugins/troubleshooting#plugin-installed-but-not-working).

## Find plugins in the official marketplace

By default, Claude Code adds the official marketplace, `claude-plugins-official`, for you. Most of its plugins come from partners and other authors rather than from Anthropic; for example, tool vendors publish plugins that connect Claude Code to their services. Anthropic maintains a smaller set of its own, such as `commit-commands`, `code-review`, `feature-dev`, and the [language server plugins](/docs/en/plugins/code-intelligence). The catalog changes often, so this page doesn't list it.

To see the current catalog, search the **Discover** tab of `/plugin` in a Claude Code session, or browse [Claude Marketplace](https://claude.com/marketplace/plugins) on the web.

## Browse and install from Anthropic's marketplaces

You can search Anthropic's marketplaces for a plugin in Claude Code, on the web, or on GitHub:

* **In Claude Code, by browsing**: run `/plugin` in an interactive session. Its **Discover** tab lists the plugins from your marketplaces.
* **In Claude Code, by name**: run `/plugin install <name>` in a session to look the name up in your marketplaces. If the plugin is in one of them, [its details open](/docs/en/plugins/install#install-a-plugin) in the `/plugin` panel. If it isn't, you see `Plugin "<name>" not found in any marketplace`.
* **On the web**: search the full catalog on [Claude Marketplace](https://claude.com/marketplace/plugins), which shows install counts and marks some plugins **Anthropic verified**.
* **On GitHub**: open `.claude-plugin/marketplace.json` in the marketplace's repository, such as [`anthropics/claude-plugins-official`](https://github.com/anthropics/claude-plugins-official). That file is the catalog itself.
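
Because the catalog is a single JSON file, the GitHub route can also be scripted. This sketch assumes that `curl` and `jq` are installed, that the raw file is reachable at the `raw.githubusercontent.com` URL shown, and that the file has a `plugins` array whose entries have a `name` field. Both function names are hypothetical.

```shell
# Hypothetical helper: print a marketplace's catalog file, given <owner>/<repo>.
# Assumption: this raw URL serves the file from the repository's default branch.
fetch_catalog() {
  curl -fsSL "https://raw.githubusercontent.com/$1/HEAD/.claude-plugin/marketplace.json"
}

# Hypothetical helper: read a catalog on stdin and print plugin names containing $1.
# Assumption: the catalog has a "plugins" array of objects with a "name" field.
search_catalog() {
  jq -r --arg term "$1" '.plugins[].name | select(contains($term))'
}
```

For example, `fetch_catalog anthropics/claude-plugins-official | search_catalog review` would print the names that contain `review`. The match is case-sensitive and looks at names only.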

Anthropic's directory, the plugin catalog on claude.ai, is separate from these marketplaces. A plugin you add from the directory reaches Claude Code through [account sync](/docs/en/plugins/loading#synced-plugins). To list your own plugin there, see [Submit to Anthropic's directory](/docs/en/plugins/publish#submit-to-anthropics-directory).

To install from the desktop app or from a script, or to see what a cloud session loads, see [Install plugins](/docs/en/plugins/install).

## Third-party marketplaces

Many popular plugins aren't in any Anthropic marketplace. They're in their authors' own marketplaces, each usually a GitHub repository with a `.claude-plugin/marketplace.json` file at its root.

Anthropic doesn't review third-party marketplaces, so read [Plugin security and trust](/docs/en/plugins/security) before you add one.

To use a third-party marketplace, add its repository in a Claude Code session with `/plugin marketplace add <owner>/<repo>`, then install with `/plugin install <plugin>@<marketplace-name>`. The marketplace name is the `name` field of that `marketplace.json`, and Claude Code prints it once it has added the marketplace.
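
The two commands identify the marketplace differently: the first takes the repository path, and the second takes the `name` field, which might not match the repository's name. This sketch reads that field and prints both commands for you to type in a session. It assumes `jq` is installed, and `print_plugin_commands` is a hypothetical helper.

```shell
# Hypothetical helper: read a marketplace.json on stdin and print the two
# session commands. Assumption: jq is installed.
# Usage: print_plugin_commands <owner>/<repo> <plugin> < marketplace.json
print_plugin_commands() {
  repo="$1"
  plugin="$2"

  # -r prints the raw string; -e fails when "name" is missing or null.
  marketplace=$(jq -er '.name') || return 1

  printf '/plugin marketplace add %s\n' "$repo"
  printf '/plugin install %s@%s\n' "$plugin" "$marketplace"
}
```

For a hypothetical repository `example-org/example-repo` whose catalog sets `"name": "example-tools"`, the install command for a hypothetical plugin `demo` would be `/plugin install demo@example-tools`.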

For other ways to add a marketplace, see [Add a marketplace](/docs/en/plugins/install#add-a-marketplace).

## Next steps

* [Install and manage plugins](/docs/en/plugins/install): install a plugin from one of these marketplaces and choose a scope
* [Plugin security and trust](/docs/en/plugins/security): what a plugin can do on your machine and how to review one before you install it
* [Code intelligence plugins](/docs/en/plugins/code-intelligence): install one of the official marketplace's language server plugins
* [Create a marketplace](/docs/en/plugins/create-marketplace): run your own marketplace alongside Anthropic's