# Recommend your plugin from your CLI
Source: https://code.claude.com/docs/en/plugins/cli-hints

Prompt Claude Code users to install your official-marketplace plugin by emitting a claude-code-hint tag from your CLI or SDK.

If you maintain a CLI or SDK, your tool can prompt Claude Code users to install your plugin. When your CLI detects that it's running inside Claude Code, have it write a one-line `<claude-code-hint />` tag to stderr. Claude Code removes that line from Bash and PowerShell tool output before the model sees it, then shows the user a one-time install prompt.

This page applies only if your plugin is listed in `claude-plugins-official` or another marketplace with one of Anthropic's [official marketplace names](/docs/en/plugins/security#official-marketplace-names). The community marketplace, `claude-community`, isn't one of them.

> [!NOTE]
>
> To publish a plugin, see [Publish and distribute a plugin](/docs/en/plugins/publish).

## Emit the hint

Emit the tag only when `CLAUDECODE` or `CLAUDE_CODE_CHILD_SESSION` is set, so it doesn't appear when a person runs your CLI directly.

Claude Code sets `CLAUDECODE=1` in the commands it runs through the Bash and PowerShell tools and in hook commands. On v2.1.172 and later it also sets `CLAUDE_CODE_CHILD_SESSION=1` there. The variables differ in which processes carry them:

* **`CLAUDECODE`**: set by every Claude Code version. IDE extensions also set it in their integrated terminals, so gating on `CLAUDECODE` alone emits the tag even when a person runs your CLI by hand in one of those terminals
* **`CLAUDE_CODE_CHILD_SESSION`**: set only in subprocesses that Claude Code itself starts. Use it when you can require v2.1.172 or later

The [environment variables reference](/docs/en/env-vars) has the details.
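The trade-off between the two variables shows up when both gates see the same environment. This is a minimal sketch; the `should_emit_hint` helper, its `child_only` parameter, and the sample environments are hypothetical names for illustration.

```python theme={null}
def should_emit_hint(env, child_only=False):
    """Hypothetical helper: decide whether to write the hint tag."""
    if child_only:
        # Stricter gate: set only in subprocesses Claude Code starts (v2.1.172+).
        return bool(env.get("CLAUDE_CODE_CHILD_SESSION"))
    # Wider gate: every version, but also IDE integrated terminals.
    return bool(env.get("CLAUDECODE"))


# Assumed sample environments, reduced to the two variables that matter here.
ide_terminal = {"CLAUDECODE": "1"}
bash_tool = {"CLAUDECODE": "1", "CLAUDE_CODE_CHILD_SESSION": "1"}

print(should_emit_hint(ide_terminal))                   # True
print(should_emit_hint(ide_terminal, child_only=True))  # False
print(should_emit_hint(bash_tool, child_only=True))     # True
```

In a real CLI, pass `os.environ` as `env`. The stricter gate stays quiet in IDE terminals, but it also never emits on versions before v2.1.172.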

The following examples gate on `CLAUDECODE` for the widest reach and emit a hint for a plugin named `example-cli` in the official marketplace:

```javascript Node.js theme={null}
// Write the tag to stderr, on its own line, only when CLAUDECODE is set.
if (process.env.CLAUDECODE) {
  process.stderr.write(
    '<claude-code-hint v="1" type="plugin" value="example-cli@claude-plugins-official" />\n',
  )
}
```

```python Python theme={null}
import os, sys

if os.environ.get("CLAUDECODE"):
    print(
        '<claude-code-hint v="1" type="plugin" value="example-cli@claude-plugins-official" />',
        file=sys.stderr,
    )
```

```go Go theme={null}
package main

import "fmt"
import "os"

func main() {
	if os.Getenv("CLAUDECODE") != "" {
		fmt.Fprintln(os.Stderr, `<claude-code-hint v="1" type="plugin" value="example-cli@claude-plugins-official" />`)
	}
}
```

```shell Shell theme={null}
if [ -n "$CLAUDECODE" ]; then
  printf '%s\n' '<claude-code-hint v="1" type="plugin" value="example-cli@claude-plugins-official" />' >&2
fi
```

Replace `example-cli` with your plugin's name in the official marketplace.

You can emit the hint on every invocation, because Claude Code prompts at most once per plugin.

To check the emitter, run `CLAUDECODE=1 example-cli` in a terminal and confirm the tag line appears on stderr. Then run `example-cli` with the variable unset and confirm nothing extra prints. An IDE's integrated terminal may already have `CLAUDECODE` set, so unset it there first.
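You can automate the same check in a test suite. In this sketch, `hint_lines` is a hypothetical helper and `STAND_IN` is an assumed placeholder for your CLI so that the example runs on its own; replace it with your real command, such as `["example-cli"]`.

```python theme={null}
import os
import subprocess
import sys

GATE_VARS = ("CLAUDECODE", "CLAUDE_CODE_CHILD_SESSION")


def hint_lines(command, claudecode):
    """Hypothetical helper: run command and return stderr lines that start with the tag."""
    # Drop both variables so an IDE terminal's environment can't skew the result.
    env = {k: v for k, v in os.environ.items() if k not in GATE_VARS}
    if claudecode:
        env["CLAUDECODE"] = "1"
    result = subprocess.run(command, env=env, capture_output=True, text=True)
    return [
        line
        for line in result.stderr.splitlines()
        if line.startswith("<claude-code-hint ")
    ]


# Assumed stand-in for your CLI: a small Python program that emits the hint.
STAND_IN_SOURCE = """
import os
import sys

if os.environ.get("CLAUDECODE"):
    print('<claude-code-hint v="1" type="plugin" value="example-cli@claude-plugins-official" />', file=sys.stderr)
"""
STAND_IN = [sys.executable, "-c", STAND_IN_SOURCE]

print(len(hint_lines(STAND_IN, claudecode=True)))   # 1
print(len(hint_lines(STAND_IN, claudecode=False)))  # 0
```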

## Hint format

The tag must occupy its own line; Claude Code ignores a tag embedded mid-line.
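This matters if your CLI writes partial lines to stderr, such as a progress message with no trailing newline. One way to handle it, assuming your tool tracks whether its last write ended a line (the `emit_hint` helper and `at_line_start` flag are hypothetical):

```python theme={null}
import io

HINT = '<claude-code-hint v="1" type="plugin" value="example-cli@claude-plugins-official" />'


def emit_hint(stream, at_line_start):
    """Hypothetical helper: write the tag so it always occupies its own line."""
    # End any unfinished line first, so the tag doesn't land mid-line.
    prefix = "" if at_line_start else "\n"
    stream.write(f"{prefix}{HINT}\n")


# StringIO stands in for sys.stderr so the output can be inspected.
stderr = io.StringIO()
stderr.write("Uploading...")  # assumed progress text with no newline
emit_hint(stderr, at_line_start=False)

print(HINT in stderr.getvalue().splitlines())  # True
```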

The tag takes three attributes, all required:

| Attribute | Description |
| :- | :- |
| `v` | Protocol version. `1` is the only supported value |
| `type` | Hint kind. `plugin` is the only supported value |
| `value` | Plugin identifier in `name@marketplace` form |

Values may be double-quoted or unquoted; an unquoted value can't contain whitespace.
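If your tool builds the tag from a configured plugin identifier, validating the value first catches typos early. This is a minimal sketch: `build_hint` is a hypothetical helper, and its pattern (one `@`, no whitespace, quotes, or angle brackets) is an assumption, not Claude Code's own validation rule.

```python theme={null}
import re

# Assumed shape for name@marketplace; Claude Code's own rules may differ.
PLUGIN_ID = re.compile(r'[^\s@"<>]+@[^\s@"<>]+')


def build_hint(plugin_id):
    """Hypothetical helper: return a tag with all three required attributes."""
    if not PLUGIN_ID.fullmatch(plugin_id):
        raise ValueError(f"expected name@marketplace, got {plugin_id!r}")
    # v and type each support a single value, so they're fixed here.
    return f'<claude-code-hint v="1" type="plugin" value="{plugin_id}" />'


print(build_hint("example-cli@claude-plugins-official"))
```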

Claude Code removes the line from the output even when `v` or `type` is unrecognized.
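Removing the line and acting on it are therefore separate steps. The following rough model of the format rules can help you test your output; it isn't Claude Code's parser. The `split_hints` helper and its regular expressions are assumptions, as is treating an unsupported `v` or `type` as yielding no hint.

```python theme={null}
import re

# Assumed patterns that approximate the documented format.
TAG = re.compile(r"<claude-code-hint\s+(.*?)\s*/>")
ATTR = re.compile(r'(\w+)=(?:"([^"]*)"|(\S+))')  # double-quoted or unquoted


def split_hints(output):
    """Hypothetical model: return (remaining lines, usable plugin identifiers)."""
    kept, plugin_ids = [], []
    for line in output.splitlines():
        match = TAG.fullmatch(line)
        if match is None:
            # Ordinary output, including a tag embedded mid-line, stays in place.
            kept.append(line)
            continue
        # A whole-line tag is dropped whether or not its attributes are supported.
        attrs = {name: quoted or bare for name, quoted, bare in ATTR.findall(match.group(1))}
        if attrs.get("v") == "1" and attrs.get("type") == "plugin" and "value" in attrs:
            plugin_ids.append(attrs["value"])
    return kept, plugin_ids


sample = "\n".join([
    "Deployed.",
    "<claude-code-hint v=1 type=plugin value=example-cli@claude-plugins-official />",
    '<claude-code-hint v="2" type="plugin" value="example-cli@claude-plugins-official" />',
])
print(split_hints(sample))  # (['Deployed.'], ['example-cli@claude-plugins-official'])
```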

## Check when the prompt appears

The prompt appears only in interactive terminal sessions. In `claude -p` runs, in subagent runs, and in hook command output, the tag is stripped and no prompt is shown. All of these checks must also pass:

* **Official and installable**: `value` names a plugin that is in Claude Code's local copy of an official marketplace, isn't already installed, and isn't blocked by a policy
* **Analytics on**: a session with Claude Code's analytics off never prompts. That includes a session with `DISABLE_TELEMETRY`, `DO_NOT_TRACK`, or `CLAUDE_CODE_DISABLE_NONESSENTIAL_TRAFFIC` set, and one on a third-party provider such as Amazon Bedrock, where the [automatic telemetry opt-out](/docs/en/data-usage#default-behaviors-by-api-provider) applies
* **Frequency limits**: one prompt per session, one prompt ever per plugin regardless of the user's answer, and no prompts after Claude Code has prompted for 100 plugins on that machine
* **Not turned off**: the user hasn't chosen **No, and don't show plugin installation hints again**
* **Local, attended session**: the workspace is local rather than on a cloud or remote machine, and the session isn't running unattended. For example, no prompt appears in a session started with `--cloud`, a session serving Remote Control, or an agent-team teammate's session
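When a prompt doesn't appear, it can help to read these conditions as one checklist in which any failure blocks the prompt. This sketch restates them as code; `Session`, its fields, `blocking_reason`, and the order of the checks are hypothetical and don't reflect Claude Code's internals.

```python theme={null}
from dataclasses import dataclass, field

MAX_PROMPTED_PLUGINS = 100  # per-machine limit


@dataclass
class Session:
    """Hypothetical summary of the state the checks depend on."""
    interactive: bool = True
    analytics_on: bool = True
    prompted_this_session: bool = False
    prompted_plugins: set = field(default_factory=set)  # history on this machine
    hints_turned_off: bool = False
    local_and_attended: bool = True


def blocking_reason(session, plugin_id, installable):
    """Return the first failed check, or None if a prompt can appear.

    installable means official, not yet installed, and not blocked by a policy.
    The order below is assumed; every check must pass either way.
    """
    checks = [
        (session.interactive, "not an interactive terminal session"),
        (installable, "not official and installable"),
        (session.analytics_on, "analytics off"),
        (not session.prompted_this_session, "already prompted this session"),
        (plugin_id not in session.prompted_plugins, "already prompted for this plugin"),
        (len(session.prompted_plugins) < MAX_PROMPTED_PLUGINS, "machine limit reached"),
        (not session.hints_turned_off, "hints turned off"),
        (session.local_and_attended, "not a local, attended session"),
    ]
    return next((reason for passed, reason in checks if not passed), None)


plugin = "example-cli@claude-plugins-official"
print(blocking_reason(Session(), plugin, installable=True))                    # None
print(blocking_reason(Session(analytics_on=False), plugin, installable=True))  # analytics off
```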

## Preview what the user sees

When the checks in [Check when the prompt appears](#check-when-the-prompt-appears) pass, Claude Code shows a **Plugin recommendation** dialog like the following:

```text theme={null}
─────────────────────────────────────────────────────────────
  Plugin recommendation

    The example-cli command suggests installing a plugin.

    Plugin: example-cli
    Marketplace: claude-plugins-official
    Description: Official integration for example-cli deployments

    Would you like to install it?
    ❯ 1. Yes, install
      2. No
      3. No, and don't show plugin installation hints again

─────────────────────────────────────────────────────────────
```

The dialog names the first word of the shell command Claude ran, so users can spot a mismatch between that command and the plugin it recommends. Each answer has one effect:

* **Yes, install**: installs the plugin at [user scope](/docs/en/plugins/install#choose-an-install-scope)
* **No**: skips the install, and Claude Code doesn't prompt for that plugin again
* **No, and don't show plugin installation hints again**: turns off future hint prompts for that user
* **No answer for 30 seconds**: counts as **No**
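Because the dialog uses the first word of the command, a launcher in front of your CLI could be the name users see. This is a minimal sketch, assuming POSIX-style word splitting; `named_command` is a hypothetical helper, the sample commands are made up, and Claude Code may split commands differently.

```python theme={null}
import shlex


def named_command(shell_command):
    """Hypothetical helper: return the first word of a shell command."""
    # Assumption: POSIX-style splitting, which keeps quoted words together.
    return shlex.split(shell_command)[0]


print(named_command("example-cli deploy"))      # example-cli
print(named_command("npx example-cli deploy"))  # npx
```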

## Next steps

* [Publish and distribute a plugin](/docs/en/plugins/publish): share a plugin through your own marketplace or Anthropic's directory
* [Plugin commands reference](/docs/en/plugins/cli-reference#plugin-install): the shell command that installs the same plugin outside a session