# Plugin commands reference
Source: https://code.claude.com/docs/en/plugins/cli-reference

Reference for the `claude plugin` shell commands, `/plugin` and `/reload-plugins` in a session, and the flags that load a plugin for one session.

You run plugin commands either as `claude plugin` from your shell or a script, or as `/plugin` and `/reload-plugins` inside a Claude Code session. This reference gives each command's flags, defaults, output, and exit codes, along with the two flags that load a plugin for one session.

The tables below list each subcommand's commonly used options, not every option. Run `claude plugin --help` in your shell to see which subcommands your version has, and `claude plugin <subcommand> --help` for a subcommand's full option list.

> [!NOTE]
>
> These cases are covered on other pages:
>
> * **Install and manage steps, and where `/plugin` runs**: see [Install and manage plugins](/docs/en/plugins/install)
> * **What a command changes on disk and which scope takes precedence**: see [Plugin loading reference](/docs/en/plugins/loading)
> * **What an error message means**: see [Troubleshoot plugins](/docs/en/plugins/troubleshooting)

## claude plugin commands

Run `claude plugin <subcommand>` from your shell or a script, outside a Claude Code session. These subcommands install and manage plugins without opening the [`/plugin`](#plugin-in-a-session) panel.

`claude plugins` is an alias for `claude plugin`.

Every subcommand shares these exit codes, plugin arguments, and scope values:

* **Exit codes**: `0` on success and `1` on failure. `validate` adds exit `2` for an unexpected error, and `eval` adds the codes listed in [its section](#plugin-eval).
* **Plugin arguments**: a `<plugin>` argument is a plugin `name` or `name@marketplace`. When two marketplaces offer the same name, use the qualified form. `configure` and `restore-set-aside` take only the qualified form.
* **Scopes**: `--scope` takes `user`, `project`, or `local`, and names the settings file the command writes to. `update` also takes `managed`.

When both stdout and stderr are terminals, success lines leave out `Successfully`, as in `Installed plugin:`. When either one isn't a terminal, `Successfully` stays, as in `Successfully installed plugin:`.
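
A script can check its inputs against the shared argument and scope rules before it calls `claude plugin`. This is a minimal sketch: the helper names are hypothetical, and it assumes that any non-empty text on both sides of an `@` counts as a qualified id.

```bash theme={null}
# Hypothetical helper: succeeds when $1 has the name@marketplace shape.
# Assumption: non-empty text on both sides of "@" is enough.
is_qualified_id() {
  case $1 in
    ?*@?*) return 0 ;;
    *) return 1 ;;
  esac
}

# Hypothetical helper: succeeds when subcommand $1 accepts scope $2.
is_valid_scope() {
  case $2 in
    user|project|local) return 0 ;;
    managed) [ "$1" = update ] ;;  # only update takes managed
    *) return 1 ;;
  esac
}
```

For example, `is_valid_scope update managed` succeeds and `is_valid_scope install managed` fails. To detect success after the call, branch on the exit code rather than the message text, because the wording depends on whether the output is a terminal.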

### plugin init

Scaffold a new plugin at `~/.claude/skills/<name>/`. Unless your administrator has [blocked skills-directory plugins](/docs/en/plugins/loading#skills-directory-plugins-blocked-by-managed-settings), it loads in your next session as `<name>@skills-dir`.

`new` is an alias for `init`.

For the create, test, and edit workflow that begins with this command, see [Create a plugin](/docs/en/plugins/create).

```bash theme={null}
claude plugin init <name> [options]
```

`<name>` becomes the directory name under `~/.claude/skills/` and the plugin's `name` in its manifest.

The command has no flag for another location. To scaffold inside a project instead, see [Create a plugin](/docs/en/plugins/create).

| Flag | Description |
| :- | :- |
| `--description <text>` | Manifest description |
| `--author <name>` | Author name. Defaults to `git config user.name` |
| `--author-email <email>` | Author email. Defaults to `git config user.email` |
| `--with <components...>` | Also scaffold starter files for `skills`, `agents`, `hooks`, `mcp`, `lsp`, `output-style`, or `channel` |
| `-f, --force` | Overwrite an existing `.claude-plugin/` at the target |

Scaffold a plugin with starter skill and hook files:

```bash theme={null}
claude plugin init my-helper --with skills hooks
```

Claude Code validates what it wrote and prints `Created plugin "my-helper" at ~/.claude/skills/my-helper`, followed by the id it loads as and the `claude plugin disable` command that turns it off.

When Claude Code can't scaffold safely, it writes nothing, exits `1`, and names the reason in the message. Common reasons include:

* An unknown `--with` value
* An existing scaffold at the target without `--force`
* A managed marketplace allowlist without the `skills-dir` source, or a blocklist that names it. The message is [`Plugins from ~/.claude/skills/ are blocked by your organization's managed settings`](/docs/en/plugins/troubleshooting#plugins-from-claude-skills-are-blocked-by-your-organizations-managed-s).
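
A setup script that runs more than once can skip an existing scaffold instead of failing or passing `--force`. This is a minimal sketch: `scaffold_plugin` is a hypothetical helper, and it assumes a `.claude-plugin/` directory at the target marks an existing scaffold.

```bash theme={null}
# Hypothetical helper: scaffold a plugin unless one is already there.
# Usage: scaffold_plugin <name> [component...]
scaffold_plugin() {
  local name="$1"
  shift
  # Assumption: .claude-plugin/ at the target means the scaffold exists.
  if [ -d "$HOME/.claude/skills/$name/.claude-plugin" ]; then
    echo "skipped: $name is already scaffolded"
    return 0
  fi
  if [ "$#" -gt 0 ]; then
    # Remaining arguments are passed through as --with components.
    claude plugin init "$name" --with "$@"
  else
    claude plugin init "$name"
  fi
}
```

For example, `scaffold_plugin my-helper skills hooks` runs `init` the first time and skips it afterward. The other failure reasons still surface through the command's exit code.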

### plugin install

Install a plugin from one of your marketplaces. `i` is an alias for `install`.

```bash theme={null}
claude plugin install <plugin> [options]
```

Most plugins install without a prompt. For a plugin whose marketplace entry [runs a command to install it](/docs/en/plugins/host-marketplace) or [sets a `headersHelper` for its download](/docs/en/plugins/host-marketplace#how-users-accept-a-headershelper-command), Claude Code first prints the command and asks `Run this command now? [y/N]`.

| Flag | Description |
| :- | :- |
| `-s, --scope <scope>` | Installation scope: `user`, `project`, or `local`. Defaults to `user` |
| `--config <key=value>` | Set a [`userConfig`](/docs/en/plugins/manifest-reference#user-configuration) option the plugin's manifest declares. Repeat the flag for each option. A key written `<server>.<key>` sets a setting that a [bundled MCP server](/docs/en/plugins/components#include-a-packaged-mcpb-server) declares in its own `user_config` instead, for a bundle file shipped inside the plugin. The `<server>.<key>` form requires Claude Code v2.1.285 or later |
| `-y, --yes` | Accept the displayed install command without the `Run this command now?` prompt. Ignored when the command runs inside a Claude Code session, such as from the Bash tool or a hook |
| `--accept-command <sha256>` | Accept the displayed install command whose `sha256` a previous [`--json` run](#plugin-json-result) reported in `shownCommand`, in place of `-y`. Can't be combined with `-y`. See [Accept a displayed install command](#accept-a-displayed-install-command). Requires Claude Code v2.1.271 or later |
| `--json` | Print the result as one JSON object on the last line of stdout instead of the human-readable message, for use in scripts. See [JSON result format](#plugin-json-result) |
| `--marketplace <source>` | Install `<plugin>`, given by its bare name, from the marketplace at `<source>`, adding the marketplace first if you haven't added it yet. See [Add a marketplace and install in one command](/docs/en/plugins/install#add-a-marketplace-and-install-in-one-command). Requires Claude Code v2.1.292 or later |

Run `claude plugin install --help` in your shell to see every option your version supports.

Pass `-y` from your own terminal to accept the displayed command without the prompt. Two cases behave differently:

* **stdin or stdout isn't a TTY, and you pass neither `-y` nor `--accept-command`**: the install is refused. The output says the command was only displayed, and the exit code is `1`
* **Claude runs the command through its Bash tool**: `-y` is ignored. Run the command from your own terminal instead

To share a plugin with everyone who clones the project, run `claude plugin install` with `--scope project` and commit `.claude/settings.json`. Then have each person [add the marketplace](/docs/en/plugins/install#add-a-marketplace) and [run the same command](/docs/en/plugins/loading#enabled-in-project-settings-but-not-installed) in their own clone:

```bash theme={null}
claude plugin install formatter@my-marketplace --scope project
```

Claude Code prints `Successfully installed plugin: formatter@my-marketplace (scope: project)`. When nothing new is installed, the output says why:

* **Already installed at that scope**: the output is `Plugin "formatter@my-marketplace" is already installed (scope: project)` and the exit code is `0`
* **You decline a command-source prompt**: the output is `Aborted.` and the exit code is `1`
* **You decline a `headersHelper` prompt, or it can't be confirmed without a TTY**: the output is `Aborted — the command was not run.` and the exit code is `1`
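
Because an already-installed plugin exits `0`, a setup script for a fresh clone can be re-run safely. This is a minimal sketch: `install_project_plugins` is a hypothetical helper, and it assumes each person has already added the marketplace.

```bash theme={null}
# Hypothetical helper: install each plugin id at project scope.
# Assumption: the marketplaces are already added on this machine.
install_project_plugins() {
  local plugin rc=0
  for plugin in "$@"; do
    # Exit 0 covers both "installed" and "already installed".
    if ! claude plugin install "$plugin" --scope project; then
      echo "not installed: $plugin" >&2
      rc=1  # keep going, but report the failure at the end
    fi
  done
  return "$rc"
}
```

The sketch leaves out `-y` on purpose, so each person still sees and confirms any command a marketplace declares.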

#### JSON result format

When you pass `--json` to `plugin install`, the last line of stdout is one JSON object. Parse only that line, because Claude Code prints any command the marketplace declares ahead of it.

Three fields are always present:

* `command`: the subcommand that ran, such as `install`
* `outcome`: `ok` or `failed`
* `message`: a human-readable description of the result

Other fields, such as `pluginId`, `scope`, and `failureCode`, appear only when they apply.

Two fields report how a [`command` source](/docs/en/plugins/marketplace-reference#command-plugin-source) ran. Both require Claude Code v2.1.330 or later:

* `commandPrinted`: `true` when the install succeeded and the source's command wrote to stderr
* `commandFailed`: `true` when the source's command exited with an error, was killed by a signal, or timed out

The `--json` option on `plugin uninstall`, `plugin update`, `plugin enable`, and `plugin disable` prints the same object with that subcommand's own fields.

A usage error, such as an invalid `--scope`, prints no result line and exits `1` with the reason on stderr.
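
A script needs to read only the last line and to handle the case where no result line appears. This is a minimal sketch: `install_outcome` and its `no-result` output are hypothetical, and the `sed` pattern assumes `outcome` appears once in the object.

```bash theme={null}
# Hypothetical helper: print "ok", "failed", or "no-result" for an install.
install_outcome() {
  local line
  # Any marketplace-declared command is printed first, so keep the last line.
  line=$(claude plugin install "$@" --json | tail -n 1)
  case $line in
    "{"*) ;;                          # looks like the JSON result
    *) echo "no-result"; return 1 ;;  # for example, a usage error
  esac
  # Assumption: the object has a single "outcome" key.
  printf '%s\n' "$line" |
    sed -n 's/.*"outcome"[[:space:]]*:[[:space:]]*"\([a-z]*\)".*/\1/p'
}
```

Where `jq` is installed, `jq -r .outcome` is a sturdier replacement for the `sed` line.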

#### JSON result for marketplace commands

On `plugin marketplace add`, `plugin marketplace remove`, and `plugin marketplace update`, `--json` prints one JSON object on the last line of stdout with `command`, `outcome`, and `message` fields. The following is the result of `claude plugin marketplace remove your-marketplace --json`:

```json theme={null}
{"command":"marketplace-remove","outcome":"ok","marketplace":"your-marketplace","message":"Successfully removed marketplace: your-marketplace"}
```

The `command` value is `marketplace-add`, `marketplace-remove`, or `marketplace-update`. The fields below appear only when they apply:

* `marketplace`: the name of the marketplace the command acted on
* `failureCode`: a code for why the command failed, such as `invalid_source`

`plugin marketplace add` and `plugin marketplace remove` might not print a result line when the argument is the [reserved name](/docs/en/plugins/marketplace-reference#reserved-names) `anthropic-plugin-directory`, so check the exit code for that name.
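
One way to cover both cases is to read `outcome` when a result line exists and to use the exit code otherwise. This is a minimal sketch: `remove_marketplace` is a hypothetical helper, and it assumes a result line always starts with `{`.

```bash theme={null}
# Hypothetical helper: succeeds when the marketplace was removed.
remove_marketplace() {
  local out last rc=0
  out=$(claude plugin marketplace remove "$1" --json) || rc=$?
  last=$(printf '%s\n' "$out" | tail -n 1)
  case $last in
    # Assumption: a result line starts with "{". Read its outcome field.
    "{"*) printf '%s\n' "$last" |
            grep -Eq '"outcome"[[:space:]]*:[[:space:]]*"ok"' ;;
    # No result line: fall back to the command's exit code.
    *) return "$rc" ;;
  esac
}
```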

#### Accept a displayed install command

When a `--json` run displays a marketplace-declared command and doesn't run it, the `failed` result also carries a `shownCommand` object. Its fields include the command as displayed, the plugin it belongs to, and the command's `sha256`.

To accept exactly that command, re-run the install and pass that `sha256` to `--accept-command`. Do this from your own terminal, because the flag has no effect inside a Claude Code session. The flag requires Claude Code v2.1.271 or later.

The `sha256` counts as acceptance for exactly that command, plugin, and marketplace catalog. If any of them changed since the command was displayed, including through the marketplace refresh that the run itself performs, Claude Code doesn't accept the `sha256` and shows the command again.

If `shownCommand.acceptCommandMatched` is `false`, the `sha256` you passed doesn't match the command now displayed. Review that command before re-running with its `sha256`.
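
The flow splits into a preview step and an accept step, with a review in between. This is a minimal sketch: both helper names are hypothetical, and it uses `jq` to read the `sha256` from `shownCommand`.

```bash theme={null}
# Hypothetical helper: show the output on stderr and print the sha256 on stdout.
preview_install() {
  local out
  # Captured stdout isn't a TTY, so a declared command is displayed, not run.
  # That refusal exits 1, which is expected here.
  out=$(claude plugin install "$1" --json) || true
  printf '%s\n' "$out" >&2
  # The last line is the JSON result; read the sha256 from shownCommand.
  printf '%s\n' "$out" | tail -n 1 |
    jq -r '.shownCommand.sha256 // empty'
}

# Hypothetical helper: accept the command you reviewed, by its sha256.
accept_install() {
  claude plugin install "$1" --accept-command "$2" --json
}
```

Run `sha=$(preview_install formatter@my-marketplace)`, read the displayed command, then run `accept_install formatter@my-marketplace "$sha"`. A plugin that declares no command installs during the preview step, and `sha` comes back empty.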

### plugin uninstall

Remove an installed plugin from one scope. `remove` and `rm` are aliases for `uninstall`.

```bash theme={null}
claude plugin uninstall <plugin> [options]
```

| Flag | Description |
| :- | :- |
| `-s, --scope <scope>` | Uninstall from scope: `user`, `project`, or `local`. Defaults to `user` |
| `--keep-data` | Preserve the plugin's persistent data directory, `~/.claude/plugins/data/<id>/` |
| `--prune` | Also remove auto-installed [dependencies](/docs/en/plugins/dependencies) that no remaining plugin needs |
| `-y, --yes` | Skip the `--prune` confirmation prompt. Required with `--prune` when stdin or stdout isn't a TTY |
| `--json` | Print the result as one JSON object on the last line of stdout, in the [same format as `plugin install --json`](#plugin-json-result). Can't be combined with `--prune` |

Uninstall a plugin from project scope:

```bash theme={null}
claude plugin uninstall formatter@my-marketplace --scope project
```

Claude Code prints `Successfully uninstalled plugin: formatter (scope: project)`. When the plugin isn't installed at that scope, the command prints a line that starts `Failed to uninstall plugin "formatter@my-marketplace":` and exits `1`.

If the failure line continues with `"formatter" was not uninstalled:` and names a settings file, Claude Code couldn't confirm that the scope's settings no longer enable the plugin. The plugin stays installed with everything it saved. With `--json`, the result carries `failureCode: "settings_still_on"`. This settings check requires Claude Code v2.1.282 or later.

#### What an uninstall deletes and keeps

If you uninstall a plugin that's still installed at another [scope](/docs/en/plugins/install#choose-an-install-scope) or in another project, Claude Code keeps the plugin's stored [options and secrets](/docs/en/plugins/manifest-reference#user-configuration) and data directory, `~/.claude/plugins/data/<id>/`. With `--json`, you see `keptData: false` both when Claude Code deletes the directory and when another installation is the only reason it remains.

When you uninstall the plugin's only remaining installation, Claude Code deletes the options, secrets, and data directory. Some or all of them can still remain in cases such as these:

* When you pass `--keep-data`, or select the **Yes, uninstall and keep its data** option when `/plugin` asks about the data, the data directory remains
* When another installed plugin uses the same folder, such as one whose ID differs from this one only in letter case, the data directory remains
* When Claude Code can't read the list of installed plugins back after it removes the plugin from that scope, the options, secrets, and data directory all remain, because the plugin may still be installed at another scope. The uninstall still succeeds. The message lists what remained and how to delete it, and with `--json` the result carries `savedKept: "install_records_unreadable"`

In these cases, you see `keptData: true` with `--json`, or `· data preserved` if `/plugin` asked about the data. Unless you chose to keep the data, `keptData: true` and `· data preserved` require Claude Code v2.1.281 or later. The `savedKept` field requires Claude Code v2.1.282 or later.
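
A script can combine `failureCode`, `savedKept`, and `keptData` to report what an uninstall left behind. This is a minimal sketch: the helper names and summary strings are hypothetical, and it matches fields by text, assuming each key appears once.

```bash theme={null}
# Hypothetical helper: succeeds when JSON line $1 has key $2 with value $3.
# Assumption: each key appears once, so a text match is enough.
json_has() {
  printf '%s\n' "$1" | grep -Eq "\"$2\"[[:space:]]*:[[:space:]]*$3"
}

# Hypothetical helper: uninstall and summarize the result in one line.
uninstall_report() {
  local line
  line=$(claude plugin uninstall "$@" --json | tail -n 1)
  if json_has "$line" failureCode '"settings_still_on"'; then
    echo "still installed: settings still enable it"
  elif ! json_has "$line" outcome '"ok"'; then
    echo "uninstall failed"
  elif json_has "$line" savedKept '"install_records_unreadable"'; then
    echo "removed: options, secrets, and data kept"
  elif json_has "$line" keptData true; then
    echo "removed: data directory kept"
  else
    # keptData is false both when deleted and when another install keeps it.
    echo "removed: data deleted or used by another install"
  fi
}
```

The `savedKept` check comes before `keptData` because that case also reports `keptData: true`.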

When Claude Code deletes the options and secrets, it also deletes the files that Claude Code v2.1.326 or later extracted into `~/.claude/plugins/mcpb/` from the plugin's [MCP bundles](/docs/en/plugins/components#include-a-packaged-mcpb-server). It keeps those files while another plugin uses an identical bundle. Any extracted files you still find there are [cleaned up automatically](/docs/en/claude-directory#cleaned-up-automatically) once no session has used them for the period that `cleanupPeriodDays` sets. For the plugin's MCP sign-ins, see [Remove a plugin you no longer trust](/docs/en/plugins/security#remove-a-plugin-you-no-longer-trust).

### plugin enable

Enable a disabled plugin. For a [plugin synced from claude.ai](/docs/en/plugins/loading#synced-plugins), pass `<name>@synced` as the plugin.

```bash theme={null}
claude plugin enable <plugin> [options]
```

| Flag | Description |
| :- | :- |
| `-s, --scope <scope>` | Scope to enable at: `user`, `project`, or `local`. Auto-detected when omitted |
| `--json` | Print the result as one JSON object on the last line of stdout, in the [same format as `plugin install --json`](#plugin-json-result) |

Without `--scope`, the command checks your settings files in the order local, project, user, and uses the first scope that mentions the plugin.

If you pass a `--scope` where the plugin isn't declared, the command either writes an override or fails:

* **A scope that [takes precedence](/docs/en/plugins/loading#find-where-a-plugin-is-enabled) over the declaring one**: Claude Code writes an override at the scope you passed. For example, `claude plugin disable formatter --scope local` turns off a project-enabled plugin for you alone
* **Any other scope**: the command fails with `Plugin "formatter" is installed at project scope, not user. Use --scope project or omit --scope to auto-detect.`
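
The override-or-fail rule can be sketched as a comparison of scope ranks. This is an illustration, not Claude Code's implementation: the helper names are hypothetical, and it assumes precedence follows the local, project, user order and ignores managed settings.

```bash theme={null}
# Hypothetical helper. Assumption: local outranks project, which outranks user.
scope_rank() {
  case $1 in
    local) echo 3 ;;
    project) echo 2 ;;
    user) echo 1 ;;
    *) echo 0 ;;
  esac
}

# Hypothetical helper: predict the result of --scope $1
# for a plugin declared at scope $2.
predict_scope_result() {
  if [ "$1" = "$2" ]; then
    echo "write"     # the declaring scope itself
  elif [ "$(scope_rank "$1")" -gt "$(scope_rank "$2")" ]; then
    echo "override"  # a higher-precedence scope
  else
    echo "fail"      # any other scope
  fi
}
```

For a project-declared plugin, `predict_scope_result local project` prints `override` and `predict_scope_result user project` prints `fail`, matching the two cases in the list.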

If the plugin is already enabled at the resolved scope, the command prints `Plugin "formatter" is already enabled` and exits `1`. With `--json`, the result has `"failureCode": "already_in_goal_state"` and `"alreadyInGoalState": true`, so a script can treat that case as success.
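
A script that only needs the plugin to end up enabled can check that field when the command exits `1`. This is a minimal sketch: `ensure_enabled` is a hypothetical helper, and it matches the field by text instead of parsing the JSON.

```bash theme={null}
# Hypothetical helper: succeeds when the plugin is enabled after the call.
ensure_enabled() {
  local out
  if out=$(claude plugin enable "$@" --json); then
    return 0  # newly enabled
  fi
  # Exit 1 still counts as success when the plugin was already enabled.
  printf '%s\n' "$out" | tail -n 1 |
    grep -Eq '"alreadyInGoalState"[[:space:]]*:[[:space:]]*true'
}
```

For example, `ensure_enabled formatter --scope project` succeeds on repeated runs and still fails for other errors.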

When the plugin declares [dependencies](/docs/en/plugins/dependencies), Claude Code enables them too. The command fails in these cases:

* **A dependency is not installed**: enable fails and prints the `claude plugin install` command for each missing dependency
* **A dependency is blocked by your organization's plugin policy**: enable fails and names the blocked dependency
* **A dependency is set to `false` at a scope with higher precedence than the target scope**: enable fails. Enable the dependency at that scope, or pass `--scope` to write there

Re-enable a plugin wherever it's declared:

```bash theme={null}
claude plugin enable formatter
```

Claude Code prints `Successfully enabled plugin: formatter (scope: project)`, naming the scope it detected.

### plugin disable

Disable a plugin without uninstalling it. For a [plugin synced from claude.ai](/docs/en/plugins/loading#synced-plugins), pass `<name>@synced` as the plugin.

```bash theme={null}
claude plugin disable [plugin] [options]
```

| Flag | Description |
| :- | :- |
| `-a, --all` | Disable installed and synced plugins, except any that your organization requires and their dependencies. Can't be combined with a plugin name or `--scope` |
| `-s, --scope <scope>` | Scope to disable at: `user`, `project`, or `local`. Auto-detected when omitted |
| `--json` | Print the result as one JSON object on the last line of stdout, in the [same format as `plugin install --json`](#plugin-json-result) |

Without `--scope`, the scope is auto-detected in the same local, project, user order as [`plugin enable`](#plugin-enable).

If you pass neither a plugin name nor `--all`, Claude Code prints `Please specify a plugin name or use --all to disable all plugins` and exits `1`. Disabling a plugin that is already disabled prints `Plugin "formatter" is already disabled` and exits `1`, as [`plugin enable`](#plugin-enable) does for an already-enabled plugin.

The command fails for a plugin that is still required:

* **Another enabled plugin [depends on](/docs/en/plugins/dependencies) it**: the command fails and names the dependents to disable first
* **Your organization requires it as a synced plugin**: the command fails and saves nothing

Disable one plugin:

```bash theme={null}
claude plugin disable formatter
```

Claude Code prints `Successfully disabled plugin: formatter (scope: project)`.

### plugin update

Update a plugin to the latest version its marketplace offers. The new version loads in your next session, or after you run `/reload-plugins` in a running one.

```bash theme={null}
claude plugin update <plugin> [options]
```

| Flag | Description |
| :- | :- |
| `-s, --scope <scope>` | Scope to update: `user`, `project`, `local`, or `managed`. Auto-detected when omitted |
| `-y, --yes` | Accept a changed install command from a [command-source](/docs/en/plugins/host-marketplace) plugin, without the prompt. Required when stdin or stdout isn't a TTY, unless you pass `--accept-command` |
| `--accept-command <sha256>` | Accept the marketplace-declared command whose `sha256` a previous [`--json` run](#plugin-json-result) reported in `shownCommand`, in place of `-y`. Can't be combined with `-y`. Requires Claude Code v2.1.271 or later |
| `--json` | Print the result as one JSON object on the last line of stdout, in the [same format as `plugin install --json`](#plugin-json-result) |

Update a plugin:

```bash theme={null}
claude plugin update formatter@my-marketplace
```

Claude Code prints `Checking for updates for plugin "formatter@my-marketplace"…`, then the result. When nothing is newer, it prints `formatter is already at the latest version (1.0.0).` and exits `0`, unless it [retries the plugin's dependency install](#retry-an-unfinished-dependency-install) and that install fails.

#### Which scope the command updates

If you omit `--scope`, the command updates the plugin at the most specific scope it's installed at for your current project, checking local, project, user, then managed.

Before v2.1.281, the command used `user` when you omitted `--scope`, so updating a plugin installed only at project or local scope failed with `Plugin "<name>" is not installed at scope user`. On those versions, pass `--scope`.
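
A script that runs on machines with mixed versions can add `--scope` only where it's needed. This is a minimal sketch: the helper names are hypothetical, and it assumes the caller supplies the Claude Code version as three dot-separated numbers, such as `2.1.280`.

```bash theme={null}
# Hypothetical helper: succeeds when version $1 is at least version $2.
# Assumption: both are plain major.minor.patch numbers.
version_at_least() {
  # Sort numerically by each part; $2 sorts first when $1 >= $2.
  [ "$(printf '%s\n%s\n' "$1" "$2" |
       sort -t. -k1,1n -k2,2n -k3,3n | head -n 1)" = "$2" ]
}

# Hypothetical helper. Usage: update_plugin <version> <plugin> <fallback-scope>
update_plugin() {
  if version_at_least "$1" 2.1.281; then
    claude plugin update "$2"               # scope is auto-detected
  else
    claude plugin update "$2" --scope "$3"  # older versions default to user
  fi
}
```

The numeric sort matters: compared as text, `2.1.99` would sort after `2.1.281`.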

`managed` is the one scope you can update but not install to. For admin-installed plugins, see [Manage plugins for your organization](/docs/en/plugins/org).

#### Update by bare name

You can pass a bare plugin name, which the command matches against your installed plugins. When installed plugins from different marketplaces share the name, the command refuses the update and lists the qualified `plugin-name@marketplace-name` commands to run instead.

#### Retry an unfinished dependency install

When the plugin is already at its latest version, the command can also retry an unfinished dependency install in its cached copy. For the cases where that retry runs or is skipped, see [The packages it lists are not installed](/docs/en/plugins/troubleshooting#the-packages-it-lists-are-not-installed). If the retry fails, the output is `Failed to update plugin "formatter@my-marketplace"` with the reason, and the exit code is `1`. Before v2.1.287, the command reported that the plugin was at its latest version without retrying the install.

### plugin list

List installed plugins with their version, scope, and status.

```bash theme={null}
claude plugin list [options]
```

| Flag | Description |
| :- | :- |
| `--json` | Print the list as JSON |
| `--available` | Also list marketplace plugins that aren't installed, or are installed only for other projects. Has no effect without `--json` |
| `--data-size [plugin]` | Measure each installed plugin's [saved data directory](#what-an-uninstall-deletes-and-keeps), or only the named plugin's, given as `name@marketplace`. Has no effect without `--json`. If the name has no install record, the command prints `--data-size names a plugin that is not installed` and exits `1` instead of printing the list |

Claude Code groups the human-readable output by how each plugin loads:

* **`Installed plugins:`**: plugins you installed from a marketplace
* **`Session-only plugins (--plugin-dir / --plugin-url):`**: plugins loaded by those flags in the same command, as in `claude --plugin-dir ./my-plugin plugin list`
* **`Skills-directory plugins (.claude/skills/*):`**: plugins Claude Code found in a skills directory
* **`Synced from claude.ai`**: [plugins synced from your claude.ai account](/docs/en/plugins/loading#synced-plugins)
* **`Built-in plugins:`**: [plugins built into Claude Code](/docs/en/plugins/mods/overview#mods-built-into-claude-code). Requires Claude Code v2.1.332 or later

#### JSON output

With `--json`, Claude Code prints an array with one object per installation. Each object has the first four fields in this table. The other fields appear only when they apply.

| Field | Type | Description |
| :- | :- | :- |
| `id` | string | `name@marketplace` for installs, `name@inline` for session-only plugins, `name@skills-dir` for skills-directory plugins, `name@synced` for plugins synced from claude.ai, `name@builtin` for built-in plugins |
| `version` | string | For a marketplace install, the [version Claude Code computed](/docs/en/plugins/loading#versions-and-updates) at install. For any other plugin, the manifest's `version`, or `unknown` when it declares none |
| `scope` | string | `user`, `project`, `local`, or `managed` for installs; `user` or `project` for skills-directory plugins; `session` for session-only plugins; `synced` for plugins synced from claude.ai; `user` or `managed` for built-in plugins |
| `enabled` | boolean | Whether the plugin is enabled in your merged settings |
| `installPath` | string | Directory the plugin loads from, except for a plugin that sessions [load in place](/docs/en/plugins/loading#in-place-and-copied-plugins) from its marketplace's folder. Absent for built-in plugins |
| `readFromFolder` | string | For a plugin that sessions [load in place](/docs/en/plugins/loading#in-place-and-copied-plugins) from its marketplace's folder, the plugin's source directory inside that folder. Requires Claude Code v2.1.289 or later |
| `folderVersion` | string | With `readFromFolder`, the plugin's `version` as Claude Code loaded it from that folder, which can differ from the `version` field above. Absent when the plugin didn't load or declares no version. Requires Claude Code v2.1.289 or later |
| `installedAt` | string | ISO timestamp of the install. Marketplace installs only |
| `lastUpdated` | string | ISO timestamp of the last update. Marketplace installs only |
| `projectPath` | string | Project the install belongs to. `project` and `local` scope only |
| `mcpServers` | object | The plugin's MCP server definitions, when a marketplace-installed plugin has any |
| `mcpServerNamespace` | string | The `<plugin-name>` part of each [`plugin:<plugin-name>:<server-name>` server name](/docs/en/mcp#plugin-provided-mcp-servers). Present with the `mcpServers` field. Requires Claude Code v2.1.335 or later |
| `errors` | array of strings | Load errors |
| `notes` | array of strings | Warnings that aren't load errors, such as authoring issues or [packages that aren't installed](/docs/en/plugins/loading#when-the-dependency-install-fails-or-is-skipped) |
| `errorDetails` | array of objects | One object per `errors` entry, giving its diagnostic `type` and the names it refers to, such as the plugin, marketplace, server, or file. From v2.1.349, the `cause` field on some objects names what went wrong, such as `not-enabled` or `not-cached` |
| `noteDetails` | array of objects | The same detail objects for each `notes` entry |
| `hasUserConfig` | boolean | Present and `true` when the plugin loaded and its manifest declares [`userConfig` options](/docs/en/plugins/manifest-reference#user-configuration). Absent for a plugin that failed to load, whatever its manifest declares. Requires Claude Code v2.1.285 or later |
| `requiredByOrganization` | boolean | Present and `true` for a synced plugin that [your organization requires](/docs/en/plugins/loading#control-which-synced-plugins-load). Requires Claude Code v2.1.335 or later |
| `projectEnabled` | boolean | Whether the project's shared `.claude/settings.json` turns the plugin on. Marketplace installs only. Requires Claude Code v2.1.285 or later |
| `dataDirSize` | object | With `--data-size`, the size of the plugin's [saved data directory](#what-an-uninstall-deletes-and-keeps) as `bytes` and `human`; absent when the directory is missing or empty. Marketplace installs only |
| `dataDirUnreadable` | boolean | With `--data-size`, `true` when the saved data directory exists but couldn't be measured. Marketplace installs only |
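
Because only the first four fields are always present, a script needs defaults for the optional ones. This is a minimal sketch that reports load errors: `list_plugin_errors` is a hypothetical helper, and it assumes `jq` is installed.

```bash theme={null}
# Hypothetical helper: print one line per installation that has load errors.
# Assumption: jq is installed.
list_plugin_errors() {
  # "errors" is optional, so default it to an empty array before counting.
  claude plugin list --json |
    jq -r '.[]
      | select((.errors // []) | length > 0)
      | "\(.id) [\(.scope)]: \(.errors | join("; "))"'
}
```

The output includes `scope` because the array has one object per installation, so the same `id` can appear more than once.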

With `--json --available`, Claude Code prints one object instead of an array. The object's `installed` field contains the array of installed-plugin objects. The `available` field contains one object per marketplace plugin that isn't installed, or is installed only for other projects. Each object in `available` has the fields below.

| Field | Type | Description |
| :- | :- | :- |
| `pluginId` | string | `name@marketplace` |
| `name` | string | The plugin's name in the marketplace |
| `marketplaceName` | string | The marketplace that offers it |
| `source` | string or object | The marketplace entry's [source](/docs/en/plugins/marketplace-reference#plugin-sources): a string for a relative path, an object otherwise |
| `description` | string | The entry's description, when it has one |
| `version` | string | The entry's version, when it declares one |
| `installCount` | number | Install count, when Claude Code has one for the plugin |
| `onlyInOtherProjects` | boolean | Present and `true` when the plugin is installed only for other projects. Requires Claude Code v2.1.349 or later |
| `notInSettings` | boolean | Present whenever `onlyInOtherProjects` is present. The value is `true` when no settings that apply in this project turn the plugin on or off, otherwise `false`. Requires Claude Code v2.1.349 or later |
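
The `onlyInOtherProjects` field separates plugins you haven't installed anywhere from ones installed for another project. This is a minimal sketch: `list_never_installed` is a hypothetical helper, and it assumes `jq` is installed and Claude Code is v2.1.349 or later.

```bash theme={null}
# Hypothetical helper: print ids of marketplace plugins not installed anywhere.
# Assumptions: jq is installed, and Claude Code is v2.1.349 or later.
list_never_installed() {
  # The field is absent unless true, so compare against true directly.
  claude plugin list --json --available |
    jq -r '.available[] | select(.onlyInOtherProjects != true) | .pluginId'
}
```

On earlier versions the field is never present, so the filter keeps every entry in `available`.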

### plugin details

Show a plugin's component inventory and its projected token cost.

The plugin must be loaded: installed, found in a skills directory, or passed with `--plugin-dir` or `--plugin-url` in the same command. The `<name>` is a plugin `name` or `name@marketplace`.

```bash theme={null}
claude plugin details <name>
```

Show what an installed plugin contributes:

```bash theme={null}
claude plugin details formatter
```

Claude Code prints the plugin's name, version, description, and source, then these sections:

* **`Component inventory`**: the plugin's skills, agents, hooks, MCP servers, and LSP servers
* **`Permissions`**: tools that skills and commands pre-approve, shell commands they run, and hook commands. Requires Claude Code v2.1.349 or later and [feature-flag fetching](/docs/en/env-vars#features-that-need-feature-flag-fetching)
* **`Projected token cost`**: the always-on tokens the plugin adds to every session
* **`Per-component (rounded)`**: always-on and on-invoke estimates for each skill, agent, and command. Omitted when the plugin has none

For what the two cost figures mean, see [Measure plugin cost and usage](/docs/en/plugins/measure#measure-what-a-plugin-costs).

For a plugin that isn't loaded, Claude Code prints this message and exits `1`:

```text theme={null}
Plugin "formatter" not found. Run `claude plugin list` to see installed plugins, or pass --plugin-dir <path> to load one from disk.
```

An ID that ends in `@builtin` names one of the [plugins built into Claude Code](/docs/en/plugins/mods/overview#mods-built-into-claude-code). If you pass such an ID and Claude Code doesn't find that plugin, it prints this message instead:

```text theme={null}
Plugin "<name>@builtin" not found. To see the built-in plugins, run `claude plugin list`, or /plugin in a session.
```

### plugin configure

Show an installed plugin's [`userConfig`](/docs/en/plugins/manifest-reference#user-configuration) options and which are set, or save values piped in on stdin. Requires Claude Code v2.1.285 or later.

```bash theme={null}
claude plugin configure <plugin> [options]
```

| Flag | Description |
| :- | :- |
| `--values-stdin` | Read option values from stdin as a JSON object of single-line strings and save them. Options you leave out keep their saved values |
| `--json` | Print the result as one JSON object on stdout. Without `--values-stdin`, the object carries the options' `schema` and `choices`, their starting `inputs`, and the `configured` and `unconfigured` option names. With `--values-stdin`, it carries the `saved` option names and, when they could be read back, the `unconfigured` ones |

Without flags, the command lists each option with up to three labels: `required` or `optional`, then `sensitive` for an option the manifest declares sensitive, then `set` or `not set`. It prints no saved values. With `--json`, the output includes the saved values of options that aren't sensitive, and never the text of a sensitive one.

To save values, write them to a file as a JSON object that maps option keys to string values, then pass the file on stdin. Replace `formatter@my-marketplace` with your own plugin's id as `claude plugin list` shows it. This example sets one option named `api_url` from a file `values.json` that contains `{"api_url": "https://example.com"}`:

```bash theme={null}
claude plugin configure formatter@my-marketplace --values-stdin < values.json
```

Claude Code validates each value against the option's declared type and prints `Configuration saved. Restart Claude Code to apply it.` If you pass a key the manifest doesn't declare, or a value that fails validation, the command saves nothing, prints `Failed to save configuration:` with the reason, and exits `1`. With `--json`, a refused value also prints an object on stdout whose `refused` field carries the `message` and, when one option is at fault, its `option` key.

Pass the plugin's full `name@marketplace` id, as `claude plugin list` shows it. `configure` doesn't accept a bare `name`. When no loaded plugin has that id, the command prints `No installed plugin has the id "<plugin>".` and exits `1`.

For the settings of a bundled MCP server, see [`plugin install --config`](#plugin-install) or the **Configure** item in `/plugin`.

### plugin restore-set-aside

Restore or delete the [options and secrets](/docs/en/plugins/manifest-reference#user-configuration) that Claude Code set aside when your organization replaced a plugin marketplace with one of the same name. Requires Claude Code v2.1.321 or later.

Restore them to let any plugin installed under that `name@marketplace` id read them, including one from the replacement marketplace. Otherwise, leave them set aside, or pass `--discard` to delete them. If the id already holds a value for an option, restoring can keep that value and drop the set-aside one.

```bash theme={null}
claude plugin restore-set-aside <plugin>@<marketplace> [options]
```

| Flag | Description |
| :- | :- |
| `--discard` | Delete the set-aside options and secrets instead of restoring them |

Pass the plugin's full `name@marketplace` id, copied from the note that `claude plugin list` prints without `--json`. If `restore-set-aside` prints `No options or secrets are set aside for <plugin>.`, check that you passed the full id, because a bare `name` matches nothing.
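Because a bare name matches nothing, a script can reject it before calling the command. This is a minimal sketch; the `resolve_set_aside` helper and its `restore` and `discard` arguments are hypothetical.

```bash theme={null}
# Hypothetical helper: restore or discard set-aside values for a full id.
resolve_set_aside() {
  id="$1" action="$2"
  # Require text on both sides of the @
  case "$id" in
    ?*@?*) ;;
    *) echo "pass name@marketplace, not a bare name: $id" >&2; return 1 ;;
  esac
  case "$action" in
    restore) claude plugin restore-set-aside "$id" ;;
    discard) claude plugin restore-set-aside "$id" --discard ;;
    *) echo "action must be restore or discard" >&2; return 1 ;;
  esac
}
```

Call it as `resolve_set_aside formatter@my-marketplace restore`.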

### plugin prune

Remove auto-installed [dependencies](/docs/en/plugins/dependencies) that no installed plugin needs anymore. The command never removes a plugin you installed yourself. `autoremove` is an alias for `prune`.

```bash theme={null}
claude plugin prune [options]
```

| Flag | Description |
| :- | :- |
| `-s, --scope <scope>` | Prune at scope: `user`, `project`, or `local`. Defaults to `user` |
| `--dry-run` | List what would be removed without removing it |
| `-y, --yes` | Skip the confirmation prompt. Required when stdin or stdout isn't a TTY |

Preview what a prune would remove:

```bash theme={null}
claude plugin prune --dry-run
```

Claude Code lists the orphaned dependencies and ends with `(dry run — nothing removed)`. With none to remove, it prints a line that starts `Nothing to prune`.

Without `--dry-run`, the command removes the orphaned dependencies only after you confirm at the prompt or pass `-y`. The exit code is `0` whatever you answer at the prompt.

What `prune` does depends on whether a terminal is attached and whether you pass `-y`:

| Terminal and flags | What happens |
| :- | :- |
| Interactive terminal, no `-y` | Lists the orphaned dependencies and asks `Remove? [y/N]` |
| Any terminal, `-y` | Removes them and prints `Removed N auto-installed plugins: <names>` |
| Non-TTY stdin or stdout, no `-y` | Prints the list and ``Not a TTY — run `claude plugin prune -y` to remove.``, removing nothing |
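Without a terminal, only `-y` removes anything, so an unattended script might log a preview first. This is a minimal sketch. The `prune_unattended` helper is hypothetical.

```bash theme={null}
# Hypothetical helper: log the preview, then prune without a prompt.
prune_unattended() {
  scope="${1:-user}"
  preview=$(claude plugin prune --scope "$scope" --dry-run 2>&1) || {
    printf '%s\n' "$preview" >&2
    return 1
  }
  printf '%s\n' "$preview"
  # Stop here when there are no orphaned dependencies
  if printf '%s\n' "$preview" | grep -q 'Nothing to prune'; then
    return 0
  fi
  claude plugin prune --scope "$scope" -y
}
```

Call it as `prune_unattended project`.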

### plugin eval

Run a plugin's [eval cases](/docs/en/plugin-evals) and report scored results. Requires Claude Code v2.1.269 or later.

Claude Code runs each case several times in an isolated session with the target plugin loaded, and by default also without the plugin so the report shows the difference. See [Test plugins with evals](/docs/en/plugin-evals) for the case format, graders, results, and CI usage.

```bash theme={null}
claude plugin eval [target] [options]
```

The optional `target` defaults to the current directory and takes any of these forms:

* A plugin directory
* A single `prompt.md` or `case.yaml` file
* An installed plugin as `name` or `name@marketplace`
* `name@skills-dir`
* `name@inline`, for a plugin folder that you [load with `--plugin-dir`](/docs/en/plugin-evals#choose-what-to-evaluate). Requires Claude Code v2.1.349 or later.

Put the target before `--tag`, `--allow-tools`, [`--disallow-tools`](/docs/en/plugin-evals#disallow-tools), and `--json`. A target written after one of them can be read as a tag, a tool name, or the JSON output path.
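A wrapper can fix the argument order so the target is never read as a tool name or a path. This is a minimal sketch; the `eval_with_tools` helper is hypothetical.

```bash theme={null}
# Hypothetical helper: target first, then the flags that consume arguments.
eval_with_tools() {
  target="$1" report="$2"
  shift 2
  # --allow-tools takes several values, so it goes last with the tool names
  claude plugin eval "$target" --json "$report" --allow-tools "$@"
}
```

Call it as `eval_with_tools ./my-plugin result.json Bash Write`.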

This table lists the options most runs use. Run `claude plugin eval --help` for the complete set, including `--case`, `--tag`, `--output-dir`, `--report`, `--allow-real-servers`, `--keep-temp`, and `--verbose`.

| Option | Description | Default |
| :- | :- | :- |
| `--runs <n>` | Runs per case in each [arm](/docs/en/plugin-evals#compare-against-a-no-plugin-baseline) | Each case's `runs`, else 3 |
| `-j, --concurrency <n>` | Agent sessions to run at once, 1 to 8. They share your rate limit | `1` |
| `--model <model>` | Model for the agent under test | Each case's `model`, else `ANTHROPIC_MODEL` if set, else Claude Code's default |
| `--judge-model <model>` | Model for `llm` and `baseline` graders | The model for [background tasks](/docs/en/plugin-evals#grade-the-result) |
| `--ablation <mode>` | `none` or `with-without`. See [Score against the no-plugin baseline](/docs/en/plugin-evals#compare-against-a-no-plugin-baseline) | Decided per case, as that section describes |
| `--threshold <0..1>` | Exit 1 if any case scores below this | `1.0` |
| `--max-cost-usd <usd>` | Stop before the next run once spend reaches this, exit 2, and report partial results | No limit |
| `--allow-tools <tools...>` | Grant tools beyond the read-only set, such as `Bash`, `Write`, `Edit`, or `"mcp__plugin_<plugin>_<server>__*"`. See [Grant tools](/docs/en/plugin-evals#grant-tools) | |
| `--scaffold` | Run each case's [`scaffold_script`](/docs/en/plugin-evals#add-setup-or-history-with-case-yaml) | Off |
| `--trust-plugin` | Skip the first-run trust prompt, for CI. See [What a run can access](/docs/en/plugin-evals#security) | Off |
| `--mocks <mode>` | `record` or `off`. See [Mock MCP servers](/docs/en/plugin-evals#mock-mcp-servers) | `record` |
| `--eval-dir <dir>` | Directory below the plugin that holds the cases | The manifest's `experimental.evals`, else `evals` |
| `--json [path]` | Print the [result document](/docs/en/plugin-evals#json-result) to stdout, or write it to a `.json` path | |
| `--no-publish` | Keep the HTML report local | |

The exit code reports how the run ended. To act on it in a pipeline, see [Run evals in CI](/docs/en/plugin-evals#run-evals-in-ci).

| Exit code | Meaning |
| :- | :- |
| `0` | The suite passed: every case meets the threshold and nothing else failed the run |
| `1` | A failing case, a load error, an untrusted plugin directory, a run that [ended on an API error](/docs/en/plugin-evals#runs-ended-on-an-api-error), or another failure |
| `2` | A partial run |
| `130` | Interrupted |
| `143` | Terminated |
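A CI step can map these codes to a log message and pass the code on. This is a minimal sketch; the `run_evals` helper, the `0.8` threshold, the 5 USD cap, and the `eval-result.json` file name are illustrative assumptions.

```bash theme={null}
# Hypothetical helper: run the suite and describe how it ended.
# The threshold, cost cap, and output file name are example values.
run_evals() {
  rc=0
  claude plugin eval "$1" --trust-plugin --no-publish \
    --threshold 0.8 --max-cost-usd 5 --json eval-result.json || rc=$?
  case "$rc" in
    0) echo "evals passed" ;;
    1) echo "evals failed" ;;
    2) echo "partial run, for example after reaching the cost cap" ;;
    130|143) echo "run was stopped by a signal" ;;
    *) echo "unexpected exit code $rc" ;;
  esac
  # Return the original code so the pipeline can act on it
  return "$rc"
}
```

Call it as `run_evals ./my-plugin`.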

### plugin eval init

Create an eval suite for the plugin in the current directory. Requires Claude Code v2.1.269 or later. See [Create your first eval suite](/docs/en/plugin-evals#create-your-first-eval-suite).

```bash theme={null}
claude plugin eval init [name] [options]
```

Run the command from the plugin's root folder, the directory that holds `.claude-plugin/plugin.json` or the skill's `SKILL.md`. To scaffold the suite in another directory on purpose, pass `--eval-dir`.

In a terminal, the command opens an interactive Claude Code session for an authoring interview. In the interview, Claude does the following:

1. Reads the plugin
2. Asks you what it should do well
3. Proposes cases and graders
4. Writes the case files
5. Runs the cases and reviews the grades with you to check that the graders score the way you would

With `--bare`, or without a terminal, the command writes a blank single-case template instead. When Claude runs it from inside a Claude Code session, it prints the interview instructions for that session to follow rather than writing a template.

The optional `name` is a case name. It's required with `--bare` or without a terminal, because the command writes the blank template for that case. A case name starts with a letter or digit and contains only letters, digits, `.`, `_`, and `-`. On every platform, the command also refuses names that Windows can't store, such as `con` or a name ending in `.`.
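The naming rules can be approximated before you scaffold a case. This is a minimal sketch that checks the character rules and the two refused examples above, `con` and a final `.`. Both helpers are hypothetical.

```bash theme={null}
# Hypothetical helper: approximate the case-name rules.
valid_case_name() {
  # Reject empty names, a bad first character, other characters, a final dot, con
  case "$1" in
    ''|[![:alnum:]]*|*[![:alnum:]._-]*|*.|con) return 1 ;;
  esac
  return 0
}

# Hypothetical helper: write the blank template only for a valid name.
scaffold_case() {
  valid_case_name "$1" || { echo "invalid case name: $1" >&2; return 1; }
  claude plugin eval init "$1" --bare
}
```

Run `scaffold_case basic-format` from the plugin's root folder.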

The command accepts these options:

| Option | Description | Default |
| :- | :- | :- |
| `--bare` | Write a blank `prompt.md` and `graders/criteria.md` for `<name>` instead of running the interview | |
| `-i, --interactive` | Require the interview. Fails without a terminal instead of writing a template | |
| `--eval-dir <dir>` | Directory below the current directory to write cases into | The manifest's `experimental.evals`, else `evals` |

### plugin tag

Create an annotated git tag named `<name>--v<version>` for a plugin release. Before tagging, the command checks that the plugin's `plugin.json` and any marketplace entry that lists it agree on the version.

For when to tag a release, see [Publish a plugin](/docs/en/plugins/publish#tag-a-release).

```bash theme={null}
claude plugin tag [path] [options]
```

The `[path]` is the plugin directory, defaulting to the current directory. The command finds the marketplace entry by walking up from that directory to a `.claude-plugin/marketplace.json` that lists the plugin.

| Flag | Description |
| :- | :- |
| `--push` | Push the tag to `--remote` after creating it |
| `--dry-run` | Print what would be tagged without creating the tag |
| `-f, --force` | Skip the dirty-working-tree and tag-already-exists checks |
| `-m, --message <msg>` | Tag annotation message. `%s` stands for the version. Defaults to `<name> <version>` |
| `--remote <name>` | Remote to push to with `--push`. Defaults to `origin` |

Preview the tag for a plugin in a marketplace checkout:

```bash theme={null}
claude plugin tag plugins/formatter --dry-run
```

Claude Code prints the plan:

* The plugin name
* The version and which file it came from
* The matching marketplace entry, when there is one
* The tag name
* The `git tag` and `git push` commands it would run

Without `--dry-run`, Claude Code prints `Created tag formatter--v1.0.0` and either `Pushed to origin` or the push command to run yourself. If the push fails, the tag is still created locally and the command exits with an error.

The command exits `1` and prints the reason when it can't tag safely. Common reasons are:

* No `version` in `plugin.json` or the marketplace entry
* The tag already exists
* The working tree is dirty
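A release script can stop at the first failed check. This is a minimal sketch. The `release_plugin` helper and the `Release %s` message are hypothetical.

```bash theme={null}
# Hypothetical helper: validate, preview, then tag and push.
release_plugin() {
  dir="$1"
  claude plugin validate "$dir" --strict || return 1
  claude plugin tag "$dir" --dry-run
  # %s in the message stands for the version
  claude plugin tag "$dir" --push -m 'Release %s'
}
```

Call it as `release_plugin plugins/formatter`. If the push fails, the tag stays local, so push it with `git` rather than running the helper again.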

### plugin test

Run the tests for a [mod](/docs/en/plugins/mods/overview), a plugin whose code registers event handlers. The command needs no session, sign-in, or network. For how to write a test, see [Test a mod](/docs/en/plugins/mods/test).

```bash theme={null}
claude plugin test [directory]
```

The `[directory]` is the mod's directory, defaulting to the current directory. The command runs every file under it whose name ends in `.test.ts` or `.test.tsx`, and exits `1` when a test fails.

Run the tests for a mod in `./first-mod`:

```bash theme={null}
claude plugin test ./first-mod
```
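
To see which files match before a run, you can apply the same name rule with `find`. This is a minimal sketch, assuming the command skips no subdirectories. The `list_mod_tests` helper is hypothetical.

```bash theme={null}
# Hypothetical helper: list files whose names end in .test.ts or .test.tsx.
# Assumes no subdirectory is excluded from the run.
list_mod_tests() {
  find "${1:-.}" -type f \( -name '*.test.ts' -o -name '*.test.tsx' \) | sort
}
```

Call it as `list_mod_tests ./first-mod`.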

### plugin validate

Validate a plugin manifest, a marketplace manifest, or the skills, agents, and commands in a directory, and exit with a code a CI job can act on. For the create, test, and edit workflow, see [Create a plugin](/docs/en/plugins/create). For what the validator checks in each manifest, see the [plugin manifest reference](/docs/en/plugins/manifest-reference) and the [marketplace reference](/docs/en/plugins/marketplace-reference).

```bash theme={null}
claude plugin validate <path> [options]
```

| Flag | Description |
| :- | :- |
| `--strict` | Treat warnings as errors, so unrecognized fields and missing metadata that the runtime tolerates fail the run |
| `--json` | Output the validation report as one JSON object with the same exit codes. Requires Claude Code v2.1.259 or later |
| `--profile directory` | Fail the run when the [checks against Anthropic's directory](#check-a-plugin-against-anthropics-directory) find a problem that would get a submission refused. Requires Claude Code v2.1.305 or later |

Validate a plugin before committing it:

```bash theme={null}
claude plugin validate ./my-plugin --strict
```

#### Validate a directory

The `<path>` is a [manifest file](#validate-a-manifest-file) or a directory. Given a directory, Claude Code picks what to validate by what it finds there:

* `.claude-plugin/marketplace.json`, when it exists
* Otherwise `.claude-plugin/plugin.json`
* Otherwise the component files, chosen by the directory's name:
  * A directory named `skills`, `agents`, or `commands`: the files inside it
  * A directory named `.claude`: the `skills`, `agents`, and `commands` directories inside it
  * Any other directory: those three directories under its `.claude`

When the directory holds both a `.claude-plugin/marketplace.json` and a `.claude-plugin/plugin.json`, Claude Code validates the marketplace and also the plugin's manifest and component files. This requires Claude Code v2.1.289 or later.
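The selection order can be sketched as a shell function. This is an approximation, not the validator's code: the `validation_targets` helper is hypothetical, prints only the starting points, and ignores symlinks.

```bash theme={null}
# Hypothetical helper: print where validation starts for a directory.
# Approximation only: ignores symlinks and expects a named path, not ".".
validation_targets() {
  dir="${1%/}"
  meta="$dir/.claude-plugin"
  if [ -f "$meta/marketplace.json" ]; then
    echo "$meta/marketplace.json"
    # v2.1.289 or later also validates a plugin manifest next to it
    if [ -f "$meta/plugin.json" ]; then echo "$meta/plugin.json"; fi
  elif [ -f "$meta/plugin.json" ]; then
    echo "$meta/plugin.json"
  else
    # No manifest: the directory's name picks the component files
    case "$(basename "$dir")" in
      skills|agents|commands) echo "$dir" ;;
      .claude) printf '%s\n' "$dir/skills" "$dir/agents" "$dir/commands" ;;
      *) printf '%s\n' "$dir/.claude/skills" "$dir/.claude/agents" \
           "$dir/.claude/commands" ;;
    esac
  fi
}
```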

Claude Code doesn't follow symlinks inside the directory you name. What it does depends on where the link is:

* **A linked `skills`, `agents`, or `commands` directory under the plugin or `.claude` root**: Claude Code warns that nothing in it was read.
* **A linked entry inside a `skills`, `agents`, or `commands` directory**: Claude Code skips it and warns, per directory, how many entries it skipped that a session would load.
* **The `skills`, `agents`, or `commands` directory you name is itself a symlink, or its parent `.claude` directory is**: Claude Code reports an error and checks nothing in it. Name the real directory instead.

A validation run doesn't read these files:

* **A `SKILL.md` at the plugin root**: when you run `claude plugin validate` against a plugin directory, Claude Code doesn't check it
* **A `CLAUDE.md` at the plugin root**: in a plugin run, Claude Code warns about it
* **Plugin files in a marketplace run**: from a marketplace directory, Claude Code doesn't open the skill, agent, or command files of plugins the marketplace lists in other directories, or the MCP server files they bundle. To find errors in those files, validate each plugin directory
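
To cover those files, a script can validate the marketplace and then each plugin. This is a minimal sketch, assuming the plugins live under `plugins/` and each has a `.claude-plugin/plugin.json`. The `validate_marketplace` helper is hypothetical.

```bash theme={null}
# Hypothetical helper: validate a marketplace and every plugin under it.
# Assumes the layout plugins/<name>/.claude-plugin/plugin.json.
validate_marketplace() {
  root="$1" failed=0
  claude plugin validate "$root" --strict || failed=1
  for manifest in "$root"/plugins/*/.claude-plugin/plugin.json; do
    # Skip the literal pattern when the glob matches nothing
    [ -f "$manifest" ] || continue
    claude plugin validate "${manifest%/.claude-plugin/plugin.json}" --strict ||
      failed=1
  done
  return "$failed"
}
```

The loop continues after a failure, so one run reports every broken plugin.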

#### Validate a manifest file

When `<path>` is a file that isn't named `plugin.json` or `marketplace.json` and isn't in a `.claude-plugin` directory, Claude Code decides what it is by its fields. It validates the file as a marketplace in these cases, and otherwise as a plugin manifest:

* `plugins` is an array
* `plugins` and `owner` are both present
* The file has a field that only `marketplace.json` defines, such as `owner`, and none that only `plugin.json` defines, such as `author`

To choose the checks yourself, name the file `plugin.json` or `marketplace.json`. Claude Code validates any other file in a `.claude-plugin` directory as a plugin manifest.
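These rules can be sketched as a name check followed by a field check. This approximation assumes `jq` is installed and uses `owner` and `author` as stand-ins for the full sets of marketplace-only and plugin-only fields. The `manifest_kind` helper is hypothetical.

```bash theme={null}
# Hypothetical helper: guess how a manifest file would be validated.
# Assumes jq; checks only `owner` and `author` for the third rule.
manifest_kind() {
  # The file name and location decide first
  case "$1" in
    marketplace.json|*/marketplace.json) echo marketplace; return ;;
    plugin.json|*/plugin.json) echo plugin; return ;;
    .claude-plugin/*|*/.claude-plugin/*) echo plugin; return ;;
  esac
  # Otherwise the fields decide
  jq -r 'if (.plugins | type) == "array"
            or (has("plugins") and has("owner"))
            or (has("owner") and (has("author") | not))
         then "marketplace" else "plugin" end' "$1"
}
```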

#### Check a plugin against Anthropic's directory

In the output of `claude plugin validate`, the section that starts `Plugin directory checks for` lists findings, such as a missing README. The findings come from a subset of the checks that [Anthropic's directory](/docs/en/plugins/publish#submit-to-anthropics-directory) runs on a submitted plugin. They change the [verdict line](#output-and-exit-codes) and the exit code only when you pass `--profile directory`.

To fail the run on the problems that would get a submission refused, add `--profile directory` to the command in your shell:

```bash theme={null}
claude plugin validate ./my-plugin --profile directory
```

#### Output and exit codes

Claude Code prints the file it validated, any errors and warnings with their paths, and a verdict line. The exit code follows the verdict:

| Exit code | Verdict line | Meaning |
| :- | :- | :- |
| `0` | `Validation passed` or `Validation passed with warnings` | The manifest loads. With `--strict`, no warnings either |
| `1` | `Validation failed` | An error |
| `1` | `Validation failed (--strict treats warnings as errors)` | A warning under `--strict` |
| `1` | A line that starts `Validation failed (--profile directory` | A failure in the [checks against Anthropic's directory](#check-a-plugin-against-anthropics-directory), such as a problem that would get a submission refused |
| `2` | `Unexpected error during validation: <reason>` | The validator itself failed, such as on an unreadable path |
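
Exit `1` points at the plugin and exit `2` at the validator run itself, so a CI job may want to report them differently. This is a minimal sketch. The `validate_for_ci` helper is hypothetical.

```bash theme={null}
# Hypothetical helper: tell a failing plugin from a failing validator.
validate_for_ci() {
  rc=0
  claude plugin validate "$1" --strict || rc=$?
  case "$rc" in
    0) echo "ok" ;;
    1) echo "fix the plugin" ;;
    2) echo "check the path or the environment" ;;
    *) echo "unexpected exit code $rc" ;;
  esac
  return "$rc"
}
```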

#### JSON validation report

With `--json`, `claude plugin validate` writes its report to stdout as one JSON object with these top-level fields:

* `success`: the same verdict the exit code gives
* `strict`: whether the run treated warnings as errors
* `target`: the resolved path Claude Code validated
* `directory`: the results of the [checks against Anthropic's directory](#check-a-plugin-against-anthropics-directory), or `null` when there was no plugin to check and you didn't pass `--profile directory`. Requires Claude Code v2.1.305 or later
* `manifest`: the manifest's own result, or `null` for a run without a manifest. For a [directory with both a marketplace file and a plugin manifest](#validate-a-directory), this field has the marketplace result, and the plugin's results go in `contents`
* `contents`: results for files with an error, warning, or note, each naming its `file` and carrying `errors`, `warnings`, and `notes` arrays
  * `gatingHooks`: whether each [mod](/docs/en/plugins/mods/overview) hook that can refuse an action, such as a `tool.call` hook, has a [`.catch` handler](/docs/en/plugins/mods/events#handle-a-hook-that-fails). Each item gives `module`, `pattern`, `hook`, and `hasCatch`. Requires Claude Code v2.1.290 or later
  * `modules`: one item per hooks module, with fields such as `hooks` and `uses`, or `null` when it's unknown which code loads. Requires Claude Code v2.1.326 or later
  * `wasm`: the WebAssembly each hooks module compiles. Requires Claude Code v2.1.326 or later
* `provides`: the plugin's components by kind, or `null` when the run can't list them. Requires Claude Code v2.1.326 or later
* `advice`: the [advice](#advice-on-the-readme) of the run. Each entry has `file`, `message`, and `installLine` fields: the README, the advice, and the line to paste. Requires Claude Code v2.1.295 or later
* `hosts`: the `named` hosts, plus the `unread` plugin parts that could reach other hosts, or `null` when the run can't list them. A plugin can reach hosts that aren't listed. Requires Claude Code v2.1.328 or later

On [exit `2`](#output-and-exit-codes), the command writes nothing to stdout. The error message goes to stderr.
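A script that reads the report should handle exit `2` first, because there is no JSON to parse. This is a minimal sketch, assuming `jq` is installed and `contents` is an array. The `summarize_validation` helper is hypothetical.

```bash theme={null}
# Hypothetical helper: print error and warning counts per file.
# Assumes jq is installed and `contents` is an array.
summarize_validation() {
  rc=0
  report=$(claude plugin validate "$1" --json) || rc=$?
  # Exit 2 leaves stdout empty
  if [ "$rc" -eq 2 ]; then
    echo "no report: the validator failed" >&2
    return 2
  fi
  printf '%s\n' "$report" | jq -r '.contents[]
    | "\(.file): \(.errors | length) errors, \(.warnings | length) warnings"'
  return "$rc"
}
```

Call it as `summarize_validation ./my-plugin`. The manifest's own result is in `manifest`, which this sketch doesn't print.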

#### Advice on the README

An `Advice` block in the output of `claude plugin validate` means a plugin's README has no line that installs the plugin from a marketplace, and it gives you a line to add. Advice isn't an error or a warning. It requires Claude Code v2.1.295 or later.

For example, validating the `acme-tools` marketplace's directory prints this advice for its `deploy-helper` plugin:

```text theme={null}
Validating marketplace manifest: /path/to/acme-tools/.claude-plugin/marketplace.json

ℹ Advice (does not change the verdict):

  ❯ /path/to/acme-tools/plugins/deploy-helper/README.md: This README has no line that installs "deploy-helper" from a marketplace. Add the install line, which works in one step on Claude Code 2.1.275 or later.
      /plugin install deploy-helper --marketplace acme/tools

✔ Validation passed
```

To clear the advice, paste the suggested line into the README it names, then run `claude plugin validate` again in your shell. The `Advice` block no longer appears.

If the suggested line holds the placeholder `<owner>/<repo>`, pasting it unchanged doesn't clear the advice. Get the real source first:

* **You validated the plugin's own directory**: when the plugin lives in a directory inside the marketplace's directory, validate the marketplace's directory instead. When the marketplace lists the plugin from somewhere else, such as a GitHub repository, fill in `<owner>/<repo>` yourself
* **You validated the marketplace's directory**: Claude Code fills in the source from the `origin` remote of the `.git` directory at the top of that directory. When it can't use that remote, such as when there is none, replace `<owner>/<repo>` with your marketplace's source yourself

An install line you already wrote counts when `plugin install`, or its short form `plugin i`, is followed on the same line by either of these. The `/plugin` and `claude plugin` spellings both count:

* `<plugin>@<marketplace>`, such as `/plugin install deploy-helper@acme-tools`
* The plugin's name and `--marketplace <source>`, such as `/plugin install deploy-helper --marketplace acme/tools`
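
The two accepted forms can be approximated with one pattern. This is a minimal sketch, not the validator's own match: it assumes the name directly follows `install` or `i` and holds no regular-expression characters. The `has_install_line` helper is hypothetical.

```bash theme={null}
# Hypothetical helper: succeed when the README has an install line.
# Assumes the plugin name directly follows `install` or `i`.
has_install_line() {
  readme="$1" name="$2"
  # [^ <] rejects the unfilled <owner>/<repo> placeholder
  grep -Eq "plugin (install|i) +${name}(@[^ ]+| +--marketplace +[^ <])" "$readme"
}
```

Call it as `has_install_line README.md deploy-helper`.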

## claude plugin marketplace commands

Run `claude plugin marketplace <subcommand>` from your shell to add, list, refresh, and remove the marketplaces you install plugins from.

* **Exit codes**: these subcommands follow the [exit-code convention](#claude-plugin-commands) of the plugin commands
* **Scopes**: their `--scope` flag has no `-s` short form

For what a marketplace is and how Claude Code caches it, see [Plugin loading reference](/docs/en/plugins/loading).

### plugin marketplace add

Add a marketplace from a GitHub repository, a git URL, a hosted `marketplace.json`, or a local path, and declare it in a settings file.

```bash theme={null}
claude plugin marketplace add <source> [options]
```

| Flag | Description |
| :- | :- |
| `--scope <scope>` | Settings file to declare the marketplace in: `user`, `project`, or `local`. Defaults to `user` |
| `--sparse <paths...>` | Limit the git checkout to these directories, for monorepos. `github` and `git` sources only |
| `--claudeai` | Read the argument as the name of a [marketplace hosted on claude.ai](/docs/en/plugins/install#add-from-claude-ai) instead of a source. Requires Claude Code v2.1.273 or later |
| `--json` | Print whether the command succeeded, and its message, as one JSON object on the last line of stdout, in the [JSON result format](#json-result-for-marketplace-commands). Has no effect with `--claudeai`. Requires Claude Code v2.1.287 or later |

`<source>` takes any of the forms in the table below, and its form decides the source type and how Claude Code fetches the marketplace. For the resulting source object, see the [marketplace reference](/docs/en/plugins/marketplace-reference#marketplace-sources).

| You type | Source type | How Claude Code fetches it |
| :- | :- | :- |
| `owner/repo`, `owner/repo#ref`, or `owner/repo@ref` | `github` | Clones the GitHub repository, pinned to `ref` when given. Owner and repo must follow GitHub naming rules |
| `user@host:path[.git][#ref]` | `git` | Clones over SSH |
| An `http://` or `https://` URL that ends in `.git[#ref]` or contains `/_git/`, such as `https://example.com/repo.git` | `git` | Clones the URL, including Azure DevOps URLs |
| `https://github.com/owner/repo` or `https://gitlab.com/namespace/project`, or the same over `http://` | `git` | Clones the URL after appending `.git` |
| Any other `http://` or `https://` URL, including a self-hosted git host without `.git` | `url` | Fetches the URL as a `marketplace.json`. To clone a repository there instead, append `.git` |
| `./path`, `../path`, `/path`, or `~/path` to a directory | `directory` | Reads the directory in place. On Windows, `.\`, `..\`, and `C:\` forms also work |
| The same path forms, to a `.json` file | `file` | Reads the file in place |

For a host whose clone URLs don't carry the `.git` suffix, such as AWS CodeCommit, add the marketplace as a git entry in [`extraKnownMarketplaces`](/docs/en/settings-reference#extraknownmarketplaces) instead. Claude Code clones a git entry whether or not its URL ends in `.git`.

Claude Code also clones a `gitlab.com` URL with nested subgroups, such as `https://gitlab.com/group/subgroup/project`.
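The source table can be sketched as pattern matching on the argument. This approximation isn't the command's parser: it skips Windows paths and GitHub naming rules, and it judges paths by their extension alone. The `marketplace_source_type` helper is hypothetical.

```bash theme={null}
# Hypothetical helper: guess the source type from the form of <source>.
# Approximation only: no Windows paths and no GitHub name validation.
marketplace_source_type() {
  case "$1" in
    ./*.json|../*.json|/*.json|\~/*.json) echo file ;;
    ./*|../*|/*|\~/*) echo directory ;;
    http://*|https://*)
      case "$1" in
        *.git|*.git\#*|*/_git/*) echo git ;;
        *://github.com/*/*|*://gitlab.com/*/*) echo git ;;
        *) echo url ;;
      esac ;;
    *@*:*) echo git ;;
    *)
      # Drop a #ref or @ref suffix, then require exactly owner/repo
      case "${1%%[#@]*}" in
        */*/*) echo invalid; return 1 ;;
        ?*/?*) echo github ;;
        *) echo invalid; return 1 ;;
      esac ;;
  esac
}
```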

Add a marketplace and share it with the project:

```bash theme={null}
claude plugin marketplace add your-org/your-marketplace --scope project
```

Claude Code prints `Successfully added marketplace: your-marketplace (declared in project settings)`, using the `name` from the marketplace's own manifest. A repeat add or an invalid source prints one of these results instead:

* **Marketplace already on disk**: the output is `Marketplace 'your-marketplace' already on disk — declared in project settings` and the exit code is `0`
* **Unrecognized source**: the output is `Invalid marketplace source format. Try: owner/repo, https://..., or ./path` and the exit code is `1`
* **Bare host such as `gitlab.example.com/team/plugins`**: the add fails as an invalid `owner/repo` shorthand, and the message tells you to add `https://` or use a local path
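
Because a repeat add exits `0`, a setup script can run the command every time and still stop on a bad source. This is a minimal sketch; the `add_marketplaces` helper is hypothetical.

```bash theme={null}
# Hypothetical helper: declare each source in project settings.
add_marketplaces() {
  for src in "$@"; do
    # A marketplace already on disk exits 0; an invalid source exits 1
    claude plugin marketplace add "$src" --scope project || return 1
  done
}
```

Call it as `add_marketplaces your-org/your-marketplace ./local-marketplace`.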

Add a [marketplace hosted on claude.ai](/docs/en/plugins/install#add-from-claude-ai) by the name printed in the `From claude.ai:` section of `claude plugin marketplace list`:

```bash theme={null}
claude plugin marketplace add --claudeai claudeai-organization-library
```

With `--claudeai`, the command refuses `--scope` and `--sparse`. The marketplace is hosted for your account, not declared in a settings file, so you can't share it through a project's `.claude/settings.json`.

### plugin marketplace list

List every marketplace you've added, with its source.

```bash theme={null}
claude plugin marketplace list [options]
```

| Flag | Description |
| :- | :- |
| `--json` | Print the list as JSON |

Claude Code prints `Configured marketplaces:` and one `Source:` line per marketplace, or `No marketplaces configured`.

With `--json`, Claude Code prints an array with one object per marketplace, carrying the fields below. Every field is a string.

| Field | Description |
| :- | :- |
| `name` | The marketplace's name |
| `source` | `github`, `git`, `url`, `directory`, `file`, or `claudeai` |
| `repo` | `owner/repo`. `github` sources only |
| `url` | The clone or fetch URL. `git` and `url` sources only |
| `path` | The local path. `directory` and `file` sources only |
| `ref` | The pinned branch, tag, or commit SHA. `github` and `git` sources, only when pinned |
| `installLocation` | Where Claude Code cached the marketplace |

An added [claude.ai marketplace](/docs/en/plugins/install#add-from-claude-ai) has no local clone, so its entry carries its claude.ai identifiers, `marketplaceId` and `organizationUuid`, in place of `installLocation`. It also carries `scope` when one is recorded, and `status`.

If your terminal sessions [sync plugins from your claude.ai account](/docs/en/plugins/loading#synced-plugins), the text listing ends with a `From claude.ai:` section. That section names the git-based and hosted marketplaces that claude.ai lists for your account and that you haven't added. The section requires Claude Code v2.1.273 or later.

To add a marketplace from that section, see [Add a marketplace from claude.ai](/docs/en/plugins/install#add-from-claude-ai).

The `--json` output covers configured marketplaces only and leaves the section out.
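Since `repo`, `url`, `path`, and `ref` depend on the source type, a script needs a fallback for each. This is a minimal sketch, assuming `jq` is installed. The `marketplace_summary` helper is hypothetical.

```bash theme={null}
# Hypothetical helper: print name, source, location, and ref per marketplace.
# Assumes jq is installed; prints "-" for a field that is absent.
marketplace_summary() {
  claude plugin marketplace list --json | jq -r '.[]
    | [.name, .source, (.repo // .url // .path // "-"), (.ref // "-")]
    | join(" ")'
}
```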

### plugin marketplace remove

Remove a marketplace's declaration from your settings. `rm` is an alias for `remove`.

> [!WARNING]
>
> When you remove a marketplace from the last scope that declares it, Claude Code also deletes its cache and uninstalls every plugin you installed from it. Where it can, it deletes those plugins' saved [options and secrets](/docs/en/plugins/manifest-reference#user-configuration) and [data](/docs/en/plugins/components#path-variables-and-persistent-data) too.
>
> To refresh a marketplace without losing its plugins, run `plugin marketplace update` instead.

```bash theme={null}
claude plugin marketplace remove <name> [options]
```

The `<name>` is the marketplace name that `plugin marketplace list` shows, not the source you passed to `add`.

| Flag | Description |
| :- | :- |
| `--scope <scope>` | Remove the declaration from one settings scope: `user`, `project`, or `local`. Without it, Claude Code removes the declaration from every scope |
| `--json` | Print whether the command succeeded, and its message, as one JSON object on the last line of stdout, in the [JSON result format](#json-result-for-marketplace-commands). Requires Claude Code v2.1.287 or later |

Remove a marketplace from every scope:

```bash theme={null}
claude plugin marketplace remove your-marketplace
```

Claude Code prints `Successfully removed marketplace: your-marketplace`. When the command uninstalls plugins, the output lists them under a line such as `Also uninstalled 2 plugins from this marketplace:`. To use one of them again, add the marketplace back and reinstall the plugin.

If `--scope` names a settings file that doesn't declare the marketplace, the command fails with `Marketplace 'your-marketplace' is not declared in project settings. Omit --scope to remove it from all scopes.`

### plugin marketplace update

Refresh one marketplace, or every marketplace, from its source to fetch new plugins and versions. A marketplace added with a branch or tag `ref` updates to the latest commit of that ref, not the repository's default branch.

```bash theme={null}
claude plugin marketplace update [name] [options]
```

| Flag | Description |
| :- | :- |
| `--json` | Print whether the command succeeded, and its message, as one JSON object on the last line of stdout, in the [JSON result format](#json-result-for-marketplace-commands). Without a name, the command refuses `--json` and exits `1`. Requires Claude Code v2.1.287 or later |

Refresh one marketplace:

```bash theme={null}
claude plugin marketplace update your-marketplace
```

Claude Code prints `Successfully updated marketplace: your-marketplace`. When you omit the name, it prints a count such as `Successfully updated 2 marketplaces`.
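Because `--json` needs a name, a script that wants a JSON result for several marketplaces can update them one at a time. This is a minimal sketch; the `update_marketplaces_json` helper is hypothetical.

```bash theme={null}
# Hypothetical helper: update each named marketplace, one JSON line apiece.
update_marketplaces_json() {
  failed=0
  for name in "$@"; do
    out=$(claude plugin marketplace update "$name" --json) || failed=1
    # The JSON result is the last line of stdout
    printf '%s\n' "$out" | tail -n 1
  done
  return "$failed"
}
```

Call it as `update_marketplaces_json your-marketplace acme-tools`.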

## /plugin in a session

In an interactive terminal session, `/plugin` opens the plugin panel. `/plugins` and `/marketplace` are aliases for `/plugin`.

In a `claude -p` run, Claude Code replies that `/plugin` isn't available in this environment.

For which surfaces have `/plugin`, how to install without it, and what each panel tab shows, see [Install and manage plugins](/docs/en/plugins/install).

A `<plugin>` is a plugin `name` or `name@marketplace`.

This table lists the `/plugin` commands for an interactive terminal session. For other subcommands, such as `update`, run `claude plugin` in your shell.

| Command | Aliases | What it does |
| :- | :- | :- |
| `/plugin` | | Opens the panel on the **Discover** tab |
| `/plugin help` | | Prints the list of `/plugin` subcommands inline. Requires Claude Code v2.1.337 or later |
| `/plugin list [--enabled\|--disabled]` | `ls` | Prints your marketplace-installed plugins inline, with version, scope, and status. A filter flag shows only that state. A plugin whose enable state hasn't been applied yet is marked `run /reload-plugins to apply` |
| `/plugin errors` | | Opens the **Errors** tab, in sessions where [`/notifications`](/docs/en/commands#all-commands) is available. Anywhere else it opens the panel on the **Discover** tab |
| `/plugin install` | `i` | Opens the **Discover** tab |
| `/plugin install <plugin>` | `i` | With `name` alone, opens the plugin's details in the **Discover** tab. If you type `name@marketplace`, the plugin [installs at user scope](/docs/en/plugins/install#install-a-plugin) on v2.1.339 or later |
| `/plugin install <git address>` | `i` | Installs the repository's plugin at user scope when you [type the command](/docs/en/plugins/install#install-from-a-git-address). With several plugins in the repository, lists their names instead. If you pass a path, you see [`Marketplace "<name>" not found`](/docs/en/plugins/troubleshooting#marketplace-not-found). Requires Claude Code v2.1.337 or later |
| `/plugin install <plugin> --marketplace <source>` | `i` | Adds the marketplace at `<source>` if you haven't added it yet, then installs the plugin or opens its details. See [Add a marketplace and install in one command](/docs/en/plugins/install#add-a-marketplace-and-install-in-one-command). Requires Claude Code v2.1.275 or later |
| `/plugin manage` | | Opens the **Installed** tab |
| `/plugin stats` | | Opens the **Stats** tab, in sessions where [`/skill-doctor`](/docs/en/skills#find-unused-skills) is available. Anywhere else it opens the panel on the **Discover** tab |
| `/plugin enable <plugin>` | | Opens the plugin on the **Installed** or **Built-in** tab and enables it |
| `/plugin disable <plugin>` | | Opens the plugin on the **Installed** or **Built-in** tab and disables it |
| `/plugin uninstall <plugin>` | | Opens the plugin on the **Installed** tab and uninstalls it |
| `/plugin configure <plugin>` | `config` | Opens the plugin's [`userConfig`](/docs/en/plugins/manifest-reference#user-configuration) dialog, or reports that the plugin declares none |
| `/plugin validate <path>` | | Prints the validation result inline |
| `/plugin tag [path] [--push] [--dry-run] [--force]` | | Creates the release tag as `claude plugin tag` does. Accepts `--push`, `--dry-run`, and `--force` or `-f`; with any other flag or an extra argument, Claude Code prints usage instead |
| `/plugin marketplace` | `market` | Does nothing visible. Pass `add`, `list`, `update`, or `remove` |
| `/plugin marketplace add [source]` | `market add` | With a source, adds it and reports the result. Without one, opens the **Add marketplace** input |
| `/plugin marketplace list` | `market list` | Prints your marketplace names inline |
| `/plugin marketplace update [name]` | `market update` | Opens the **Marketplaces** tab. With a name, refreshes that marketplace there |
| `/plugin marketplace remove [name]` | `market remove`, `market rm`, `marketplace rm` | Opens the **Marketplaces** tab. With a name, removes that marketplace there |

If you run `/plugin disable`, `/plugin uninstall`, or `/plugin configure` on a plugin that is neither built in nor listed on the **Installed** tab, you see a message ending in `installed in this project`.
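
Several commands in the table require a minimum Claude Code version. This minimal sketch checks the installed version from your shell. The function name `claude_at_least` is hypothetical, and the sketch assumes that `claude --version` prints a `MAJOR.MINOR.PATCH` number as the first field of its first line.

```shell theme={null}
# Hypothetical helper: succeeds when the installed version is at least $1.
claude_at_least() {
  # Assumption: the first field of `claude --version` is MAJOR.MINOR.PATCH.
  have=$(claude --version | awk 'NR == 1 { print $1 }')
  awk -v have="$have" -v want="$1" 'BEGIN {
    split(have, h, /[.]/)
    split(want, w, /[.]/)
    # Compare each part as a number, so 2.1.337 counts as newer than 2.1.40.
    for (i = 1; i <= 3; i++) {
      if (h[i] + 0 > w[i] + 0) exit 0
      if (h[i] + 0 < w[i] + 0) exit 1
    }
    exit 0
  }'
}
```

For example, `claude_at_least 2.1.337 || echo "update first"` warns you before you rely on `/plugin help`.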

## /reload-plugins

Apply pending plugin changes to the running session without restarting it. A change is pending when you installed, updated, enabled, disabled, or edited a plugin on disk after the session started.

When you close the `/plugin` panel with pending changes you made in it, Claude Code runs `/reload-plugins` for you. Run it yourself after plugin changes that happen outside the panel, such as a `claude plugin` command you ran in another terminal.

```text theme={null}
/reload-plugins [--force]
```

| Flag | Description |
| :- | :- |
| `--force` | Apply the reload even when it would invalidate the prompt cache. `force` without dashes works too |
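
A change made from another terminal stays pending until you reload, so a small wrapper can remind you. This is one possible sketch, and the name `plugin_then_remind` is hypothetical.

```shell theme={null}
# Hypothetical wrapper: runs a `claude plugin` subcommand, then prints a reminder.
plugin_then_remind() {
  # On failure, skip the reminder and pass the exit code through.
  claude plugin "$@" || return
  # Write to stderr so the command's own stdout stays clean for pipes.
  echo "Run /reload-plugins in any open Claude Code session to apply this change." >&2
}
```

For example, run `plugin_then_remind disable my-plugin@my-marketplace`, where both names are placeholders, then type `/reload-plugins` in the open session.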

### Reload summary

Claude Code reloads every active plugin and prints one summary line: `Reloaded: N plugins · N skills · N agents · N hooks · N plugin MCP servers · N plugin LSP servers`. In a session without an interactive terminal, the line omits the plugin MCP server count. When any plugin fails to load, the summary adds `N errors during load. Run /plugin for details.`

The skills count covers every skill a plugin provides, both its `commands/` entries and its `SKILL.md` skills. The agents count is the number of agents loaded in the session, including ones that don't come from plugins.
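
If you capture the summary line, you can read one count out of it. This minimal sketch assumes the line keeps the format shown above. The function name `reload_count` is hypothetical, and the numbers in the sample line are made up.

```shell theme={null}
# Hypothetical helper: prints the number before label $1 in summary line $2.
# Prints nothing when the label is absent.
reload_count() {
  # Keep the first "<number> <label>" match, then keep only the number.
  printf '%s\n' "$2" | grep -oE "[0-9]+ $1" | head -n 1 | cut -d ' ' -f 1
}

# Made-up sample that follows the documented format, without the MCP count.
summary='Reloaded: 2 plugins · 5 skills · 7 agents · 3 hooks · 2 plugin LSP servers'
reload_count skill "$summary"   # prints 5
```

Passing the label in the singular matches it as a prefix, so the sketch works whether or not the line pluralizes a count of one.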

### Dependencies installed during a reload

When a reloaded plugin is missing a [dependency](/docs/en/plugins/dependencies) that Claude Code can resolve, Claude Code installs it. If the reload applies, the summary includes `(+ N dependencies: <names>) resolved`. If Claude Code [doesn't apply the reload](#reloads-that-change-mcp-tools), or the summary shows `installed but not applied`, run `/reload-plugins --force`.

### Reloads that change MCP tools

When the reload would add or remove a plugin MCP server or the `LSP` tool, and that change would invalidate the [prompt cache](/docs/en/prompt-caching#enabling-or-disabling-a-plugin), Claude Code doesn't apply the reload. It prints a line such as `This reload changes MCP tools (<server>) — your next message will re-read the whole conversation instead of using the cache. Run /reload-plugins --force to apply.` Pass `--force` to apply it anyway.
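
Two messages on this page call for `--force`: the held reload and `installed but not applied`. This sketch detects either one in captured output. The name `needs_force` is hypothetical, and the sketch assumes the wording matches the messages quoted here.

```shell theme={null}
# Hypothetical helper: succeeds when reload output $1 asks for --force.
# Assumption: the messages keep the wording quoted on this page.
needs_force() {
  case "$1" in
    *"Run /reload-plugins --force to apply"*) return 0 ;;  # reload was held back
    *"installed but not applied"*) return 0 ;;             # dependencies still pending
    *) return 1 ;;
  esac
}
```

The helper only reports the condition. Forcing a held reload makes your next message re-read the whole conversation, so the choice is left to the caller.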

### Sessions without an interactive terminal

`/reload-plugins` also runs in sessions without an interactive terminal, such as the desktop app, the Agent SDK, and [non-interactive mode](/docs/en/headless) with `-p`. Requires Claude Code v2.1.260 or later.

In those sessions, the command runs only when you type it into the session yourself, such as in the `-p` prompt or the desktop app's prompt box. When it arrives another way, such as through [Remote Control](/docs/en/remote-control) or a message relayed from Slack, the command replies `/reload-plugins isn't available over a remote connection in this session.` and reloads nothing.

The reload in those sessions doesn't connect or disconnect plugin MCP servers. Those changes take effect in your next session.
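
Because the command runs from a `-p` prompt, one way to use it is as a quick load check, combined with [`--plugin-dir`](#flags-that-load-a-plugin-for-one-session). This is a sketch that assumes the summary is written to stdout. The name `plugin_loads_cleanly` is hypothetical.

```shell theme={null}
# Hypothetical helper: loads the plugin at path $1 and checks the reload summary.
plugin_loads_cleanly() {
  # Assumption: the summary goes to stdout. A nonzero exit is passed through.
  out=$(claude --plugin-dir "$1" -p "/reload-plugins") || return
  printf '%s\n' "$out"
  case "$out" in
    *"during load"*) return 1 ;;  # at least one plugin failed to load
    *"Reloaded:"*) return 0 ;;    # summary printed with no load errors
    *) return 1 ;;                # no summary, so treat it as a failure
  esac
}
```

Run it as `plugin_loads_cleanly ./my-plugin`. The reload covers every active plugin, so an error can come from a different plugin, and the check says nothing about plugin MCP servers.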

## Flags that load a plugin for one session

Two `claude` flags load a plugin for one session only, without installing it. Both are repeatable.

Plugin authors use them to test a plugin before publishing. For the load-edit-reload workflow, see [Develop without a marketplace](/docs/en/plugins/create#develop-without-a-marketplace).

| Flag | Description | Example |
| :- | :- | :- |
| `--plugin-dir <path>` | Load a plugin from a directory or `.zip` archive, or several from a [folder of plugins](/docs/en/plugins/create#load-a-folder-of-plugins). Each flag takes one path | `claude --plugin-dir ./my-plugin --plugin-dir ./other.zip` |
| `--plugin-url <url>` | Fetch a plugin `.zip` archive from a URL. Repeat the flag, or pass several URLs space-separated in one quoted value | `claude --plugin-url "https://example.com/a.zip https://example.com/b.zip"` |
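
Since both flags are repeatable, a script can add one flag per source. This minimal sketch assumes anything starting with `http://` or `https://` is a URL and anything else is a local path. The name `claude_with_plugins` is hypothetical.

```shell theme={null}
# Hypothetical wrapper: starts claude with one flag per plugin source.
claude_with_plugins() {
  remaining=$#
  while [ "$remaining" -gt 0 ]; do
    # Take the first source and append it to the end with its flag.
    src=$1
    shift
    case "$src" in
      # Assumption: an http(s) prefix marks a URL.
      http://* | https://*) set -- "$@" --plugin-url "$src" ;;
      *) set -- "$@" --plugin-dir "$src" ;;
    esac
    remaining=$((remaining - 1))
  done
  claude "$@"
}
```

For example, `claude_with_plugins ./my-plugin https://example.com/a.zip` runs `claude --plugin-dir ./my-plugin --plugin-url https://example.com/a.zip`. Rebuilding the argument list with `set --` keeps paths that contain spaces intact.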

A plugin that either flag loads is a session-only plugin. [`claude plugin list`](#plugin-list) shows it only when the same flag precedes the subcommand, as in `claude --plugin-dir ./my-plugin plugin list`. The plugin appears as `<name>@inline` under a heading that begins `Session-only plugins`, and `--json` reports its `scope` as `session`.
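
To confirm from a script that a local plugin is picked up, you can look for its `@inline` entry. This sketch assumes the plugin name contains only letters, digits, hyphens, and underscores, because it's used in a regular expression. The name `is_session_plugin` is hypothetical.

```shell theme={null}
# Hypothetical helper: succeeds when path $1 yields a session-only plugin named $2.
is_session_plugin() {
  # The flag must come before the `plugin list` subcommand.
  listing=$(claude --plugin-dir "$1" plugin list) || return
  # Assumption: $2 has no regex metacharacters. The leading group keeps
  # "my-plugin" from matching inside "not-my-plugin".
  printf '%s\n' "$listing" | grep -Eq "(^|[^[:alnum:]_-])$2@inline"
}
```

For example, `is_session_plugin ./my-plugin my-plugin && echo loaded`.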

When a session-only plugin shares a name with an installed plugin, Claude Code loads the session-only copy for that session and skips the installed one. The installed copy loads instead if you disabled the session-only copy with `claude plugin disable <name>@inline`, or if managed settings lock that plugin name. For the precedence, see [Plugin loading reference](/docs/en/plugins/loading#name-conflicts).
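
The name-conflict rule can be sketched as a small decision function. It models only the two conditions described here and isn't Claude Code's own logic. The name `loaded_copy` and its `yes` or `no` arguments are hypothetical.

```shell theme={null}
# Hypothetical model of the rule, for a name shared by both copies.
# $1: is <name>@inline disabled? (yes/no)
# $2: do managed settings lock the name? (yes/no)
loaded_copy() {
  if [ "$1" = yes ] || [ "$2" = yes ]; then
    echo installed
  else
    echo session-only
  fi
}

loaded_copy no no    # prints session-only
loaded_copy yes no   # prints installed
```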

An administrator can reject both flags, and folders named in the [`CLAUDE_CODE_PLUGIN_DIRS`](/docs/en/env-vars#variables) variable, with the managed [`disableSideloadFlags`](/docs/en/settings-reference#disablesideloadflags) setting. Claude Code then prints that the flag is disabled by your organization's managed settings and exits `1` without starting.
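
As a sketch of what that setting might look like, this writes a sample fragment to a local file. It assumes `disableSideloadFlags` takes a boolean, so check the settings reference before you deploy it. The file name is a placeholder, not the managed settings location.

```shell theme={null}
# Placeholder file name. Merge the key into your real managed settings instead.
# Assumption: disableSideloadFlags takes a boolean value.
cat > managed-settings.example.json <<'EOF'
{
  "disableSideloadFlags": true
}
EOF
```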

From the Agent SDK, the [`plugins`](/docs/en/agent-sdk/plugins) option is the equivalent of `--plugin-dir`.

## Next steps

* [Install and manage plugins](/docs/en/plugins/install): the same operations as steps, with what you see at each one
* [Plugin loading reference](/docs/en/plugins/loading): what each command changes on disk and which scope takes effect
* [Troubleshoot plugins](/docs/en/plugins/troubleshooting): install, marketplace, load, and validation error messages with their fixes
* [Plugin manifest reference](/docs/en/plugins/manifest-reference): the fields `claude plugin validate` checks