# Code intelligence plugins
Source: https://code.claude.com/docs/en/plugins/code-intelligence

Install a language server plugin so Claude sees type errors after edits and navigates code by symbol, and learn how to answer the LSP plugin recommendation dialog.

A code intelligence plugin gives Claude the same live diagnostics and go-to-definition that your editor has. Claude catches the type errors and missing imports its own edits introduce before you run your build, and it finds definitions and references by symbol instead of by text search.

Each plugin connects Claude Code to a language server for one language through the Language Server Protocol (LSP). You install the plugin from Anthropic's official marketplace and the language server binary on your machine.
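
You don't need to speak LSP yourself, but one message shows what a lookup by symbol means. This minimal sketch builds a go-to-definition request and frames it the way the LSP specification describes. It illustrates the protocol, not Claude Code's internals, and the helper names, file URI, and position are hypothetical.

```python
import json


def definition_request(request_id: int, uri: str, line: int, character: int) -> dict:
    """Hypothetical helper: ask where the symbol at a position is defined."""
    return {
        "jsonrpc": "2.0",
        "id": request_id,
        "method": "textDocument/definition",
        "params": {
            "textDocument": {"uri": uri},
            # LSP positions are zero-based.
            "position": {"line": line, "character": character},
        },
    }


def frame_message(message: dict) -> bytes:
    """Hypothetical helper: prefix a JSON-RPC message with the LSP header."""
    body = json.dumps(message).encode("utf-8")
    # Content-Length counts the bytes of the body, not its characters.
    header = f"Content-Length: {len(body)}\r\n\r\n".encode("ascii")
    return header + body


# Assumption: the URI and position below are made up for illustration.
framed = frame_message(definition_request(1, "file:///project/app.py", 9, 4))
print(framed.decode("utf-8"))
```

The request names a position rather than a search string, so the server resolves the symbol at that position. A real client sends an `initialize` request before any lookup.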

> [!NOTE]
>
> Code intelligence plugins work in terminal sessions. In [cloud sessions](/docs/en/claude-code-on-the-web), Claude Code doesn't start plugin language servers, so Claude gets no diagnostics or code navigation there. To write your own language server plugin, or to connect a language server that has no plugin, see [LSP servers in plugin components](/docs/en/plugins/components#lsp-servers).

To get started, find your language in the table under [Install a code intelligence plugin](#install-a-code-intelligence-plugin). The plugins in that table come from Anthropic's [official plugin marketplace](/docs/en/plugins/anthropic-marketplaces).

If you already saw an **LSP plugin recommendation** dialog, see [Accept or dismiss the recommendation dialog](#accept-or-dismiss-the-recommendation-dialog) for what each choice does.

## Install a code intelligence plugin

A code intelligence plugin tells Claude Code which command starts the language server and which file extensions it handles. Install the language server binary first, then the plugin, then confirm the server starts.

**1. Install the language server binary**

Install the binary for your language. The following table lists languages with their plugin and binary. If your language isn't listed, see [Add a language without an official plugin](#add-a-language-without-an-official-plugin).

| Language | Plugin | Binary |
| :- | :- | :- |
| C/C++ | [`clangd-lsp`](https://github.com/anthropics/claude-plugins-official/tree/main/plugins/clangd-lsp) | `clangd` |
| C# | [`csharp-lsp`](https://github.com/anthropics/claude-plugins-official/tree/main/plugins/csharp-lsp) | `csharp-ls`, a .NET tool |
| Go | [`gopls-lsp`](https://github.com/anthropics/claude-plugins-official/tree/main/plugins/gopls-lsp) | `gopls`, installed with `go install` |
| Java | [`jdtls-lsp`](https://github.com/anthropics/claude-plugins-official/tree/main/plugins/jdtls-lsp) | `jdtls`, from Eclipse JDT.LS |
| Kotlin | [`kotlin-lsp`](https://github.com/anthropics/claude-plugins-official/tree/main/plugins/kotlin-lsp) | `kotlin-lsp`, from JetBrains' Homebrew tap |
| Liquid | [`liquid-lsp`](https://github.com/Shopify/liquid-skills/tree/main/plugins/liquid-lsp) | `shopify`, from the Shopify CLI |
| Lua | [`lua-lsp`](https://github.com/anthropics/claude-plugins-official/tree/main/plugins/lua-lsp) | `lua-language-server`, from Homebrew, a Linux package manager, or its releases page |
| PHP | [`php-lsp`](https://github.com/anthropics/claude-plugins-official/tree/main/plugins/php-lsp) | `intelephense`, installed with npm |
| Python | [`pyright-lsp`](https://github.com/anthropics/claude-plugins-official/tree/main/plugins/pyright-lsp) | `pyright-langserver`, from the `pyright` package |
| Ruby | [`ruby-lsp`](https://github.com/anthropics/claude-plugins-official/tree/main/plugins/ruby-lsp) | `ruby-lsp`, a gem |
| Rust | [`rust-analyzer-lsp`](https://github.com/anthropics/claude-plugins-official/tree/main/plugins/rust-analyzer-lsp) | `rust-analyzer`, a rustup component |
| Swift | [`swift-lsp`](https://github.com/anthropics/claude-plugins-official/tree/main/plugins/swift-lsp) | `sourcekit-lsp`, included with the Swift toolchain |
| TypeScript and JavaScript | [`typescript-lsp`](https://github.com/anthropics/claude-plugins-official/tree/main/plugins/typescript-lsp) | `typescript-language-server`, installed with npm |

Anthropic maintains every plugin in the table except `liquid-lsp`, which Shopify maintains and the official marketplace lists.

To find the command that installs the binary, follow the plugin's link in the table to its README. For TypeScript, that command is `npm install -g typescript-language-server typescript`.

After you install the binary, confirm it's on the `PATH` of the shell you start `claude` from, for example with `which typescript-language-server`, or `Get-Command typescript-language-server` in PowerShell.
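
If you use several languages, you can run the same check for all of them at once. This minimal sketch uses `shutil.which` to list the binaries that aren't on your `PATH`. The plugin and binary names come from the table; `missing_binaries` is a hypothetical helper.

```python
import shutil
from typing import Iterable, Optional

# A subset of the table: plugin name -> language server binary.
PLUGIN_BINARIES = {
    "gopls-lsp": "gopls",
    "pyright-lsp": "pyright-langserver",
    "rust-analyzer-lsp": "rust-analyzer",
    "typescript-lsp": "typescript-language-server",
}


def missing_binaries(plugins: Iterable[str], path: Optional[str] = None) -> list:
    """Hypothetical helper: return the binaries that can't be found.

    With path=None, shutil.which searches the PATH this process inherited.
    """
    binaries = [PLUGIN_BINARIES[plugin] for plugin in plugins]
    return [b for b in binaries if shutil.which(b, path=path) is None]


for binary in missing_binaries(PLUGIN_BINARIES):
    print(f"not on PATH: {binary}")
```

Run the script from the shell you start `claude` from, so that both see the same `PATH`.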

**2. Install the plugin**

To install the plugin in VS Code or the desktop app, follow [Install a plugin](/docs/en/plugins/install#install-a-plugin).

In a terminal, run `claude`. Paste this command at its prompt and replace `typescript-lsp` with your language's plugin:

```
/plugin install typescript-lsp@claude-plugins-official
```

In the panel that opens, select **Install for you (user scope)**. The install is done when you see `Plugin is now active.`

To fix an install error, search for its message in [Troubleshoot plugins](/docs/en/plugins/troubleshooting).

**3. Confirm the server starts**

The language server starts the first time Claude edits a file with one of the plugin's extensions. To see it work, ask Claude to introduce a type error in a file of that language and then fix it. Check the conversation for a diagnostics line:

* **A diagnostics line appears**: `Found N new diagnostic issues in M files (ctrl+o to expand)` under the edit that introduced the error means the server started.
* **No diagnostics line appears**: run `/plugin` and open the **Errors** tab. A row reading `Executable not found in $PATH: "<binary>"` names the binary to install. If the tab has no such row, see [Troubleshoot code intelligence](#troubleshoot-code-intelligence).

After you install a missing binary, Claude Code tries to start the server again the next time Claude edits a matching file. If you installed the binary into a directory that isn't on the `PATH` of the shell you started `claude` from, start a new session from a shell whose `PATH` includes that directory.
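
As an example of a test edit, assuming you installed `pyright-lsp`, you could ask Claude to write a file like this one. The names are hypothetical. The last assignment contains a deliberate type error that a type checker should flag even though the file runs.

```python
def count_lines(text: str) -> int:
    """Hypothetical function: return the number of lines in text."""
    return len(text.splitlines())


# Deliberate type error: an int is assigned to a variable annotated as str.
# Python ignores the annotation at run time, so the script still runs.
total: str = count_lines("first\nsecond")
print(total)  # prints 2
```

Have Claude make the edit rather than saving the file yourself, because Claude's edit is what starts the server. Changing the annotation to `total: int` fixes the error.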

## See what Claude gains

With a language server running, Claude gains diagnostics and code navigation:

* **Diagnostics after edits**: after Claude edits or writes files the server handles, Claude receives the errors and warnings the server reports. Without running a compiler, Claude sees any type error, missing import, or syntax error it introduced.
* **Code navigation**: Claude has an `LSP` tool that looks up symbols through the server. The tool is read-only. For what Claude can look up with the tool, see [LSP tool behavior](/docs/en/tools-reference#lsp-tool-behavior).
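
One way a language server reports errors and warnings is the LSP `textDocument/publishDiagnostics` notification. This minimal sketch shows what such a notification carries and turns it into readable lines. It follows the LSP specification and isn't Claude Code's implementation; the helper name, output format, and sample diagnostic are hypothetical.

```python
# DiagnosticSeverity values from the LSP specification.
SEVERITY = {1: "error", 2: "warning", 3: "information", 4: "hint"}


def format_diagnostics(notification: dict) -> list:
    """Hypothetical helper: render each diagnostic as one line of text."""
    params = notification["params"]
    lines = []
    for diagnostic in params["diagnostics"]:
        start = diagnostic["range"]["start"]
        # Severity is optional in the specification.
        severity = SEVERITY.get(diagnostic.get("severity"), "unspecified")
        # Convert zero-based LSP positions to the one-based form editors show.
        location = f"{params['uri']}:{start['line'] + 1}:{start['character'] + 1}"
        lines.append(f"{location} {severity}: {diagnostic['message']}")
    return lines


# Assumption: this notification is made up, not captured from a real server.
sample = {
    "jsonrpc": "2.0",
    "method": "textDocument/publishDiagnostics",
    "params": {
        "uri": "file:///project/app.py",
        "diagnostics": [
            {
                "range": {
                    "start": {"line": 2, "character": 7},
                    "end": {"line": 2, "character": 15},
                },
                "severity": 1,
                "message": "unresolved import",
            }
        ],
    },
}

print("\n".join(format_diagnostics(sample)))
# prints file:///project/app.py:3:8 error: unresolved import
```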

### Read the diagnostics yourself

When Claude's edit introduces issues in a file the server handles, the conversation shows only the `Found N new diagnostic issues` summary. To read the issues themselves, press **Ctrl+O**.

## Accept or dismiss the recommendation dialog

If a language server binary is already on your `PATH` and the plugin that uses it isn't installed, Claude Code offers to install the plugin for you in a dialog titled **LSP plugin recommendation**.

### When the recommendation dialog appears

The **LSP plugin recommendation** dialog can appear after Claude edits a file. These conditions affect whether it appears and which plugin it offers:

* **A plugin matches the file**: one of the marketplaces you've added, or the official marketplace Claude Code registered for you, lists a code intelligence plugin for that file's extension, and the plugin's binary is installed.
* **Official first**: when more than one marketplace offers a plugin for the extension, the dialog offers the official marketplace's plugin.
* **Once per session**: the dialog appears at most once in a session, for the first matching file Claude edits.
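
These conditions can be sketched as a filter followed by a preference for the official marketplace. This is a rough model of the behavior described here, not Claude Code's implementation. The `Listing` type, the `recommend` function, and the `team-marketplace` entry are hypothetical.

```python
from dataclasses import dataclass
from pathlib import PurePath
from typing import Optional

OFFICIAL = "claude-plugins-official"


@dataclass(frozen=True)
class Listing:
    """Hypothetical record of one plugin in one marketplace."""

    name: str
    marketplace: str
    extensions: tuple
    binary: str


def recommend(
    edited_file: str,
    listings: list,
    installed_plugins: set,
    binaries_on_path: set,
    shown_this_session: bool,
) -> Optional[Listing]:
    """Hypothetical model: pick the plugin to offer, or None for no dialog."""
    if shown_this_session:  # At most one dialog per session.
        return None
    suffix = PurePath(edited_file).suffix
    matches = [
        listing
        for listing in listings
        if suffix in listing.extensions
        and listing.binary in binaries_on_path
        and listing.name not in installed_plugins
    ]
    # False sorts before True, so official listings come first.
    matches.sort(key=lambda listing: listing.marketplace != OFFICIAL)
    return matches[0] if matches else None


listings = [
    Listing("go-tools", "team-marketplace", (".go",), "gopls"),  # hypothetical
    Listing("gopls-lsp", OFFICIAL, (".go",), "gopls"),
]
choice = recommend("cmd/main.go", listings, set(), {"gopls"}, False)
print(choice.name)  # prints gopls-lsp
```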

### Respond to the recommendation dialog

The **LSP plugin recommendation** dialog names the plugin and offers these choices:

* **Yes, install**: Claude Code installs the plugin for your user account. If you see `restart to apply`, start a new session to load the language server.
* **Not now**: the dialog closes, and a later session can offer the plugin again. Pressing **Esc** does the same.
* **Never for this plugin**: the dialog stops appearing for that plugin.
* **Disable all LSP recommendations**: the dialog stops appearing for every language.

If you don't choose an option, Claude Code closes the dialog after 30 seconds and counts it as ignored. The count carries across sessions. After five ignored dialogs, Claude Code stops recommending plugins, as if you'd chosen **Disable all LSP recommendations**.
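
The effect of each response on later dialogs can be sketched as a small piece of saved state. This is a rough model with hypothetical names, not Claude Code's implementation.

```python
from dataclasses import dataclass, field

IGNORE_LIMIT = 5  # Ignored dialogs before recommendations stop.


@dataclass
class RecommendationState:
    """Hypothetical model of the state that carries across sessions."""

    disabled: bool = False
    ignored_count: int = 0
    never_plugins: set = field(default_factory=set)

    def record(self, response: str, plugin_id: str) -> None:
        if response == "never":
            self.never_plugins.add(plugin_id)
        elif response == "disable_all":
            self.disabled = True
        elif response == "timed_out":
            self.ignored_count += 1

    def can_offer(self, plugin_id: str) -> bool:
        if self.disabled or self.ignored_count >= IGNORE_LIMIT:
            return False
        return plugin_id not in self.never_plugins


state = RecommendationState()
plugin = "typescript-lsp@claude-plugins-official"
for _ in range(IGNORE_LIMIT):
    state.record("timed_out", plugin)
print(state.can_offer(plugin))  # prints False
```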

### Turn recommendations back on

The **LSP plugin recommendation** dialog stops appearing for every language after you choose **Disable all LSP recommendations** or ignore it five times, and for one plugin after you choose **Never for this plugin**. How you turn it back on depends on why it stopped:

* **Disabled or ignored five times**: remove the `lspRecommendationDisabled` and `lspRecommendationIgnoredCount` keys from `~/.claude.json`, Claude Code's own configuration file.
* **Never for this plugin**: remove the plugin's `name@marketplace` ID from the `lspRecommendationNeverPlugins` list in the same file.
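
You can make both changes in a text editor. As a minimal sketch of the same edits in a script, this hypothetical helper backs up the file and then removes the entries. It assumes the three keys sit at the top level of the JSON file.

```python
import json
import shutil
from pathlib import Path
from typing import Optional


def reenable_recommendations(config_path: Path, plugin_id: Optional[str] = None) -> None:
    """Hypothetical helper: clear the entries that suppress the dialog."""
    # Keep a copy of the original next to it, with ".bak" appended to the name.
    shutil.copy2(config_path, config_path.with_name(config_path.name + ".bak"))

    config = json.loads(config_path.read_text(encoding="utf-8"))
    # Assumption: these keys are at the top level of the file.
    config.pop("lspRecommendationDisabled", None)
    config.pop("lspRecommendationIgnoredCount", None)
    never_plugins = config.get("lspRecommendationNeverPlugins", [])
    if plugin_id in never_plugins:
        never_plugins.remove(plugin_id)

    text = json.dumps(config, indent=2, ensure_ascii=False)
    config_path.write_text(text + "\n", encoding="utf-8")
```

Call it as `reenable_recommendations(Path.home() / ".claude.json", "typescript-lsp@claude-plugins-official")`. It's safest to exit running Claude Code sessions first, in case one of them writes to the file at the same time.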

## Troubleshoot code intelligence

The plugins troubleshooting page covers the symptoms specific to code intelligence plugins under [Language server doesn't start, uses too much memory, or reports wrong diagnostics](/docs/en/plugins/troubleshooting#language-server-doesnt-start):

* **The language server doesn't start**: you see `Executable not found in $PATH` in the **Errors** tab of `/plugin`, or Claude never reports diagnostics for the language.
* **High memory use**: memory use increases while the server indexes the project.
* **False positive diagnostics in a monorepo**: diagnostics report imports as unresolved even though the imports are valid.

## Add a language without an official plugin

If your language isn't in the [table of official plugins](#install-a-code-intelligence-plugin), you can still connect a language server:

1. Write a plugin with an `.lsp.json` file that names the server command and the file extensions it handles.
2. Load the plugin with [`--plugin-dir`](/docs/en/plugins/cli-reference#flags-that-load-a-plugin-for-one-session) or publish it to a marketplace.
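
The first step can be sketched as a script that writes a minimal plugin directory. The helper is hypothetical. The `.claude-plugin/plugin.json` manifest path and the `command` and `extensionToLanguage` field names are assumptions here, so check them against the plugin components reference before you rely on them.

```python
import json
from pathlib import Path


def write_lsp_plugin(root: Path, language: str, command: str, extension: str) -> None:
    """Hypothetical helper: write a minimal language server plugin under root."""
    # Assumption: the manifest lives here and a name is enough to load it.
    manifest_dir = root / ".claude-plugin"
    manifest_dir.mkdir(parents=True, exist_ok=True)
    manifest = {"name": root.name}
    (manifest_dir / "plugin.json").write_text(
        json.dumps(manifest, indent=2) + "\n", encoding="utf-8"
    )

    # Assumption: these field names match the .lsp.json format.
    servers = {
        language: {
            "command": command,  # Binary that must be on your PATH.
            "extensionToLanguage": {extension: language},
        }
    }
    (root / ".lsp.json").write_text(
        json.dumps(servers, indent=2) + "\n", encoding="utf-8"
    )
```

For example, assuming the Zig language server `zls` is installed, `write_lsp_plugin(Path("zig-lsp"), "zig", "zls", ".zig")` creates a `zig-lsp` directory (a hypothetical plugin name) that you can load with `claude --plugin-dir ./zig-lsp`.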

For the file's fields and a worked example, see [LSP servers in plugin components](/docs/en/plugins/components#lsp-servers).

## Next steps

* [LSP servers in plugin components](/docs/en/plugins/components#lsp-servers): write the `.lsp.json` for a language server that has no official plugin
* [Install and manage plugins](/docs/en/plugins/install): scopes, updates, and uninstalling
* [Troubleshoot plugins](/docs/en/plugins/troubleshooting): load errors beyond the language-server ones on this page
* [Find plugins in the official marketplace](/docs/en/plugins/anthropic-marketplaces#find-plugins-in-the-official-marketplace): where to browse the rest of the official marketplace