# Add components to a plugin
Source: https://code.claude.com/docs/en/plugins/components

Add skills, hooks, MCP servers, and other component types to a Claude Code plugin, with an example of each that passes validation.

A Claude Code plugin is built from components, such as skills, agents, hooks, and MCP servers. Each component has a default location in the plugin (a folder or a file), an optional manifest key in `.claude-plugin/plugin.json` that replaces or adds to that location, and a name the user sees. For each key's full field table, see the [manifest reference](/docs/en/plugins/manifest-reference#fields).

Use this page to add a component to a plugin that already loads.

After you add a component, run `/reload-plugins` in a running session or start a new one so Claude Code loads it. To check the component's file before loading it, run [`claude plugin validate .`](/docs/en/plugins/cli-reference#plugin-validate) in your shell from the plugin directory.

> [!NOTE]
>
> These cases are covered on other pages:
>
> * **Building your first plugin**: start with [Create a plugin](/docs/en/plugins/create)
> * **Installing someone else's plugin**: see [Install plugins](/docs/en/plugins/install)
> * **Your plugin's users are on claude.ai or in Cowork**: a different set of components loads there. See [Plugin structure and testing](https://claude.com/docs/plugins/build) and the [component support table](https://claude.com/docs/plugins/platform-support#compare-component-support-by-app)

## Explore the plugin directory

This section walks through an example plugin, `my-plugin`, that has these components in their default locations:

* A review skill and an `about` command
* A security-review subagent
* A hook that formats files after Claude edits them, and the `scripts/` folder that holds the script it calls
* A log monitor
* An output style and a color theme
* A route-audit workflow
* A `hello-plugin` executable
* A local MCP server and a Go language server

Each file is the smallest valid example of its format, meant to show the shape rather than to be useful: a real skill or agent carries full instructions and often supporting files, and a real hook or monitor does real work. The sections under [Add each kind of component](#add-each-kind-of-component) use the same files as their examples and link to fuller ones.
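
To see the whole layout on disk, a minimal sketch like this one creates an empty placeholder for each file. The file names `commands/about.md`, `output-styles/terse.md`, and `workflows/audit-routes.js` are assumptions inferred from the names those components load under:

```bash theme={null}
#!/bin/bash
# Create an empty placeholder for each my-plugin file in its default location.
# Assumed file names: about.md, terse.md, audit-routes.js.
for f in .claude-plugin/plugin.json skills/review/SKILL.md commands/about.md \
  agents/security-reviewer.md hooks/hooks.json scripts/format.sh \
  monitors/monitors.json output-styles/terse.md themes/dracula.json \
  workflows/audit-routes.js bin/hello-plugin .mcp.json .lsp.json server.js; do
  mkdir -p "my-plugin/$(dirname "$f")"  # parent folder, if any
  touch "my-plugin/$f"                  # leaves existing content untouched
done

# The hook script and the bin/ tool both need the executable bit.
chmod +x my-plugin/scripts/format.sh my-plugin/bin/hello-plugin
```

The placeholders are empty, so fill in or delete each one before you load the plugin.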

The [manifest](/docs/en/plugins/manifest-reference) is the `plugin.json` file in a plugin's `.claude-plugin/` directory. It contains the plugin's metadata and the `userConfig` values that Claude Code prompts the user for. The manifest is optional: Claude Code loads a plugin without one. If you include it, only `name` is required. In this one, `description` is the text users see for the plugin in `/plugin`, and `version` keeps users on that version until you change it:

```json theme={null}
{
  "name": "my-plugin",
  "version": "1.0.0",
  "description": "Review, formatting, and database tools for this team"
}
```

A [skill](/docs/en/skills) is a `SKILL.md` file. Save each skill in its own directory under `skills/`. Claude reads every skill's `description`, and when the user's request matches one (here, a request to review a pull request), Claude loads the skill's instructions and follows them. The user can also run this skill directly as `/my-plugin:review`:

```markdown theme={null}
---
description: Reviews a pull request for style and test coverage. Use when asked to review code.
---

Review the changed files. Report style problems first, then missing tests.
```

A command is a single Markdown file the user runs by name. Commands are the older format: a skill runs by name the same way and can also carry supporting files in its own directory, so write new ones as skills and keep `commands/` for files you already have. This file, `commands/about.md`, becomes `/my-plugin:about` and takes the same frontmatter as a skill:

```markdown theme={null}
---
description: Summarize the repository
---

Summarize what this repository does in three sentences.
```

A [subagent](/docs/en/sub-agents) is a separate assistant, with its own instructions and its own context window, that Claude can delegate a task to and get a result back from. Each Markdown file under `agents/` defines one: the frontmatter names it and says when to use it, and the body is its system prompt. This one is named `my-plugin:security-reviewer`, and the user can invoke it with `@agent-my-plugin:security-reviewer`:

```markdown theme={null}
---
name: security-reviewer
description: Reviews code changes for security issues. Use after edits to authentication or input handling.
model: sonnet
---

You are a security reviewer. Read the changed files and report injection, authentication, and secrets-handling risks.
```

A [hook](/docs/en/hooks-guide) runs an action automatically at a point in Claude Code's lifecycle, such as after every file edit. The action can be a shell command, an HTTP request, an MCP tool call, a prompt to a model, or a subagent. Save the plugin's hooks in `hooks/hooks.json` at the plugin root. This one runs the plugin's `scripts/format.sh` after Claude writes or edits a file:

```json theme={null}
{
  "hooks": {
    "PostToolUse": [
      {
        "matcher": "Write|Edit",
        "hooks": [
          {
            "type": "command",
            "command": "\"${CLAUDE_PLUGIN_ROOT}/scripts/format.sh\""
          }
        ]
      }
    ]
  }
}
```

A monitor is a shell command that Claude Code starts in the background when the session starts and keeps running until the session ends. What it prints reaches Claude as notifications. A `when` field can instead start it the first time a named skill runs. Save monitors in `monitors/monitors.json`. This one tails an error log:

```json theme={null}
[
  {
    "name": "error-log",
    "command": "tail -F ./logs/error.log",
    "description": "Application error log"
  }
]
```

A plugin can include [output styles](/docs/en/output-styles), which change how Claude formats and phrases its replies. Save each output style as `output-styles/<name>.md`. This one appears in `/output-style` as `my-plugin:terse`:

```markdown theme={null}
---
name: terse
description: Answer in as few words as possible
keep-coding-instructions: true
---

Keep every reply short. Skip preambles and summaries.
```

A plugin can include [color themes](/docs/en/terminal-config#create-a-custom-theme) for the Claude Code interface. Save each theme as `themes/<slug>.json`. This one appears in `/theme` as `Dracula`, marked as coming from `my-plugin`:

```json theme={null}
{
  "name": "Dracula",
  "base": "dark",
  "overrides": {
    "claude": "#bd93f9",
    "error": "#ff5555"
  }
}
```

The `workflows/` folder holds [workflow](/docs/en/workflows) `.js` files: a `meta` block, then a script body that orchestrates several subagents. This one runs as `/my-plugin:audit-routes`:

```javascript theme={null}
export const meta = {
  name: 'audit-routes',
  description: 'Audit every route handler for missing auth checks',
}

const found = await agent('List every .ts file under src/routes/.', {
  schema: { type: 'object', required: ['files'], properties: { files: { type: 'array', items: { type: 'string' } } } },
})

const audits = await pipeline(found.files, file =>
  agent(`Audit ${file} for missing authentication checks.`, { label: file }),
)

return audits.filter(Boolean)
```

`bin/` is how a plugin ships a command-line tool. While the plugin is enabled, Claude Code puts this folder on the `PATH` of the shell it runs commands in, so Claude, or a skill's instructions, can run the tool by name without the user installing anything. With this [executable](#executables) in place, `hello-plugin` is a command Claude can run:

```bash theme={null}
#!/bin/bash
echo "hello from my-plugin"
```

The hook in `hooks/hooks.json` runs the script at `${CLAUDE_PLUGIN_ROOT}/scripts/format.sh`. The hook finds the script by that path, so the folder name `scripts/` is only a convention.

This script uses [`jq`](https://jqlang.org/) to read the edited file's path from the hook's input, then formats that file with Prettier:

```bash theme={null}
#!/bin/bash
# Read the hook's JSON input from stdin; --ignore-unknown skips file types Prettier can't format.
f=$(jq -r '.tool_input.file_path') && npx prettier --write --ignore-unknown "$f"
```

An [MCP server](/docs/en/mcp) gives Claude tools from an external system. Declare it in `.mcp.json` at the plugin root. This one starts a local server from a script inside the plugin, and appears in `/mcp` as `plugin:my-plugin:db`:

```json theme={null}
{
  "mcpServers": {
    "db": {
      "command": "node",
      "args": ["${CLAUDE_PLUGIN_ROOT}/server.js"]
    }
  }
}
```

An LSP server gives Claude [diagnostics and code navigation](/docs/en/plugins/code-intelligence) for a language. Declare the server in `.lsp.json` at the plugin root. This one connects the Go language server for `.go` files:

```json theme={null}
{
  "gopls": {
    "command": "gopls",
    "args": ["serve"],
    "extensionToLanguage": {
      ".go": "go"
    }
  }
}
```

## Add each kind of component

Each section below covers one kind of component: where its files go in the plugin, an example that passes validation, what the user sees once the plugin loads, and the manifest key that changes the default location. Add the ones your plugin needs; none is required.

### Skills

A [skill](/docs/en/skills) is a `SKILL.md` file that Claude can load when its description matches the task. The user can also run it as a command. Save each skill in its own directory under `skills/`:

```text theme={null}
my-plugin/
├── .claude-plugin/
│   └── plugin.json
└── skills/
    └── review/
        └── SKILL.md
```

Give the `SKILL.md` a `description` so Claude knows when to use it:

```markdown skills/review/SKILL.md theme={null}
---
description: Reviews a pull request for style and test coverage. Use when asked to review code.
---

Review the changed files. Report style problems first, then missing tests.
```

After you load the plugin, `/my-plugin:review` runs the skill. The command name and who can invoke it follow these rules:

* **Command name**: `/<plugin>:<directory>`, so `skills/review/SKILL.md` in `my-plugin` is `/my-plugin:review`. If you set `name` in the frontmatter, it replaces the last segment and the plugin prefix stays. See [how a skill gets its command name](/docs/en/skills#how-a-skill-gets-its-command-name)
* **Who invokes it**: Claude, the user, or both, controlled by frontmatter. See [Control who invokes a skill](/docs/en/skills#control-who-invokes-a-skill)

You can also place skills outside the default `skills/` directory:

* **Additional directories**: list them in the `skills` manifest key. They add to the default `skills/` scan rather than replacing it, unlike `commands` and `agents`
* **A single skill at the plugin root**: with no `skills/` directory and no `skills` manifest key, a `SKILL.md` at the plugin root loads as one skill. Set `name` in its frontmatter, because otherwise a marketplace install names the skill after its [cache directory](/docs/en/plugins/loading#find-plugins-on-disk) rather than your plugin
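
As a sketch of the first option, this builds a plugin with an additional skills directory. The `extra-skills/` folder and `changelog` skill are hypothetical, and the array-of-paths form for `skills` is an assumption, so check it against the [manifest reference](/docs/en/plugins/manifest-reference#fields):

```bash theme={null}
#!/bin/bash
# Build in a scratch directory so no existing manifest is overwritten.
root=$(mktemp -d)/my-plugin
mkdir -p "$root/.claude-plugin" "$root/extra-skills/changelog"

# Assumption: "skills" accepts an array of plugin-relative paths.
cat > "$root/.claude-plugin/plugin.json" <<'EOF'
{
  "name": "my-plugin",
  "skills": ["./extra-skills"]
}
EOF

# Hypothetical skill stored outside the default skills/ directory.
cat > "$root/extra-skills/changelog/SKILL.md" <<'EOF'
---
description: Drafts a changelog entry. Use when asked to summarize recent changes.
---

List the user-facing changes, newest first.
EOF

echo "$root"
```

Because the key adds to the default scan, any skills under `skills/` should keep loading alongside this one.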

To include instructions in a plugin, write them as a skill. Claude Code doesn't load a `CLAUDE.md` at the plugin root, and `claude plugin validate` warns `CLAUDE.md at the plugin root is not loaded as project context`.

If a rule must hold every time, such as [blocking edits to protected files](/docs/en/hooks-guide#block-edits-to-protected-files), add it to the plugin as a [hook](#hooks). To choose between a hook and a skill, see the Hook vs Skill tab under [Compare similar features](/docs/en/features-overview#compare-similar-features). If you also publish an MCP server, see [Choose between plugin skills and MCP skills](/docs/en/mcp#choose-between-plugin-skills-and-mcp-skills) to decide where each skill goes.

For frontmatter fields and supporting files, see [Skills](/docs/en/skills).

### Commands

A command is a single Markdown file the user runs by name, such as `/my-plugin:about`.

> [!NOTE]
>
> Commands are the older format, and [skills](#skills) supersede them for new work. A skill runs by name the same way, and it can also carry supporting files in its directory. Keep `commands/` for files you're moving over from `.claude/commands/`.

Save a command at `commands/<file>.md` and it becomes `/<plugin>:<file>`. A subdirectory adds a segment, so `commands/db/migrate.md` is `/my-plugin:db:migrate`.
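
The path-to-name rule can be sketched as a small function. `command_name` is a hypothetical helper for predicting names, not part of Claude Code:

```bash theme={null}
#!/bin/bash
# Hypothetical helper: predict the slash command for a file under commands/.
command_name() {
  plugin=$1
  rel=${2#commands/}  # drop the leading folder
  rel=${rel%.md}      # drop the extension
  # Each remaining path separator becomes a colon.
  printf '/%s:%s\n' "$plugin" "$(printf '%s' "$rel" | tr '/' ':')"
}

command_name my-plugin commands/about.md       # /my-plugin:about
command_name my-plugin commands/db/migrate.md  # /my-plugin:db:migrate
```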

Command files take the same frontmatter as skills.

#### Define commands in the manifest

Use the `commands` manifest key only if you want to keep command files somewhere other than `commands/`, or to define a short command inside `plugin.json` without a separate Markdown file. When you set the key, Claude Code reads it instead of scanning `commands/`. The key takes a path, an array of paths, or an object that maps each command name to either a `source` file or inline `content`.

This manifest defines `/my-plugin:about` inline, with no Markdown file:

```json .claude-plugin/plugin.json theme={null}
{
  "name": "my-plugin",
  "commands": {
    "about": {
      "content": "Summarize what this repository does in three sentences.",
      "description": "Summarize the repository"
    }
  }
}
```

Load the plugin and run `/my-plugin:about` in the session to confirm it loaded.
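
The object form can also mix inline commands with `source` files. In this sketch, the `migrate` command and the `ops/` folder are hypothetical, and it assumes `source` takes a plugin-relative path:

```bash theme={null}
#!/bin/bash
# Build in a scratch directory so no existing manifest is overwritten.
root=$(mktemp -d)/my-plugin
mkdir -p "$root/.claude-plugin" "$root/ops"

# Hypothetical command file kept outside commands/.
cat > "$root/ops/migrate.md" <<'EOF'
---
description: Plan a database migration
---

List the pending migrations and the order to apply them.
EOF

# Assumption: "source" is a path relative to the plugin root.
cat > "$root/.claude-plugin/plugin.json" <<'EOF'
{
  "name": "my-plugin",
  "commands": {
    "about": {
      "content": "Summarize what this repository does in three sentences.",
      "description": "Summarize the repository"
    },
    "migrate": { "source": "./ops/migrate.md" }
  }
}
EOF

echo "$root"
```

Since the key replaces the `commands/` scan, list every command you want to keep.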

For the full key syntax, see [`commands`](/docs/en/plugins/manifest-reference#commands).

### Agents

A [subagent](/docs/en/sub-agents) is a separate assistant, with its own instructions and context window, that Claude can delegate a task to. Each Markdown file under `agents/` defines one:

```markdown agents/security-reviewer.md theme={null}
---
name: security-reviewer
description: Reviews code changes for security issues. Use after edits to authentication or input handling.
model: sonnet
---

You are a security reviewer. Read the changed files and report injection, authentication, and secrets-handling risks.
```

This agent is named `my-plugin:security-reviewer`, and the user can [invoke it explicitly](/docs/en/sub-agents#invoke-subagents-explicitly) with `@agent-my-plugin:security-reviewer`. The name form is `<plugin>:<name>`, where `<name>` comes from the frontmatter `name` field, or from the file name when that field is missing.

The `agents` manifest key replaces the `agents/` scan.

#### Organize agents in subfolders

You can put plugin agent files in subfolders of `agents/`. Claude Code [loads them recursively](/docs/en/sub-agents#choose-the-subagent-scope) and joins the plugin name, each subfolder name, and the file name with colons to form the agent's scoped name. For example, `agents/review/security.md` in a plugin named `my-plugin` loads as `my-plugin:review:security`. Two settings change that name:

* Frontmatter `name`: it replaces only the file name, so `name: audit` in `agents/review/security.md` loads as `my-plugin:review:audit`
* Manifest [`agents`](/docs/en/plugins/manifest-reference#fields) field: a file you list there loads without subfolder names, so `"agents": "./custom/review/security.md"` loads as `my-plugin:security`
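
For files found by the `agents/` scan, the naming rule can be sketched as follows. `agent_name` is a hypothetical helper, and it doesn't model files listed in the manifest:

```bash theme={null}
#!/bin/bash
# Hypothetical helper: agent_name <plugin> <path under agents/> [frontmatter name]
agent_name() {
  plugin=$1
  rel=${2#agents/}  # drop the leading folder
  rel=${rel%.md}    # drop the extension
  if [ -n "${3:-}" ]; then
    # A frontmatter name replaces only the file name; subfolders stay.
    case $rel in
      */*) rel=${rel%/*}/$3 ;;
      *) rel=$3 ;;
    esac
  fi
  printf '%s:%s\n' "$plugin" "$(printf '%s' "$rel" | tr '/' ':')"
}

agent_name my-plugin agents/review/security.md        # my-plugin:review:security
agent_name my-plugin agents/review/security.md audit  # my-plugin:review:audit
```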

#### Frontmatter fields in plugin agents

A plugin agent's frontmatter follows these rules:

* **Supported fields**: `name`, `description`, `model`, `effort`, `maxTurns`, `autoCompactWindow`, `tools`, `disallowedTools`, `skills`, `memory`, `background`, `omitClaudeMd`, `isolation`, `color`, and the `cacheTtl` key of `experimental`. The only valid `isolation` value is `"worktree"`. See [supported frontmatter fields](/docs/en/sub-agents#supported-frontmatter-fields) for what each one does
* **Ignored fields**: `permissionMode`, `hooks`, `mcpServers`, and `initialPrompt`. An agent file can't add hooks or MCP servers on its own, so add those as plugin [hooks](#hooks) and [MCP servers](#mcp-servers) instead
* **A `name` longer than 256 characters**: Claude Code ignores it and names the agent after its file, as it does when the field is missing
* **Frontmatter that doesn't parse**: the agent can still load, with every field ignored. It's then named after the file, and its description reads `Agent from my-plugin plugin`. Run [`claude plugin validate`](/docs/en/plugins/cli-reference#plugin-validate) in your shell to find these files
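
When you move an existing agent into a plugin, a quick check for the ignored fields can save confusion. This is a rough sketch: `ignored_fields` and the sample agent are hypothetical, and it matches top-level keys line by line rather than parsing YAML:

```bash theme={null}
#!/bin/bash
# Hypothetical helper: print frontmatter lines that a plugin agent ignores.
ignored_fields() {
  # n counts "---" delimiters, so n == 1 means inside the frontmatter.
  awk '/^---$/ { n++; next }
       n == 1 && /^(permissionMode|hooks|mcpServers|initialPrompt):/' "$1"
}

# Hypothetical agent that mixes supported fields with one ignored field.
sample=$(mktemp)
cat > "$sample" <<'EOF'
---
name: refactorer
description: Refactors code in an isolated worktree.
isolation: worktree
permissionMode: plan
---

You refactor code without changing its behavior.
EOF

ignored_fields "$sample"  # permissionMode: plan
```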

For what each field does and the precedence rules, see [Subagents](/docs/en/sub-agents#supported-frontmatter-fields).

### Hooks

A [hook](/docs/en/hooks-guide) runs an action automatically at a point in Claude Code's lifecycle, such as after every file edit. The action can be a shell command, an HTTP request, an MCP tool call, a prompt to a model, or a subagent. Save the plugin's hooks in `hooks/hooks.json` at the plugin root, under a top-level `"hooks"` key, in the same shape as the `hooks` object in `settings.json`. That lets you copy in an existing settings hook unchanged.

This hook runs a bundled script after every `Write` or `Edit`:

```json hooks/hooks.json theme={null}
{
  "hooks": {
    "PostToolUse": [
      {
        "matcher": "Write|Edit",
        "hooks": [
          {
            "type": "command",
            "command": "\"${CLAUDE_PLUGIN_ROOT}/scripts/format.sh\""
          }
        ]
      }
    ]
  }
}
```

Save the script at `scripts/format.sh` and make it executable with `chmod +x scripts/format.sh`.

Load the plugin and ask Claude to edit a file. A `PostToolUse` hook that exits 0 shows nothing in the transcript, so confirm it ran with [debug logging](/docs/en/hooks#debug-hooks) or by what the script itself changes.
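
One way to leave visible evidence is a script that records its input each time it runs. In this sketch, `scripts/log-hook.sh` and `hook.log` are hypothetical names, and the sample payload includes only the `tool_input.file_path` field:

```bash theme={null}
#!/bin/bash
# Run from the plugin directory. log-hook.sh and hook.log are hypothetical names.
mkdir -p scripts
cat > scripts/log-hook.sh <<'EOF'
#!/bin/bash
# Append the hook's stdin payload, plus a newline, to a log file.
mkdir -p "$CLAUDE_PLUGIN_DATA"
{ cat; echo; } >> "$CLAUDE_PLUGIN_DATA/hook.log"
EOF
chmod +x scripts/log-hook.sh

# Simulate one hook run with a trimmed payload and a scratch data directory.
data=$(mktemp -d)
printf '%s' '{"tool_input":{"file_path":"src/app.ts"}}' |
  CLAUDE_PLUGIN_DATA="$data" ./scripts/log-hook.sh
cat "$data/hook.log"
```

Point a hook's `command` at the script temporarily, and each new entry in `hook.log` confirms a run.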

Hooks in `hooks/hooks.json` and in the `hooks` manifest key both load. For every event and its payload, see [Hook events](/docs/en/hooks#hook-events).

When another enabled plugin has the same name, only one of the two registers its `hooks/hooks.json` hooks, and the other's are left out. See [Hooks when two enabled plugins share a name](/docs/en/plugins/loading#hooks-when-two-enabled-plugins-share-a-name) for which one wins, and for the note in `/plugin` that tells you.

To write hooks as JavaScript functions that run inside Claude Code and can draw in its interface, list a module file under a `modules` key in the same `hooks/hooks.json`. A plugin with such a module is called a mod. See [Create a mod](/docs/en/plugins/mods/create).

#### When plugin hooks fire

A plugin's hooks don't wait for one of the plugin's skills or commands to be used. Claude Code registers them when a session loads the plugin, and they fire on their events from then on. To limit when a hook runs, narrow its `matcher`.

If a hook never fires, see [hooks that don't fire](/docs/en/plugins/troubleshooting#failed-to-load-hooks-from-and-hooks-that-dont-fire).

#### Environment, quoting, and matching MCP tools

The hook's environment, the quoting of `${CLAUDE_PLUGIN_ROOT}`, and matchers for the plugin's own MCP tools work as follows:

* **Environment**: every hook process receives `CLAUDE_PLUGIN_ROOT` and `CLAUDE_PLUGIN_DATA` in its environment, plus `CLAUDE_PLUGIN_OPTION_<KEY>` for each [user configuration](#user-configuration) value, so your script can read them from there
* **Quoting**: when `command` has no `args`, it runs through a shell, so wrap the `${CLAUDE_PLUGIN_ROOT}` path in double quotes, as the `hooks/hooks.json` example under [Hooks](#hooks) does, to keep the expanded path one shell word. When you pass `args` instead, each element is passed as one argument with no shell and needs no quoting. See [exec form and shell form](/docs/en/hooks#exec-form-and-shell-form)
* **Matching the plugin's own MCP tools**: a tool from an [MCP server this plugin declares](#mcp-servers) is named `mcp__plugin_<plugin>_<server>__<tool>`, so write that full name in the matcher. A matcher on the server name alone never fires. See [Match MCP tools](/docs/en/hooks#match-mcp-tools)
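
This sketch first shows why an unquoted path breaks in shell form, then writes a hook that uses `args` and matches one of the plugin's own MCP tools. The sample path, `count_words`, and `scripts/check-query.js` are hypothetical, and it assumes the `db` server exposes a `query` tool:

```bash theme={null}
#!/bin/bash
# Hypothetical helper: print how many arguments the shell passed.
count_words() { echo $#; }

path="/tmp/my plugins/my-plugin/scripts/format.sh"  # hypothetical path with a space
count_words $path    # 2: the unquoted path splits at the space
count_words "$path"  # 1: the quoted path stays one word

# Exec form needs no quoting. check-query.js and the query tool are assumptions.
root=$(mktemp -d)/my-plugin
mkdir -p "$root/hooks"
cat > "$root/hooks/hooks.json" <<'EOF'
{
  "hooks": {
    "PreToolUse": [
      {
        "matcher": "mcp__plugin_my-plugin_db__query",
        "hooks": [
          {
            "type": "command",
            "command": "node",
            "args": ["${CLAUDE_PLUGIN_ROOT}/scripts/check-query.js"]
          }
        ]
      }
    ]
  }
}
EOF
```

The quoted `'EOF'` delimiter keeps `${CLAUDE_PLUGIN_ROOT}` literal in the file instead of letting your shell expand it.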

### MCP servers

An MCP server gives Claude tools from an external system. Declare it in `.mcp.json` at the plugin root, in the same shape as a [project `.mcp.json`](/docs/en/mcp#project-scope). This `.mcp.json` declares one server named `db`:

```json .mcp.json theme={null}
{
  "mcpServers": {
    "db": {
      "command": "node",
      "args": ["${CLAUDE_PLUGIN_ROOT}/server.js"]
    }
  }
}
```

You can also omit the `mcpServers` wrapper and put `db` at the top level of the file.
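
A minimal sketch of that unwrapped form, written to a scratch directory (an assumption here, so an existing `.mcp.json` isn't overwritten):

```bash theme={null}
#!/bin/bash
# Assumption: a scratch directory stands in for the plugin root.
root=$(mktemp -d)

# Same db server, with no mcpServers wrapper around it.
cat > "$root/.mcp.json" <<'EOF'
{
  "db": {
    "command": "node",
    "args": ["${CLAUDE_PLUGIN_ROOT}/server.js"]
  }
}
EOF

cat "$root/.mcp.json"
```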

Load the plugin and run `/mcp` to confirm the server appears as `plugin:my-plugin:db`.

`claude plugin validate` checks `.mcp.json` and reports an error for any server entry that Claude Code would drop at load time. This check requires Claude Code v2.1.281 or later.

For where a bad entry shows up at load time, see [MCP servers that don't start](/docs/en/plugins/troubleshooting#invalid-mcp-server-config-for-and-mcp-servers-that-dont-start).

The `mcpServers` manifest key takes an inline server map, a path to a JSON file, or an array of those. When a manifest server has the same name as one in `.mcp.json`, the manifest server replaces it.
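
As a sketch of the array form, this manifest combines a file path with an inline map. `config/extra-servers.json`, the `cache` server, `cache.js`, and `DB_READ_ONLY` are hypothetical:

```bash theme={null}
#!/bin/bash
# Build in a scratch directory so no existing manifest is overwritten.
root=$(mktemp -d)/my-plugin
mkdir -p "$root/.claude-plugin" "$root/config"

# Hypothetical extra server kept in its own file.
cat > "$root/config/extra-servers.json" <<'EOF'
{
  "mcpServers": {
    "cache": { "command": "node", "args": ["${CLAUDE_PLUGIN_ROOT}/cache.js"] }
  }
}
EOF

# The inline db entry replaces a db server in .mcp.json. DB_READ_ONLY is hypothetical.
cat > "$root/.claude-plugin/plugin.json" <<'EOF'
{
  "name": "my-plugin",
  "mcpServers": [
    "./config/extra-servers.json",
    {
      "db": {
        "command": "node",
        "args": ["${CLAUDE_PLUGIN_ROOT}/server.js"],
        "env": { "DB_READ_ONLY": "1" }
      }
    }
  ]
}
EOF

echo "$root"
```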

#### Reach users on claude.ai and Cowork

A local stdio server, such as the `db` server under [MCP servers](#mcp-servers), runs in Claude Code and in a Cowork session on your machine in the Claude Desktop app, but not on claude.ai. To reach users there too, reference a remote server by its `https://` URL. Both claude.ai and Cowork offer that server to the user as a connector, as [Bundle an MCP connector with its skill](https://claude.com/docs/plugins/build#bundle-an-mcp-connector-with-its-skill) shows.

#### Server names, tool names, and reloads

The server's names, variable substitution, and reload behavior follow these rules:

* **Server name**: `plugin:<plugin>:<server>`, so the `db` server in `my-plugin` is `plugin:my-plugin:db` in `/mcp`. Use the same form to name the server in an [`mcp_tool` hook](/docs/en/hooks#mcp-tool-hook-fields)
* **Tool names**: `mcp__plugin_<plugin>_<server>__<tool>`, so a `query` tool on that `db` server is `mcp__plugin_my-plugin_db__query`. That is the name to use in [permission rules](/docs/en/permissions) and [hook matchers](#hooks)
* **Substitution**: `${CLAUDE_PLUGIN_ROOT}` and the other [path variables](#path-variables-and-persistent-data) are substituted in `command`, `args`, and `env`. No quoting is needed in `args`, because each element is passed as one argument
* **Reload**: when the user runs `/reload-plugins` and [the reload applies](/docs/en/plugins/cli-reference#reloads-that-change-mcp-tools), a server whose configuration is unchanged keeps its connection. A server whose configuration changed reconnects, and one you removed disconnects
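
The two name forms are easy to mix up, so this sketch builds both. The helper functions are hypothetical, and they assume the plugin, server, and tool names are used as-is:

```bash theme={null}
#!/bin/bash
# Hypothetical helpers. Assumption: names need no escaping or normalization.

# Name shown in /mcp and used in mcp_tool hooks.
mcp_server_name() { printf 'plugin:%s:%s\n' "$1" "$2"; }

# Name used in permission rules and hook matchers.
mcp_tool_name() { printf 'mcp__plugin_%s_%s__%s\n' "$1" "$2" "$3"; }

mcp_server_name my-plugin db      # plugin:my-plugin:db
mcp_tool_name my-plugin db query  # mcp__plugin_my-plugin_db__query
```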

#### Include a packaged MCPB server

The `mcpServers` key also accepts a packaged server as an [MCPB file](https://github.com/modelcontextprotocol/mcpb), whose extension is `.mcpb` or the older `.dxt`. Point the key at the file, as a path inside the plugin or an `https://` URL:

```json .claude-plugin/plugin.json theme={null}
{
  "name": "my-plugin",
  "mcpServers": "./servers/db.mcpb"
}
```

The server takes its name from the `name` in the bundle's manifest.

A bundle's own manifest can declare settings the server needs from the user in a `user_config` block. A bundled server with a required setting that has no saved value doesn't start. The `/plugin` **Errors** tab shows `Bundled MCP server "<name>" was not started: it needs configuration`.

Users supply the values in one of two ways:

* **In `/plugin`**: for a plugin from a marketplace, select it on the **Installed** tab and choose **Configure**
* **At install, from the shell**: pass [`--config <server>.<key>=<value>`](/docs/en/plugins/cli-reference#plugin-install) to `claude plugin install`. This requires Claude Code v2.1.285 or later and works only for a bundle packaged inside the plugin
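
For the shell route, a sketch might look like this. It assumes a marketplace named `my-marketplace`, a bundle whose manifest `name` is `db`, and a `host` setting in its `user_config`, all of which are hypothetical:

```bash theme={null}
#!/bin/bash
# Hypothetical wrapper. my-marketplace, db, and host are assumed names.
install_with_db_host() {
  # The key is <server>.<key>, where <server> is the bundle's manifest name.
  claude plugin install my-plugin@my-marketplace --config "db.host=$1"
}
```

Call it as `install_with_db_host localhost`.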

For transports and authentication, see [MCP](/docs/en/mcp#plugin-provided-mcp-servers).

### LSP servers

An LSP server gives Claude diagnostics and code navigation for a language. If an [official code intelligence plugin](/docs/en/plugins/code-intelligence) already covers your language, install that instead of writing one. Otherwise declare the server in `.lsp.json` at the plugin root:

```json .lsp.json theme={null}
{
  "gopls": {
    "command": "gopls",
    "args": ["serve"],
    "extensionToLanguage": {
      ".go": "go"
    }
  }
}
```

The file maps each server name directly to its configuration, with no wrapper object around the map. `command` is the binary's name, with its arguments in `args`. `extensionToLanguage` needs at least one extension, each starting with `.`.

An invalid `.lsp.json` file still passes the `claude plugin validate` command. To check the file, load the plugin and open the `/plugin` **Errors** tab. If any entry is invalid, you see `Invalid LSP server config for ".lsp.json"` and Claude Code skips the file.

Your plugin configures the connection but doesn't install the server binary, and each file extension gets one server:

* **Missing binary**: Claude Code starts `command` by name from the user's `PATH`. When the binary isn't there, the server fails to start and `claude --debug` logs `LSP server <name> failed to start`
* **Extension conflicts**: when two enabled servers claim the same extension, the first registered handles those files and the other isn't used for them, whether the servers come from one plugin or two. The `/plugin` **Errors** tab shows the warning `LSP server "<name>" is not used for <ext> files`

The `lspServers` manifest key takes the same map inline, a path to a JSON file, or an array of those, and its servers add to the ones in `.lsp.json`. When a manifest server has the same name as one in `.lsp.json`, the manifest server replaces it.

For `transport`, timeouts, restarts, and the other fields, see [`lspServers`](/docs/en/plugins/manifest-reference#lspservers).

Have the server send its log output to stderr, not stdout. Claude Code reads a server's stdout as protocol messages only, and accepts message headers up to 64 KiB and a message body up to 32 MiB.

Claude Code disconnects a server that exceeds either limit or writes non-protocol output to stdout, and counts the disconnect as a crash for `restartOnCrash` and `maxRestarts`. When you run with `--debug`, Claude Code writes an error naming the cause to the debug log.
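
To illustrate the split between the two streams, this sketch frames a message with the Language Server Protocol's `Content-Length` header on stdout and keeps logging on stderr. `log` and `send` are hypothetical helpers, not a working server:

```bash theme={null}
#!/bin/bash
# Hypothetical helpers that keep logs and protocol output on separate streams.

# Logs go to stderr, so they never reach the protocol stream.
log() { printf '%s\n' "$*" >&2; }

# Only framed messages go to stdout: a header, a blank line, then the body.
send() {
  len=$(printf '%s' "$1" | wc -c | tr -d ' ')  # body length in bytes
  printf 'Content-Length: %s\r\n\r\n%s' "$len" "$1"
}

log "replying to request 1"
send '{"jsonrpc":"2.0","id":1,"result":null}'
```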

#### Configure a slow language server

If your language server starts slowly, omit `startupTimeout` from the server's [`.lsp.json` or `lspServers` entry](/docs/en/plugins/manifest-reference#lspservers) and set `requestTimeout` higher than the time the server takes to answer the initialize request. If you don't set `requestTimeout`, requests time out after `60000` milliseconds. What happens during a slow startup depends on whether you set `startupTimeout`:

* **Unset**: requests wait for the server. If it takes longer than `requestTimeout` to start, Claude's [LSP tool](/docs/en/tools-reference#lsp-tool-behavior) calls return an `is still starting` error right away until it's ready.
* **Set**: if the server doesn't start within `startupTimeout`, the waiting request fails and Claude Code stops the server. Claude Code restarts it on the next request, up to `maxRestarts` times, which is three by default. If the last restart also times out, or if you set `restartOnCrash` to `false`, the server stays stopped until you run `/reload-plugins`.
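
A minimal sketch of the recommended setup, reusing the `gopls` entry. The `180000` value is an assumption for a server that answers initialize in under three minutes, so measure your own:

```bash theme={null}
#!/bin/bash
# A scratch directory stands in for the plugin root.
root=$(mktemp -d)

# No startupTimeout, so requests wait for the server.
# Assumption: 180000 ms exceeds the server's initialize time.
cat > "$root/.lsp.json" <<'EOF'
{
  "gopls": {
    "command": "gopls",
    "args": ["serve"],
    "extensionToLanguage": { ".go": "go" },
    "requestTimeout": 180000
  }
}
EOF

cat "$root/.lsp.json"
```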

### Executables

Files in `bin/` at the plugin root are on the `PATH` of the Bash tool's shell while the plugin is enabled, so Claude can run them as bare commands. A command that Claude runs with the [PowerShell tool](/docs/en/tools-reference#powershell-tool) outside the [sandbox](/docs/en/sandboxing) finds them on its `PATH` too, but a sandboxed PowerShell command doesn't. Add an executable script:

```bash bin/hello-plugin theme={null}
#!/bin/bash
echo "hello from my-plugin"
```

Make it executable with `chmod +x bin/hello-plugin` and load the plugin. When you ask Claude to run `hello-plugin`, the Bash tool result shows the script's output.

Plugin `bin/` directories come after the user's own `PATH` entries, so a plugin can't shadow `git`, `ls`, or another system command.
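
You can reproduce that lookup order in any shell. In this sketch, a scratch directory stands in for the plugin's `bin/`, and `resolve` is a hypothetical helper:

```bash theme={null}
#!/bin/bash
# Assumption: a scratch directory stands in for the plugin's bin/.
bin=$(mktemp -d)
printf '#!/bin/bash\necho "plugin ls"\n' > "$bin/ls"
printf '#!/bin/bash\necho "hello from my-plugin"\n' > "$bin/hello-plugin"
chmod +x "$bin/ls" "$bin/hello-plugin"

# Hypothetical helper: look up a name with bin/ appended to PATH, in a subshell.
resolve() { ( PATH="$PATH:$bin"; command -v "$1" ); }

resolve ls            # the system ls, because earlier PATH entries win
resolve hello-plugin  # the copy in bin/, if nothing earlier has that name
```

A distinctive name such as `hello-plugin` avoids a collision that would hide your tool.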

claude.ai and Cowork don't install a plugin that has a top-level `bin/` directory, including one you [distribute through claude.ai organization settings](https://claude.com/docs/plugins/org-sync#keep-executables-out-of-the-top-level-bin-directory).

### Themes and output styles

A plugin can include color themes and output styles. Both appear in the same pickers as the user's own. For either one, setting the manifest key replaces the folder scan.

| Component | Save as | Format | Appears in | Manifest key |
| :- | :- | :- | :- | :- |
| Theme | `themes/<slug>.json` | The [custom theme file](/docs/en/terminal-config#create-a-custom-theme) format users write in `~/.claude/themes/` | `/theme`, under the file's `name` | `experimental.themes` |
| Output style | `output-styles/<name>.md` | The [custom output style](/docs/en/output-styles#create-a-custom-output-style) format, with `name` and `description` frontmatter | `/output-style`, as `<plugin>:<name>` | `outputStyles` |

Plugin themes are read-only, so when a user edits one in `/theme`, the edit is saved as a copy in their own themes directory.

This theme recolors the prompt accent and error text on the dark preset:

```json themes/dracula.json theme={null}
{
  "name": "Dracula",
  "base": "dark",
  "overrides": {
    "claude": "#bd93f9",
    "error": "#ff5555"
  }
}
```
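
To keep these files elsewhere, a manifest might set both keys as in this sketch. The `ui/` folders are hypothetical, and the directory-path value for each key is an assumption to check against the [manifest reference](/docs/en/plugins/manifest-reference#fields):

```bash theme={null}
#!/bin/bash
# Build in a scratch directory so no existing manifest is overwritten.
root=$(mktemp -d)/my-plugin
mkdir -p "$root/.claude-plugin" "$root/ui/themes" "$root/ui/styles"

# Assumption: both keys accept a directory path. The ui/ folders are hypothetical.
cat > "$root/.claude-plugin/plugin.json" <<'EOF'
{
  "name": "my-plugin",
  "outputStyles": "./ui/styles",
  "experimental": { "themes": "./ui/themes" }
}
EOF

echo "$root"
```

With both keys set, files left in `themes/` and `output-styles/` are no longer scanned.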

### Channels

A [channel](/docs/en/channels) lets an outside system such as a chat app send messages into a session. In a plugin, a channel is one of the plugin's MCP servers plus a `channels` entry that binds to that server and can prompt for its own configuration. This manifest binds a channel to a `telegram` server and asks for a bot token:

```json .claude-plugin/plugin.json theme={null}
{
  "name": "my-plugin",
  "mcpServers": {
    "telegram": {
      "command": "node",
      "args": ["${CLAUDE_PLUGIN_ROOT}/server.js"],
      "env": { "BOT_TOKEN": "${user_config.bot_token}" }
    }
  },
  "channels": [
    {
      "server": "telegram",
      "userConfig": {
        "bot_token": {
          "type": "string",
          "title": "Bot token",
          "description": "Telegram bot token",
          "sensitive": true
        }
      }
    }
  ]
}
```

`server` must match a key in `mcpServers`. The per-channel `userConfig` takes the same shape as the [top-level `userConfig` key](#user-configuration).

For what the server must implement and how users enable a channel plugin, see [Package as a plugin](/docs/en/channels-reference#package-as-a-plugin) in the channels reference. For the field table, see [`channels`](/docs/en/plugins/manifest-reference#channels).

### Monitors

A monitor is a shell command that runs in the background for the whole session. What it prints reaches Claude as notifications, so Claude can react to a log or a status change without being asked to watch it. Save the entries in `monitors/monitors.json`:

```json monitors/monitors.json theme={null}
[
  {
    "name": "error-log",
    "command": "tail -F ./logs/error.log",
    "description": "Application error log"
  }
]
```

The command runs in a shell, in the session's current working directory. It runs with your full user permissions and outside the [sandbox](/docs/en/sandboxing).

These limits apply to where a monitor starts, what its command can reference, and when it stops:

* **Interactive sessions**: plugin monitors don't start in non-interactive mode with the `-p` flag
* **Minimum version**: on Amazon Bedrock, Claude Platform on AWS, Google Cloud's Agent Platform, or Microsoft Foundry, or with `DISABLE_TELEMETRY` or `CLAUDE_CODE_DISABLE_NONESSENTIAL_TRAFFIC` set, monitors require Claude Code v2.1.310 or later. The requirement applies when [feature-flag fetching](/docs/en/env-vars#features-that-need-feature-flag-fetching) is off
* **No user configuration**: `command` gets the [path variables](#path-variables-and-persistent-data) and `${ENV_VAR}` from the environment, but never `${user_config.*}`. A monitor that references one doesn't start, and monitor processes don't receive `CLAUDE_PLUGIN_OPTION_<KEY>` either
* **Disabling mid-session**: if you disable a plugin mid-session, Claude Code doesn't stop monitors that are already running. They stop when the session ends
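
Because a monitor can't read `${user_config.*}`, an environment variable is one way to make it configurable. In this sketch, `APP_LOG` is a hypothetical variable the user sets before starting Claude Code, and the `ERROR` filter is an assumption about the log format:

```bash theme={null}
#!/bin/bash
# A scratch directory stands in for the plugin root.
root=$(mktemp -d)/my-plugin
mkdir -p "$root/monitors"

# APP_LOG is hypothetical. --line-buffered makes grep emit each match right away.
cat > "$root/monitors/monitors.json" <<'EOF'
[
  {
    "name": "app-errors",
    "command": "tail -F \"${APP_LOG}\" | grep --line-buffered ERROR",
    "description": "ERROR lines from the application log"
  }
]
EOF

cat "$root/monitors/monitors.json"
```

Filtering in the command keeps routine log lines from reaching Claude as notifications.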

The `experimental.monitors` manifest key takes the same array inline or a path to a JSON file, and is read instead of `monitors/monitors.json`.

For the `when` trigger and the other fields, see [`monitors`](/docs/en/plugins/manifest-reference#monitors).

## Ask the user for configuration values

Declare the values your plugin needs from the user in the `userConfig` manifest key, so users don't edit `settings.json` themselves. Each option appears in a dialog with its `title` as the label and its `description` beneath it.

Set `"sensitive": true` for a token or password. The dialog then masks the input, and the value is stored in [Claude Code's credential store](/docs/en/settings-reference#pluginconfigs) rather than `settings.json`.

This manifest asks for an endpoint and a token:

```json .claude-plugin/plugin.json theme={null}
{
  "name": "my-plugin",
  "userConfig": {
    "api_url": {
      "type": "string",
      "title": "API URL",
      "required": true,
      "description": "Base URL of your team's API"
    },
    "api_token": {
      "type": "string",
      "title": "API token",
      "required": true,
      "description": "Token for your team's API",
      "sensitive": true
    }
  }
}
```

### When the configuration dialog appears

The configuration dialog opens when the user does either of the following in a session:

* Installs the plugin with `/plugin` or `/plugin install`, and an option marked `required` has no `default` value and isn't set yet
* Enables the plugin from the **Installed** tab in `/plugin`, and any option isn't set yet

To open the same dialog at any time, the user runs `/plugin configure <plugin>@<marketplace>`.

After the user installs the plugin from the VS Code extension's [plugins dialog](/docs/en/plugins/install#configure-a-plugin-in-vs-code), a form asks for unset options that are marked `required` and have no `default` value.

The `claude plugin install` shell command never prompts for `userConfig` values. To set values from the shell, pass each one as `--config KEY=VALUE` when you install, or pipe a JSON object to [`claude plugin configure --values-stdin`](/docs/en/plugins/cli-reference#plugin-configure) afterward.
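
The two approaches can be combined, as in this minimal sketch for the `api_url` and `api_token` options. The `install_my_plugin` wrapper and the `my-plugin@my-marketplace` identifier are hypothetical. The sketch also assumes that `claude plugin configure` takes the plugin identifier as its argument and reads a flat JSON object keyed by option name.

```shell
# Hypothetical wrapper: install_my_plugin <api-url> <api-token>
install_my_plugin() {
  plugin="my-plugin@my-marketplace"  # placeholder identifier

  # Pass the non-sensitive value as a flag; stop if the install fails
  claude plugin install "$plugin" --config "api_url=$1" || return

  # Send the token on stdin so it isn't an argument to claude.
  # Assumptions: flat JSON input, and a token with no quotes or backslashes.
  printf '{"api_token": "%s"}\n' "$2" |
    claude plugin configure "$plugin" --values-stdin
}
```

For example, `install_my_plugin "https://api.example.com" "$MY_API_TOKEN"` reads the token from a hypothetical environment variable instead of leaving it in shell history.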

When options remain unset, `claude plugin install` prints a `userConfig options not yet set` line. For the line's exact text, see [The `userConfig` dialog never appears](/docs/en/plugins/troubleshooting#the-userconfig-dialog-never-appears).

For the option fields, where each value is stored, how a component references a saved value, and which fields reject `${user_config.*}`, see [User configuration](/docs/en/plugins/manifest-reference#user-configuration).
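
As a sketch of referencing saved values, this writes an MCP configuration in a scratch directory that hands both options to a server process. It assumes an MCP server's `env` accepts `${user_config.<key>}` and that the file is `.mcp.json` with an `mcpServers` object. The `team-api` server, `server.js`, and the `API_URL` and `API_TOKEN` variable names are hypothetical.

```shell
# Scratch plugin directory, so this sketch overwrites nothing
plugin_dir=$(mktemp -d)

# Assumption: env values accept ${user_config.<key>} references.
# team-api, server.js, API_URL, and API_TOKEN are hypothetical names.
cat > "$plugin_dir/.mcp.json" <<'EOF'
{
  "mcpServers": {
    "team-api": {
      "command": "node",
      "args": ["${CLAUDE_PLUGIN_ROOT}/server.js"],
      "env": {
        "API_URL": "${user_config.api_url}",
        "API_TOKEN": "${user_config.api_token}"
      }
    }
  }
}
EOF
```

The file holds only references, so the token itself never ships with the plugin.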

## Reference plugin paths and store data

You don't know where your plugin will be installed, so refer to its files and data through these variables rather than fixed paths. They're substituted in skill, command, and agent content, in hook and monitor commands, and in MCP and LSP server configurations. They're also exported to hook, MCP, and LSP processes:

* **`${CLAUDE_PLUGIN_ROOT}`**: the plugin's install directory. Each version has its own [cache directory](/docs/en/plugins/loading#find-plugins-on-disk), so the path changes when the plugin updates. Don't write state there, because the updated version reads from a different directory
* **`${CLAUDE_PLUGIN_DATA}`**: a directory that survives updates, for `node_modules`, virtual environments, and caches. It resolves to `~/.claude/plugins/data/<id>/` and is created when first referenced
* **`${CLAUDE_PROJECT_DIR}`**: usually the directory the session started in
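
A hook script might use all three exported variables like this: read bundled files from the install directory and write state to the data directory. This is a minimal sketch, and the `record_session` function, `greeting.txt`, and `session-count` are hypothetical names.

```shell
#!/bin/sh
# Hypothetical hook script: count sessions across plugin updates
record_session() {
  # Read a file shipped with the plugin (greeting.txt is hypothetical)
  greeting=$(cat "${CLAUDE_PLUGIN_ROOT}/greeting.txt") || return 1

  # Keep state in the directory that survives updates
  mkdir -p "$CLAUDE_PLUGIN_DATA"
  counter="${CLAUDE_PLUGIN_DATA}/session-count"
  count=$(cat "$counter" 2>/dev/null || echo 0)
  count=$((count + 1))
  echo "$count" > "$counter"

  echo "$greeting (session $count in ${CLAUDE_PROJECT_DIR})"
}

# Run only when the plugin variables are exported, as they are for hooks
if [ -n "${CLAUDE_PLUGIN_DATA:-}" ]; then
  record_session
fi
```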

In the data directory path, `<id>` is the plugin identifier with every character other than letters, digits, `_`, and `-` replaced by `-`, so `my-plugin@my-marketplace` becomes `my-plugin-my-marketplace`.
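
To find the directory by hand, such as when you inspect it outside a session, you can apply the same rule yourself. This sketch assumes an ASCII identifier, and `plugin_data_dir` is a hypothetical helper rather than a Claude Code command.

```shell
# Hypothetical helper: map a plugin identifier to its data directory path
plugin_data_dir() {
  # Replace everything except letters, digits, _ and - with -
  id=$(printf '%s\n' "$1" | sed 's/[^A-Za-z0-9_-]/-/g')
  printf '%s\n' "$HOME/.claude/plugins/data/$id"
}

plugin_data_dir "my-plugin@my-marketplace"
```

Inside a component, use `${CLAUDE_PLUGIN_DATA}` instead of computing the path.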

On Windows, most substituted paths use forward slashes, as in `C:/Users/you/...`. They keep their native backslashes in an [exec-form hook](/docs/en/hooks#exec-form-and-shell-form) and in a hook that runs through PowerShell, which is the default shell on Windows when Git Bash isn't installed.

### Install dependencies into the data directory

For a marketplace-installed plugin, Claude Code installs eligible [Node.js package dependencies](/docs/en/plugins/loading#node-js-package-dependencies) automatically when it caches the plugin, so you may not need to install them yourself. If you do need to, this `SessionStart` hook installs `node_modules` into `${CLAUDE_PLUGIN_DATA}` on first run and again after an update changes `package.json`:

```json hooks/hooks.json theme={null}
{
  "hooks": {
    "SessionStart": [
      {
        "hooks": [
          {
            "type": "command",
            "command": "diff -q \"${CLAUDE_PLUGIN_ROOT}/package.json\" \"${CLAUDE_PLUGIN_DATA}/package.json\" >/dev/null 2>&1 || (cd \"${CLAUDE_PLUGIN_DATA}\" && cp \"${CLAUDE_PLUGIN_ROOT}/package.json\" . && npm install) || rm -f \"${CLAUDE_PLUGIN_DATA}/package.json\""
          }
        ]
      }
    ]
  }
}
```
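
The one-line command is dense, so this sketch unrolls the same logic into a script. The `install_deps` function name is hypothetical, and the sketch assumes the hook process has the exported path variables and `npm` on its `PATH`.

```shell
#!/bin/sh
# Hypothetical script form of the SessionStart hook command
install_deps() {
  src="${CLAUDE_PLUGIN_ROOT}/package.json"
  copy="${CLAUDE_PLUGIN_DATA}/package.json"

  # An identical saved copy means there is nothing new to install
  if diff -q "$src" "$copy" >/dev/null 2>&1; then
    return 0
  fi

  # Install in a subshell so the cd doesn't leak; drop the copy on failure
  (cd "$CLAUDE_PLUGIN_DATA" && cp "$src" . && npm install) || rm -f "$copy"
}

# Run only when the plugin variables are exported, as they are for hooks
if [ -n "${CLAUDE_PLUGIN_ROOT:-}" ]; then
  install_deps
fi
```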

If `npm install` fails, the hook deletes the copied `package.json` so the next session tries again. After the first successful install, `~/.claude/plugins/data/<id>/node_modules` exists. An MCP server can then set `NODE_PATH` to `${CLAUDE_PLUGIN_DATA}/node_modules` in its `env`. For which fields substitute which variable, see [Environment variables](/docs/en/plugins/manifest-reference#environment-variables).
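
This sketch writes such a server entry in a scratch directory, running code from the install directory with packages from the data directory. The `local-tools` name and `server.js` are hypothetical, and the sketch assumes the file is `.mcp.json` with an `mcpServers` object.

```shell
# Scratch plugin directory, so this sketch overwrites nothing
plugin_dir=$(mktemp -d)

# local-tools and server.js are hypothetical names.
# The quoted 'EOF' keeps the path variables literal in the file.
cat > "$plugin_dir/.mcp.json" <<'EOF'
{
  "mcpServers": {
    "local-tools": {
      "command": "node",
      "args": ["${CLAUDE_PLUGIN_ROOT}/server.js"],
      "env": {
        "NODE_PATH": "${CLAUDE_PLUGIN_DATA}/node_modules"
      }
    }
  }
}
EOF
```

Node.js consults `NODE_PATH` for CommonJS `require()` calls but not for ES module `import` specifiers, so this setup suits a server that loads its packages with `require()`.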

## Next steps

* [Plugin manifest reference](/docs/en/plugins/manifest-reference): `plugin.json` fields, path rules, and the standard layout
* [Test plugins with evals](/docs/en/plugin-evals): check that the components you added change Claude's behavior the way you intend
* [Publish and distribute a plugin](/docs/en/plugins/publish): version the plugin and put it in a marketplace
* [Troubleshoot plugins](/docs/en/plugins/troubleshooting): what to do when a component doesn't load or a hook doesn't fire