# Create a Claude Code plugin
Source: https://code.claude.com/docs/en/plugins/create

Build your first Claude Code plugin from an empty directory, test it without a marketplace, and convert an existing `.claude/` setup.

A plugin is a directory of skills, agents, hooks, and MCP servers, plus a `plugin.json` file, called the manifest, that names the plugin. Claude Code loads the directory as one unit, so you can share it with others, install it in several projects, or publish it to a marketplace.

> [!NOTE]
>
> These cases are covered on other pages:
>
> * **Installing someone else's plugin**: see [Install plugins](/docs/en/plugins/install)
> * **Not sure you need a plugin**: see [Decide whether you need a plugin](/docs/en/plugins/overview#decide-whether-you-need-a-plugin) on the overview
> * **Your plugin's users are on claude.ai or in Cowork**: the same folder installs there with a different subset of components. See [Plugin structure and testing](https://claude.com/docs/plugins/build) and the [component support table](https://claude.com/docs/plugins/platform-support#compare-component-support-by-app)

Start from the section that matches what you already have:

* **Nothing yet**: follow [Create your first plugin](#create-your-first-plugin), then [Develop without a marketplace](#develop-without-a-marketplace) and [Test and debug](#test-and-debug).
* **Files under `.claude/` already**: do the first-plugin walkthrough once to learn the layout, then follow [Convert an existing `.claude/` setup](#convert-an-existing-claude-setup).

## Decide when to use a plugin

Skills, agents, hooks, and MCP servers all work standalone in your project or home directory. Keep that standalone setup while it serves one project or only you. Make a plugin when you want to share the setup with others, install it in several projects, or publish versioned releases.

When you move standalone skills, agents, hooks, and MCP config into a plugin, their location and names change:

* **Where the files go**: under the plugin's own directory, called the plugin root, as `skills/`, `agents/`, `hooks/hooks.json`, and `.mcp.json`.
* **How they're named**: plugin skills and agents get the plugin name as a prefix, such as `/my-plugin:hello`, so two plugins can each provide a `hello` skill without colliding.

To move an existing setup into a plugin, see [Convert an existing `.claude/` setup](#convert-an-existing-claude-setup).

## Create your first plugin

In this walkthrough, you create a plugin whose only component is one skill, a greeting, and run it with `--plugin-dir`, which loads a plugin for one session without installing it. A plugin can hold any mix of [components](/docs/en/plugins/components), such as skills, agents, hooks, and MCP servers, and none is required; one skill is the smallest example that shows the layout.

You need Claude Code [installed and signed in](/docs/en/quickstart#step-1-install-claude-code).

Open a terminal in the directory where you want to keep the plugin, such as `~/projects`, and run the commands in these steps from it. You can keep a plugin anywhere, because you pass its path to Claude Code when you start a session.

**1. Create the plugin directory**

Create the plugin directory, with a `.claude-plugin/` folder inside it to hold the manifest:

```bash
mkdir -p my-first-plugin/.claude-plugin
```

**2. Write the manifest**

The [manifest](/docs/en/plugins/manifest-reference) is a JSON file named `plugin.json` that tells Claude Code the plugin's name and describes it. Save this one as `my-first-plugin/.claude-plugin/plugin.json`:

```json my-first-plugin/.claude-plugin/plugin.json
{
  "name": "my-first-plugin",
  "description": "A greeting plugin to learn the basics",
  "version": "1.0.0",
  "author": {
    "name": "Your Name"
  }
}
```

The four fields work as follows:

* **`name`**: required. It identifies the plugin and becomes the prefix on every skill and agent the plugin provides. Don't put spaces in it.
* **`description`**: the text users see for the plugin in `/plugin`.
* **`version`**: optional. Setting it keeps users on that version until you change it; [Release a new version](/docs/en/plugins/host-marketplace#release-a-new-version) says when to set or omit it.
* **`author`**: who to credit. `name` is required inside it; `email` and `url` are optional.

The [manifest reference](/docs/en/plugins/manifest-reference#fields) lists the other fields.
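
As a minimal sketch of the optional fields, this manifest omits `version` and fills in `email` and `url` under `author`. The `demo-plugin` directory and every value in the file are placeholders, not part of the walkthrough.

```bash
# Assumption: demo-plugin and all author values are placeholders.
mkdir -p demo-plugin/.claude-plugin

# No "version" field; "author" carries the optional email and url.
cat > demo-plugin/.claude-plugin/plugin.json <<'EOF'
{
  "name": "demo-plugin",
  "description": "A manifest with full author details",
  "author": {
    "name": "Your Name",
    "email": "you@example.com",
    "url": "https://example.com"
  }
}
EOF
```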

Only `plugin.json` goes inside `.claude-plugin/`. The skill you add next goes directly under `my-first-plugin/`, next to that folder.

**3. Add a skill**

This plugin's one component is a skill. Each skill is a directory under `skills/` that contains a `SKILL.md` file. Create the skill's directory:

```bash
mkdir -p my-first-plugin/skills/hello
```

Then create `my-first-plugin/skills/hello/SKILL.md` with this content:

```markdown my-first-plugin/skills/hello/SKILL.md
---
name: hello
description: Greet the user with a friendly message
disable-model-invocation: true
---

Greet the user warmly and ask how you can help them today.
```

The `disable-model-invocation: true` line stops Claude from running the skill on its own; omit it from any skill you want Claude to invoke without being asked. The skill's command combines the plugin name and the skill name, so you run this one as `/my-first-plugin:hello`. For the other frontmatter fields, see the [skill frontmatter reference](/docs/en/skills#frontmatter-reference).
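
For comparison, here is a sketch of a skill that leaves the line out, so Claude may run it on its own. The `demo-plugin` directory, the `goodbye` skill, and its text are hypothetical, and you don't need them to finish the walkthrough.

```bash
# Assumption: demo-plugin and the goodbye skill are hypothetical names.
mkdir -p demo-plugin/skills/goodbye

# No disable-model-invocation line, so Claude may run this skill itself.
cat > demo-plugin/skills/goodbye/SKILL.md <<'EOF'
---
name: goodbye
description: Say goodbye when the user is wrapping up the session
---

Thank the user and summarize what was done in one sentence.
EOF
```

In a plugin named `demo-plugin`, you would run this skill as `/demo-plugin:goodbye`.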

**4. Validate the plugin**

Check the manifest and the skill's frontmatter before you run anything:

```bash
claude plugin validate ./my-first-plugin
```

The command prints the manifest path it checked and `✔ Validation passed`. If it prints `✘ Validation failed` instead, fix the errors it lists and run it again. For fixes to some messages, see [`claude plugin validate` reports errors](/docs/en/plugins/troubleshooting#claude-plugin-validate-reports-errors).

**5. Run Claude Code with the plugin**

Start a session with the plugin loaded:

```bash
claude --plugin-dir ./my-first-plugin
```

Once Claude Code starts, run the skill:

```text
/my-first-plugin:hello
```

Claude replies with a greeting.

The plugin loads only in sessions you start with `--plugin-dir`. To keep working on it without the flag, or to test a `.zip` build, see [Develop without a marketplace](#develop-without-a-marketplace).

To have Claude scaffold and check a larger plugin with you, [install](/docs/en/plugins/install#install-a-plugin) Anthropic's `plugin-dev` plugin from the `claude-plugins-official` marketplace. It adds skills and agents for writing components such as skills, hooks, and MCP servers, and for validating the finished plugin. Once it's installed, run `/plugin-dev:create-plugin` followed by a description of the plugin you want, and Claude walks you through designing, creating, and validating it.

### Share your plugin

A plugin you built with [Create your first plugin](#create-your-first-plugin) exists only on your machine. When it's ready for other people, there are three ways to get it to them:

* **Send it to a few people directly**: give them the plugin's directory or a `.zip` of it; you don't need to publish anything. See [Share a plugin without a marketplace](/docs/en/plugins/publish#share-a-plugin-without-a-marketplace).
* **List it in your own marketplace**: teammates add your marketplace once and install the plugin by name, and they receive your updates. See [Publish through your own marketplace](/docs/en/plugins/publish#publish-through-your-own-marketplace).
* **Submit it to Anthropic's directory**: after it passes review, people can add it on claude.ai and in Cowork, and it reaches Claude Code through their account. See [Submit to Anthropic's directory](/docs/en/plugins/publish#submit-to-anthropics-directory).

### Plugin layout

Each kind of [component](/docs/en/plugins/components), such as skills, agents, hooks, and MCP servers, goes in a fixed location under the plugin root, which is the directory you pass to `--plugin-dir`. Add only the ones you use. To click through a complete plugin directory and read what each file does, open the [plugin explorer](/docs/en/plugins/components#explore-the-plugin-directory).

The table lists the locations most plugins start with, and the [full layout](/docs/en/plugins/manifest-reference#standard-layout) lists the rest.

| Location | Contents |
| :- | :- |
| `.claude-plugin/plugin.json` | The manifest. When you load a plugin with `--plugin-dir` and it has no manifest, Claude Code names the plugin after its directory |
| `skills/` | One `<name>/` directory per skill, each containing a `SKILL.md` file |
| `commands/` | Flat Markdown files, the older form of skills. Use `skills/` for new plugins |
| `agents/` | One Markdown file per subagent |
| `hooks/hooks.json` | Hook configuration: a top-level `"hooks"` key whose value has the same shape as `hooks` in a settings file |
| `.mcp.json` | MCP server definitions |
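
This sketch puts one placeholder file in each location from the table except `commands/`. The names `layout-demo`, `review`, and `reviewer` are hypothetical, and the agent's frontmatter fields and the `mcpServers` key in `.mcp.json` are assumptions not covered on this page.

```bash
# Assumption: layout-demo, review, and reviewer are hypothetical names.
root=layout-demo
mkdir -p "$root/.claude-plugin" "$root/skills/review" "$root/agents" "$root/hooks"

# The manifest is the only file inside .claude-plugin/.
printf '{ "name": "%s" }\n' "$root" > "$root/.claude-plugin/plugin.json"

# One directory per skill.
printf '%s\n' '---' 'name: review' 'description: Review a change' '---' '' \
  'Review the current change.' > "$root/skills/review/SKILL.md"

# One Markdown file per subagent (assumed frontmatter: name and description).
printf '%s\n' '---' 'name: reviewer' 'description: Reviews code' '---' '' \
  'You review code.' > "$root/agents/reviewer.md"

# Empty hook and MCP configs; the mcpServers key is an assumption.
echo '{ "hooks": {} }' > "$root/hooks/hooks.json"
echo '{ "mcpServers": {} }' > "$root/.mcp.json"
```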

> [!WARNING]
>
> Only `plugin.json` goes inside `.claude-plugin/`. Components saved there don't load.
>
> The plugin root is the plugin's own directory, not `~/.claude/` itself. A `.mcp.json` saved at `~/.claude/.mcp.json` doesn't load.
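
One way to catch a misplaced component is to list everything in `.claude-plugin/` other than the manifest. `find_misplaced` is a hypothetical helper, not a Claude Code command.

```bash
# Hypothetical helper: print entries in .claude-plugin/ other than plugin.json.
# Usage: find_misplaced <plugin-root>
find_misplaced() {
  find "$1/.claude-plugin" -mindepth 1 -maxdepth 1 ! -name plugin.json
}
```

Running `find_misplaced ./my-first-plugin` prints nothing when the manifest is the only entry.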

## Develop without a marketplace

You don't need a [marketplace](/docs/en/plugins/overview#get-plugins-from-a-marketplace) to run a plugin you're writing. Load it directly from disk or a URL instead:

* [`--plugin-dir`](#load-a-directory-or-archive-for-one-session): loads a directory or `.zip` archive for one session.
* [`--plugin-url`](#fetch-an-archive-from-a-url-for-one-session): fetches a `.zip` archive from a URL for one session.
* [`claude plugin init`](#scaffold-a-plugin-that-loads-every-session): scaffolds a plugin under `~/.claude/skills/` that loads across sessions.

If two plugins loaded in different ways share a name, see [Name conflicts](/docs/en/plugins/loading#name-conflicts) for which one Claude Code keeps.

### Load a plugin for one session

You can load a plugin for a single session in three ways:

* From a directory or `.zip` archive on disk with `--plugin-dir`
* From a URL with `--plugin-url`
* From an environment variable when you can't add a flag

When you edit the plugin's files during the session, run `/reload-plugins` to load the changes.

#### Load a plugin from a directory or `.zip`

When you start `claude` from your shell, pass `--plugin-dir` with the plugin's root directory or a `.zip` archive of it. Repeat the flag to load several plugins:

```bash
claude --plugin-dir ./my-first-plugin --plugin-dir ./other-plugin.zip
```

#### Load a folder of plugins

To load several plugins from one place, pass a folder that holds them, such as `--plugin-dir ./plugins`. Loading a folder of plugins requires Claude Code v2.1.265 or later.

If the folder has no `.claude-plugin/` directory and no plugin components at its top level, Claude Code treats it as a folder of plugins. Each immediate subfolder that has a `.claude-plugin/plugin.json` manifest and no leading `.` in its name then loads as a separate plugin. Everything else in the folder is skipped without an error. If a plugin doesn't load, check its subfolder's name and manifest.
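
The subfolder rule can be sketched as a quick check you run before starting a session. `list_loadable_plugins` is a hypothetical helper that approximates the rule; it assumes the folder already qualifies as a folder of plugins and doesn't validate the manifests.

```bash
# Hypothetical helper: print the subfolders that meet the loading rule.
# Assumes the folder itself is not a plugin root.
# Usage: list_loadable_plugins <folder>
list_loadable_plugins() {
  # By default, * matches only immediate entries and skips names starting with a dot.
  for dir in "$1"/*/; do
    if [ -f "${dir}.claude-plugin/plugin.json" ]; then
      basename "$dir"
    fi
  done
}
```

If `list_loadable_plugins ./plugins` leaves out a subfolder, its name starts with `.` or its manifest is missing.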

You can also pass a folder that keeps a `.claude-plugin/marketplace.json` beside its plugin folders. As long as that `.claude-plugin/` directory holds no `plugin.json`, the plugin folders still load. Nothing is installed or enabled from the marketplace file, because Claude Code doesn't read it. Loading plugins from such a folder requires Claude Code v2.1.281 or later.

In an interactive session, you can also add and remove plugins in the folder after startup:

* A subfolder you add loads as a new plugin once its manifest exists, unless its name starts with `.`.
* When you remove a subfolder, its plugin unloads.

A message appears in the session for each of these changes. If loading or unloading a plugin mid-conversation would [invalidate the prompt cache](/docs/en/prompt-caching#enabling-or-disabling-a-plugin), the change is held instead, and the message tells you to run `/reload-plugins` to apply it.

#### Load a plugin from a URL

When you start `claude` from your shell, pass `--plugin-url` with the address of a `.zip` archive, such as a build artifact your CI publishes:

```bash
claude --plugin-url https://example.com/my-first-plugin.zip
```

Claude Code downloads the archive at startup. To load several, repeat the flag or pass the URLs space-separated in one quoted argument.
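
This sketch shows both forms side by side. The function names and the second URL are hypothetical placeholders.

```bash
# Assumption: the function names and URLs are placeholders.

# Form 1: repeat the flag once per archive.
load_with_repeated_flags() {
  claude --plugin-url https://example.com/my-first-plugin.zip \
    --plugin-url https://example.com/other-plugin.zip
}

# Form 2: the quotes keep both URLs in a single argument.
load_with_one_argument() {
  claude --plugin-url "https://example.com/my-first-plugin.zip https://example.com/other-plugin.zip"
}
```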

Point the flag only at archives you control or trust.

If Claude Code can't fetch the archive, or the archive is invalid, it starts without the plugin and records a plugin load error that you can review in the `/plugin` manager's **Errors** tab.

#### Load plugins from an environment variable

To load plugins in a session where you can't add the `--plugin-dir` flag, list their absolute paths in the [`CLAUDE_CODE_PLUGIN_DIRS`](/docs/en/env-vars#variables) environment variable instead. Claude Code loads each path as it loads a `--plugin-dir` path. These plugins load in addition to any you pass with `--plugin-dir`. [Project and local settings can't set this variable](/docs/en/settings-reference#variables-claude-code-ignores-in-env). `CLAUDE_CODE_PLUGIN_DIRS` requires Claude Code v2.1.280 or later.
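
Because the variable takes absolute paths, it can help to resolve a relative one first. This minimal sketch handles a single plugin directory with a hypothetical `export_plugin_dir` helper; for how to list several paths, check the environment variable reference.

```bash
# Hypothetical helper: export one plugin directory as an absolute path.
# Usage: export_plugin_dir <plugin-root>
export_plugin_dir() {
  # Resolve the path in a subshell; fail if the directory doesn't exist.
  abs=$(CDPATH= cd -- "$1" && pwd) || return 1
  export CLAUDE_CODE_PLUGIN_DIRS="$abs"
}
```

After `export_plugin_dir ./my-first-plugin`, programs started from that shell inherit the variable, including a script that launches `claude` for you.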

Managed settings can turn off `--plugin-dir` and `CLAUDE_CODE_PLUGIN_DIRS`. See [Flags that load a plugin for one session](/docs/en/plugins/cli-reference#flags-that-load-a-plugin-for-one-session). To test a plugin together with a plugin it depends on, see [Test a plugin and its dependency locally](/docs/en/plugins/dependencies#test-a-plugin-and-its-dependency-locally).

### Make a plugin load in every session

Your personal skills directory is `~/.claude/skills/`, and a folder there that contains a `.claude-plugin/plugin.json` is a skills-directory plugin. Unless your administrator has [blocked skills-directory plugins](/docs/en/plugins/loading#skills-directory-plugins-blocked-by-managed-settings), Claude Code loads each one when a session starts, with no flag and no install step. `claude plugin init` scaffolds one for you.

#### Scaffold the plugin with `claude plugin init`

`claude plugin init` writes a starter plugin under `~/.claude/skills/`. Scaffold one from your shell:

```bash
claude plugin init my-tool
```

The command creates `~/.claude/skills/my-tool/` with a `.claude-plugin/plugin.json` and a root `SKILL.md`. It prints `✔ Created plugin "my-tool" at ~/.claude/skills/my-tool` followed by `It will auto-load next session as my-tool@skills-dir. Run /reload-plugins to load it now.`

Pass `--with skills` to have `claude plugin init` also scaffold a skill under `skills/`. The [plugin commands reference](/docs/en/plugins/cli-reference#plugin-init) lists the other `--with` values.

#### Name the plugin's skills

The root skill at `~/.claude/skills/my-tool/SKILL.md` is also a personal skill, so you invoke it as `/my-tool`, not `/my-tool:my-tool`. Skills you add under `skills/` inside the plugin get the plugin-name prefix, such as `/my-tool:example`.
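
The two naming rules can be sketched with a hypothetical `list_skill_commands` helper. It assumes the plugin and each skill are named after their directories, so it doesn't read the manifest or any frontmatter.

```bash
# Hypothetical helper: print the expected command for each skill.
# Assumes plugin and skill names match their directory names.
# Usage: list_skill_commands <plugin-root>
list_skill_commands() {
  plugin=$(basename "$1")

  # The root SKILL.md is a personal skill, so it has no prefix.
  if [ -f "$1/SKILL.md" ]; then
    echo "/${plugin}"
  fi

  # Skills under skills/ get the plugin name as a prefix.
  for skill in "$1"/skills/*/SKILL.md; do
    if [ -f "$skill" ]; then
      echo "/${plugin}:$(basename "$(dirname "$skill")")"
    fi
  done
}
```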

#### Stop loading the plugin

To stop loading a scaffolded plugin, delete its directory, or run `claude plugin disable my-tool@skills-dir` in your shell, using the ID that `claude plugin init` printed. In that ID, `skills-dir` takes the place of a marketplace name, because the plugin loads from your skills directory rather than from a marketplace.

#### Share the plugin through a repository

`claude plugin init` writes the plugin to your personal skills directory at `~/.claude/skills/`, which all your projects on this machine share. To make a plugin load for everyone in one repository, create the same layout yourself at `<project>/.claude/skills/<name>/`, including its `.claude-plugin/plugin.json`. See [Plugins shared through a repository](/docs/en/plugins/loading#plugins-shared-through-a-repository) for the conditions under which Claude Code loads it.
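
A minimal sketch of that layout follows, with a manifest and a root `SKILL.md`. `scaffold_repo_plugin` is a hypothetical helper, and the file contents are placeholders rather than what `claude plugin init` writes.

```bash
# Hypothetical helper: create <project>/.claude/skills/<name>/ as a plugin.
# Assumes <name> has no spaces or quotes; file contents are placeholders.
# Usage: scaffold_repo_plugin <project> <name>
scaffold_repo_plugin() {
  dir="$1/.claude/skills/$2"
  mkdir -p "$dir/.claude-plugin"

  # The manifest is what makes the folder a plugin.
  printf '{\n  "name": "%s"\n}\n' "$2" > "$dir/.claude-plugin/plugin.json"

  # A root skill next to .claude-plugin/.
  printf '%s\n' '---' "name: $2" 'description: Describe the skill here' '---' '' \
    'Write the instructions here.' > "$dir/SKILL.md"
}
```

For example, run `scaffold_repo_plugin . team-tool` from the project root, then commit the new files.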

## Test and debug

When a change to your plugin doesn't show up, work through these checks in order. Each one tells you what Claude Code did with the plugin:

1. In your shell, run `claude plugin validate <path>`. It checks the manifest and the frontmatter of every skill, agent, and command file, and exits `0` on `Validation passed`. Add `--strict` to fail on warnings too. Exit codes and directory handling are on the [plugin commands reference](/docs/en/plugins/cli-reference#plugin-validate).
2. In the running session, run `/reload-plugins` to apply edits you made on disk. It prints one `Reloaded:` line with counts. Then confirm a skill loaded by typing its `/plugin-name:skill` command, or by finding the plugin in the `/plugin` **Installed** tab.
3. In the same session, run `/plugin`. The **Installed** tab lists your plugin and, in the plugin's details, the components Claude Code found. The **Errors** tab lists what failed to load and why, such as a path in your manifest that doesn't exist.
4. Back in your shell, run `claude plugin list`. It prints session-only and skills-directory plugins in their own sections with `Status: ✔ loaded` or the load error. To include the plugin you're developing, pass `--plugin-dir` with its path before `plugin list`.
5. If your plugin is in a skills directory and `claude plugin list` doesn't print it, with no error there or in `/plugin`, see [Skills-directory plugins blocked by managed settings](/docs/en/plugins/loading#skills-directory-plugins-blocked-by-managed-settings).
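
Checks 1 and 4 both run in the shell, so you could chain them. This sketch uses a hypothetical `check_plugin` function and relies on the validation exit code described in check 1.

```bash
# Hypothetical helper: validate a plugin, then list it.
# Usage: check_plugin <plugin-root>
check_plugin() {
  # Check 1: stop on errors; --strict also fails on warnings.
  claude plugin validate "$1" --strict || return 1

  # Check 4: --plugin-dir goes before "plugin list".
  claude --plugin-dir "$1" plugin list
}
```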

To check an MCP server, run `/mcp` in the session to see the server's status. When the server is healthy, `/mcp` lists it as connected. If it isn't, see [MCP servers that don't start](/docs/en/plugins/troubleshooting#invalid-mcp-server-config-for-and-mcp-servers-that-dont-start).

To check a hook, turn on debug logging as [Debug hooks](/docs/en/hooks#debug-hooks) describes and trigger the event it matches. For example, ask Claude to edit a file to trigger a `PostToolUse` hook. Then read the debug log.

The next sections cover the failures you're most likely to hit while developing, and the [troubleshooting page](/docs/en/plugins/troubleshooting#build-a-plugin) has the full entry for each.

### A component path isn't found

The **Errors** tab of `/plugin` shows `<component> path not found: <path>`, for example `commands path not found`. A component path in your manifest, such as `commands`, `skills`, `agents`, or `hooks`, points at nothing. Fix the path or create the directory, then run `/reload-plugins` in the session. See [`commands path not found`](/docs/en/plugins/troubleshooting#commands-path-not-found).

### `--plugin-dir` at a marketplace root doesn't load the plugins under `plugins/`

`--plugin-dir` takes the plugin's root directory, the one that contains `.claude-plugin/plugin.json` and the component directories such as `skills/`. If you point it at a marketplace root instead, Claude Code doesn't read `marketplace.json` and checks only the immediate subfolders for a manifest, so a plugin nested under `plugins/` doesn't load, and you see no error. Point the flag at one plugin's folder, or add the marketplace. See [the troubleshooting entry](/docs/en/plugins/troubleshooting#plugin-dir-loads-a-plugin-with-no-components).

### The plugin loads but its skills are missing

This happens when the `skills/` directory is inside `.claude-plugin/`, or when a `skills` entry in the manifest points at a file. Move `skills/` to the plugin root, point each `skills` entry at a directory that contains `SKILL.md`, and run `/reload-plugins` in the session. See [Plugin loads but its skills are missing](/docs/en/plugins/troubleshooting#plugin-loads-but-its-skills-are-missing).
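
For the misplaced-directory case, the move might look like this sketch. `move_skills_to_root` is a hypothetical helper, and it doesn't touch the manifest.

```bash
# Hypothetical helper: move .claude-plugin/skills/ to the plugin root.
# Usage: move_skills_to_root <plugin-root>
move_skills_to_root() {
  src="$1/.claude-plugin/skills"

  # Nothing to do if skills/ isn't inside .claude-plugin/.
  [ -d "$src" ] || return 0

  # Refuse if the target exists, since mv would nest the directory inside it.
  if [ -e "$1/skills" ]; then
    echo "skills/ already exists at the plugin root; merge by hand" >&2
    return 1
  fi

  mv "$src" "$1/skills"
}
```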

### The `userConfig` dialog never appears

When you load your plugin with `--plugin-dir` or run `claude plugin install` in the shell, the dialog for its [`userConfig`](/docs/en/plugins/components#user-configuration) options doesn't open. With the plugin loaded, run `/plugin configure <plugin-name>` in the session to open the dialog. See [troubleshooting for the `userConfig` dialog](/docs/en/plugins/troubleshooting#the-userconfig-dialog-never-appears).

### Check that the plugin changes Claude's behavior

A plugin that loads without errors can still fail to steer Claude the way you intend. `claude plugin eval`, which you run in your shell, runs your test cases with and without the plugin and scores the difference. See [Test plugins with evals](/docs/en/plugin-evals), starting with [Create your first eval suite](/docs/en/plugin-evals#create-your-first-eval-suite).

## Convert an existing `.claude/` setup

If you already have skills, agents, or hooks under a project's `.claude/` directory, you can move them into a plugin without rewriting them.

Run the commands in these steps from the project root, which is the directory that contains `.claude/`, because the `cp` paths are relative to it.

**1. Create the plugin structure**

Create the plugin directory and its `.claude-plugin/` folder alongside `.claude/`. You can move the plugin anywhere afterwards.

```bash
mkdir -p my-plugin/.claude-plugin
```

Create `my-plugin/.claude-plugin/plugin.json`:

```json my-plugin/.claude-plugin/plugin.json
{
  "name": "my-plugin",
  "description": "Migrated from standalone configuration",
  "version": "1.0.0"
}
```

**2. Copy your existing files**

Copy each configuration directory you have to the plugin root, and skip the command for any directory you don't have.

```bash
cp -r .claude/commands my-plugin/
```

```bash
cp -r .claude/agents my-plugin/
```

```bash
cp -r .claude/skills my-plugin/
```

Run `ls -a my-plugin` to confirm that each directory you copied appears next to `.claude-plugin`.
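
If you'd rather not check each directory yourself, a loop can skip the missing ones. This is a sketch with a hypothetical `copy_components` helper, and it assumes you run it from the project root and that the plugin directory already exists.

```bash
# Hypothetical helper: copy whichever component directories exist.
# Assumes the current directory is the project root and <plugin-root> exists.
# Usage: copy_components <plugin-root>
copy_components() {
  for name in commands agents skills; do
    if [ -d ".claude/$name" ]; then
      cp -r ".claude/$name" "$1/"
    fi
  done
}
```

Running `copy_components my-plugin` replaces the three `cp` commands.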

**3. Move your hooks**

If you have hooks in `.claude/settings.json` or `.claude/settings.local.json`, create a hooks directory:

```bash
mkdir -p my-plugin/hooks
```

Create `my-plugin/hooks/hooks.json` and copy the `hooks` object from your settings file into it, keeping it under a top-level `"hooks"` key. The format is the same.

This example shows the shape with one hook that runs a linter on each file Claude writes or edits. It needs `jq` and an npm script named `lint:fix`. Replace the example with your own `hooks` object.

```json my-plugin/hooks/hooks.json
{
  "hooks": {
    "PostToolUse": [
      {
        "matcher": "Write|Edit",
        "hooks": [{ "type": "command", "command": "f=$(jq -r '.tool_input.file_path') && npm run lint:fix -- \"$f\"" }]
      }
    ]
  }
}
```
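
To avoid copying by hand, you could extract the object with `jq`. This sketch assumes `jq` is installed and that your hooks are in one settings file; `extract_hooks` is a hypothetical helper, and it overwrites any existing `hooks/hooks.json`.

```bash
# Hypothetical helper: write a settings file's hooks object to hooks/hooks.json.
# Assumes jq is installed and all hooks are in a single settings file.
# Usage: extract_hooks <settings-file> <plugin-root>
extract_hooks() {
  # With -e, jq exits nonzero when the file has no hooks key to select.
  json=$(jq -e 'select(.hooks != null) | {hooks: .hooks}' "$1") || return 1

  mkdir -p "$2/hooks"
  printf '%s\n' "$json" > "$2/hooks/hooks.json"
}
```

For example, run `extract_hooks .claude/settings.json my-plugin`. If both settings files define hooks, merge them by hand.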

**4. Test the migrated plugin**

Load the plugin for a session:

```bash
claude --plugin-dir ./my-plugin
```

Check each component under its new name:

* **Skills**: run `/my-plugin:deploy` for a skill that was `/deploy`.
* **Subagents**: ask Claude to use the `my-plugin:reviewer` agent for an agent that was `reviewer`.
* **Hooks**: trigger the event each hook matches.

If something is missing, work through [Test and debug](#test-and-debug).

While the originals are still under `.claude/`, they stay loaded alongside the plugin's copies:

* **Skills and agents**: the plugin's skills and agents carry the `my-plugin:` prefix. `/deploy` and `/my-plugin:deploy` both work, and Claude sees `reviewer` and `my-plugin:reviewer` as two subagents.
* **Hooks**: hooks have no prefix, so a hook that is in both your settings file and `hooks/hooks.json` runs twice each time its event fires.

To remove these duplicates, wait until the plugin loads [without the `--plugin-dir` flag](#load-a-plugin-for-everyone-in-one-repository), then clean up the originals:

* **Keep**: agent files in `.claude/agents/` that set `permissionMode`, `hooks`, `mcpServers`, or `initialPrompt`, because [plugin agents ignore those fields](/docs/en/plugins/components#frontmatter-fields-in-plugin-agents)
* **Delete**: the other skill, agent, and command files in `.claude/` that you copied into the plugin, and the `hooks` object in your settings file

Skip the cleanup if you also work where [a repository plugin doesn't load](/docs/en/plugins/loading#check-why-a-repository-plugin-didnt-load), such as a `claude -p` run in a CI checkout that was never trusted.
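
Before deleting anything, you could list the agent files to keep. This sketch uses a hypothetical `agents_to_keep` helper and assumes each file's frontmatter sits between `---` lines with unindented, unquoted keys.

```bash
# Hypothetical helper: print agent files that set a field plugin agents ignore.
# Assumes frontmatter between "---" lines with unindented, unquoted keys.
# Usage: agents_to_keep <agents-dir>
agents_to_keep() {
  for file in "$1"/*.md; do
    [ -f "$file" ] || continue

    # Skip files with no frontmatter, stop at the closing "---",
    # and print the file name on the first matching key.
    awk 'NR == 1 { if ($0 != "---") exit; next }
         $0 == "---" { exit }
         /^(permissionMode|hooks|mcpServers|initialPrompt):/ { print FILENAME; exit }' "$file"
  done
}
```

Run `agents_to_keep .claude/agents` from the project root. It only reads files, so the deletion stays a manual step.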

## Next steps

* [Plugin components](/docs/en/plugins/components): add agents, hooks, MCP servers, LSP servers, and user configuration to your plugin
* [Test plugins with evals](/docs/en/plugin-evals): write eval cases and run them with `claude plugin eval` to check how reliably the plugin guides Claude's behavior
* [Publish a plugin](/docs/en/plugins/publish): version it, put it in a marketplace, and submit it for review
* [Plugin structure and testing](https://claude.com/docs/plugins/build): the same plugin folder installs on claude.ai and in Cowork. Some components are Claude Code-only, and the [component support table](https://claude.com/docs/plugins/platform-support#compare-component-support-by-app) lists which load on each surface
* [Plugin manifest reference](/docs/en/plugins/manifest-reference): every `plugin.json` field, path rule, and directory
* [Skills](/docs/en/skills): write the skills your plugin provides
* [Anthropic's plugins in the claude-plugins-official repository](https://github.com/anthropics/claude-plugins-official/tree/main/plugins): complete worked examples of the layout on this page, such as `feature-dev` and `code-review`