# Create a marketplace
Source: https://code.claude.com/docs/en/plugins/create-marketplace

Build a plugin marketplace from a marketplace.json file and test it locally before you host it.

A plugin marketplace is a directory or repository with a `.claude-plugin/marketplace.json` file that lists your plugins and where to fetch each one. After you push the directory to a git host, anyone with access can register it in Claude Code with one command and install your plugins from it.

Create your own marketplace when you want a group you choose, such as your team or your organization, to install your plugins and keep receiving your updates from a catalog you control. The repository can be private, it can list as many plugins as you like, and an administrator can [require it on every machine](/docs/en/plugins/org).

> [!NOTE]
>
> These cases are covered on other pages:
>
> * **Sharing one plugin with a few people**: send them the plugin's directory or a `.zip` of it. See [Share a plugin without a marketplace](/docs/en/plugins/publish#share-a-plugin-without-a-marketplace).
> * **Offering a plugin to everyone**: submit it to Anthropic's directory. See [Submit to Anthropic's directory](/docs/en/plugins/publish#submit-to-anthropics-directory).
> * **Using a plugin yourself**: load it with `--plugin-dir` or save it in your skills directory. See [Develop without a marketplace](/docs/en/plugins/create#develop-without-a-marketplace).

Start with [Create a marketplace](#create-a-marketplace) to build one on your own machine and install a plugin from it, then [add more plugin entries](#add-plugin-entries).

## Create a marketplace

The following steps create a marketplace on your machine, add a plugin to it, register it in Claude Code, and install the plugin from it. That is the whole loop, and it's the same loop your users go through once you host the marketplace somewhere they can reach. Run every command in your shell, from the directory where you want `my-marketplace/` created.

You need a plugin to list. The example uses `my-first-plugin` from [Create your first plugin](/docs/en/plugins/create#create-your-first-plugin), a plugin with one skill that you run as `/my-first-plugin:hello`; build it first if you don't have a plugin yet. To use a plugin of your own instead, substitute its directory and its `name` wherever the steps say `my-first-plugin`. For what a plugin directory can contain, see the [plugin directory explorer](/docs/en/plugins/components#explore-the-plugin-directory).

**1. Set up the marketplace directory**

A marketplace is a directory with a `.claude-plugin/marketplace.json` file, plus the plugins it lists. Create the marketplace directory and its `.claude-plugin/` folder, then copy your plugin in under `plugins/`:

```bash theme={null}
mkdir -p my-marketplace/.claude-plugin my-marketplace/plugins
cp -r my-first-plugin my-marketplace/plugins/
```

Check that the plugin is valid where it now sits, so that any later error is about the marketplace and not the plugin:

```bash theme={null}
claude plugin validate ./my-marketplace/plugins/my-first-plugin
```

The last line of the output reads `✔ Validation passed`.

**2. Create the marketplace file**

Save `marketplace.json` at `my-marketplace/.claude-plugin/marketplace.json`. The file requires a `name`, an `owner`, and a `plugins` array.

Each object in `plugins` is a plugin entry and needs a `name` and a `source`. Write the entry's `source` as a path from the marketplace root. The root is `my-marketplace/`, the directory that contains `.claude-plugin/`.

```json my-marketplace/.claude-plugin/marketplace.json theme={null}
{
  "name": "my-marketplace",
  "description": "Plugins for my team",
  "owner": {
    "name": "Your Name"
  },
  "plugins": [
    {
      "name": "my-first-plugin",
      "source": "./plugins/my-first-plugin",
      "description": "A greeting plugin to learn the basics"
    }
  ]
}
```

**3. Validate the marketplace**

Run `claude plugin validate` on the marketplace directory to check the JSON syntax, the required fields, and each plugin entry in its `.claude-plugin/marketplace.json`.

```bash theme={null}
claude plugin validate ./my-marketplace
```

For the file as written in step 2, the last line of the output reads `✔ Validation passed`.

**4. Add the marketplace and install the plugin**

Register the directory as a marketplace.

```bash theme={null}
claude plugin marketplace add ./my-marketplace
```

In a terminal, the command prints `✔ Added marketplace: my-marketplace (declared in user settings)`, which means the marketplace is recorded in your user settings file.

Install the plugin. The install ID is the entry's `name`, followed by `@` and the marketplace `name`.

```bash theme={null}
claude plugin install my-first-plugin@my-marketplace
```

In a terminal, the command prints `✔ Installed plugin: my-first-plugin@my-marketplace (scope: user)`.

To add the marketplace and install the plugin from a session, see [Install and manage plugins](/docs/en/plugins/install).

**5. Confirm the plugin loaded**

List installed plugins.

```bash theme={null}
claude plugin list
```

The output lists `my-first-plugin@my-marketplace` with `Status: ✔ enabled`.

To see what the plugin loaded, show its details.

```bash theme={null}
claude plugin details my-first-plugin
```

The `Component inventory` section reads `Skills (1)  hello`.

To run the skill, start a session and enter `/my-first-plugin:hello`. Claude greets you. Like every plugin skill, the command is prefixed with the plugin's name.

## Add plugin entries

Every plugin you distribute is one object in the `plugins` array of `marketplace.json`. To add a second plugin, add a second object. These fields cover most entries:

* `name`: the identifier that your users type before `@` when they install. [Plugin entries](/docs/en/plugins/marketplace-reference#plugin-entries) gives the characters a name can use.
* `source`: where Claude Code fetches the plugin from. Write a relative path string for a plugin inside the marketplace directory, as in [the walkthrough](#create-a-marketplace), or a source object for a plugin outside it. See [Choose a plugin source](#choose-a-plugin-source).
* `description`: the line that your users see next to the plugin when they browse your marketplace in `/plugin`.
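
A minimal sketch of a two-entry file that uses these three fields. The second entry, `my-second-plugin`, and its description are hypothetical, and the file is written to a scratch directory so your real marketplace stays untouched.

```bash theme={null}
# Scratch marketplace root, separate from your real my-marketplace/.
market=$(mktemp -d)/my-marketplace
mkdir -p "$market/.claude-plugin"

# Assumption: my-second-plugin is a hypothetical plugin under plugins/.
cat > "$market/.claude-plugin/marketplace.json" <<'EOF'
{
  "name": "my-marketplace",
  "owner": {
    "name": "Your Name"
  },
  "plugins": [
    {
      "name": "my-first-plugin",
      "source": "./plugins/my-first-plugin",
      "description": "A greeting plugin to learn the basics"
    },
    {
      "name": "my-second-plugin",
      "source": "./plugins/my-second-plugin",
      "description": "A placeholder for your next plugin"
    }
  ]
}
EOF

# Each entry has one "source" line, so this counts the entries: prints 2
grep -c '"source":' "$market/.claude-plugin/marketplace.json"
```

With a file like this, users would install the second plugin as `my-second-plugin@my-marketplace`.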

For the full field list, see [Plugin entries](/docs/en/plugins/marketplace-reference#plugin-entries), which also covers the [`plugin.json`](/docs/en/plugins/manifest-reference) fields an entry can set and when they apply.

## Rules for plugin entries

Most failed installs from a new marketplace come from a relative path written from the wrong directory, or from an entry name that differs from the `name` in the plugin's `plugin.json`.

### Write relative paths from the marketplace root

The marketplace root is the directory that contains `.claude-plugin/`. In [the walkthrough](#create-a-marketplace), that's `my-marketplace/`, so the entry's `source` is `"./plugins/my-first-plugin"`. The path resolves from the root, not from inside `.claude-plugin/`, so don't use `..` to climb out of that folder.

A path with `..` and a path to a missing directory fail at different commands:

* **A path with `..`**: `claude plugin validate` reports the entry as invalid. The message begins `Path contains "..": ./../plugins/my-first-plugin`.
* **A path to a directory that doesn't exist**: `claude plugin validate` passes. `claude plugin install` fails with `Source path does not exist: <path>`, and `<path>` is the absolute location Claude Code checked.
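
Because validation passes for a missing directory, a small check of your own can catch both mistakes before an install. This sketch uses a hypothetical `check_source` helper with its own messages; it approximates the two rules and isn't the check Claude Code runs.

```bash theme={null}
# Hypothetical helper: check a relative source against the marketplace root.
check_source() {
  local root=$1 src=$2
  # Reject any path that contains "..".
  case "$src" in
    *..*) echo "contains ..: $src"; return 1 ;;
  esac
  # Resolve the path from the root, the directory that holds .claude-plugin/.
  if [ -d "$root/$src" ]; then
    echo "ok: $src"
  else
    echo "missing: $src"
    return 1
  fi
}

# Scratch marketplace root with one plugin directory.
root=$(mktemp -d)
mkdir -p "$root/.claude-plugin" "$root/plugins/my-first-plugin"

# One correct path, one with "..", and one hypothetical typo.
for src in ./plugins/my-first-plugin ./../plugins/my-first-plugin ./plugins/my-frist-plugin; do
  check_source "$root" "$src" || true
done
# ok: ./plugins/my-first-plugin
# contains ..: ./../plugins/my-first-plugin
# missing: ./plugins/my-frist-plugin
```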

### Keep the entry name and the manifest name the same

A marketplace plugin has an entry `name` in `marketplace.json` and a `name` in its own `plugin.json`, called the manifest name. Each name appears in different places:

* **Entry name**: the first part of the install ID, `<entry-name>@<marketplace>`. That ID is what your users type to install, what `claude plugin list` shows, and the key that Claude Code writes under [`enabledPlugins`](/docs/en/settings-reference#enabledplugins) in their settings file.
* **Manifest name**: the prefix on the plugin's skills, and the name `claude plugin details` takes.

When the two names differ and someone installs by the manifest name, Claude Code reports `Plugin "<manifest-name>" not found in marketplace "<marketplace>"`. Keep the two names the same. For more on how Claude Code uses the two names, see [Plugin loading reference](/docs/en/plugins/loading#find-where-a-plugin-came-from).
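
One way to spot a mismatch is to read the manifest name and compare it with the entry name. This sketch assumes the manifest sits at `.claude-plugin/plugin.json` inside the plugin and that its top-level `name` is on its own line before any nested `name`. The `manifest_name` helper and the name `greeter` are hypothetical.

```bash theme={null}
# Hypothetical helper: print the first "name" value in a plugin's manifest.
# Assumption: the manifest is at <plugin>/.claude-plugin/plugin.json.
manifest_name() {
  sed -n 's/^ *"name": *"\([^"]*\)".*/\1/p' "$1/.claude-plugin/plugin.json" | head -n 1
}

# Scratch plugin whose manifest name deliberately differs from its entry name.
plugin=$(mktemp -d)/my-first-plugin
mkdir -p "$plugin/.claude-plugin"
cat > "$plugin/.claude-plugin/plugin.json" <<'EOF'
{
  "name": "greeter",
  "description": "A greeting plugin to learn the basics"
}
EOF

entry_name=my-first-plugin
manifest=$(manifest_name "$plugin")
if [ "$entry_name" = "$manifest" ]; then
  echo "names match"
else
  echo "mismatch: entry=$entry_name manifest=$manifest"
fi
# mismatch: entry=my-first-plugin manifest=greeter
```

With this mismatch, users would install `my-first-plugin@my-marketplace` but run the skill as `/greeter:hello`.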

### Keep unused submodules out of the clone

When someone adds your marketplace, Claude Code clones the repository and fetches only the git submodules that hold plugin files. This behavior requires Claude Code v2.1.295 or later.

You decide which submodules Claude Code fetches by where you put each plugin:

* **A plugin in a subdirectory**: Claude Code fetches the submodules inside the plugin's directory and any submodule that contains that directory. Put a submodule your plugin needs inside the plugin's directory, and keep one it doesn't need outside.
* **A plugin at the marketplace root**: Claude Code fetches every submodule in the repository as soon as one of the plugin's files refers to a path inside any of them. If your repository has a large submodule that only your build uses, move the plugin into a subdirectory.
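
The subdirectory case comes down to comparing path prefixes. This sketch models that rule with a hypothetical `is_fetched` helper and hypothetical submodule paths; it's an approximation for planning a layout, not Claude Code's own logic.

```bash theme={null}
# Hypothetical helper: succeed if a submodule would be fetched for a plugin
# in a subdirectory. Both paths are relative to the repository root.
is_fetched() {
  local plugin=$1 sub=$2
  # The submodule is inside the plugin's directory.
  case "$sub/" in "$plugin"/*) return 0 ;; esac
  # The submodule contains the plugin's directory.
  case "$plugin/" in "$sub"/*) return 0 ;; esac
  return 1
}

plugin=plugins/my-first-plugin
# Assumption: these three submodule paths are examples only.
for sub in plugins/my-first-plugin/vendor/tool plugins third_party/build-tools; do
  if is_fetched "$plugin" "$sub"; then
    echo "fetched: $sub"
  else
    echo "skipped: $sub"
  fi
done
# fetched: plugins/my-first-plugin/vendor/tool
# fetched: plugins
# skipped: third_party/build-tools
```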

If a plugin at the root runs a file from a submodule, write the file's path out in the plugin's hook or server configuration, such as `${CLAUDE_PLUGIN_ROOT}/vendor/tool/run.sh`. Claude Code reads those paths to find out whether the plugin needs the submodules. It can't see a path that a script builds while it runs.
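
A minimal sketch of the difference between a written-out path and one that a script builds. The `hooks/hooks.json` location, the `SessionStart` event, the hook structure, and `wrapper.sh` are assumptions for illustration; check the hooks documentation for the exact schema.

```bash theme={null}
# Scratch directory standing in for a plugin at the marketplace root.
plugin=$(mktemp -d)
mkdir -p "$plugin/hooks"

# Written out: the full submodule path appears in the configuration.
# Assumption: file location, event name, and structure are illustrative.
# The quoted 'EOF' keeps the shell from expanding ${CLAUDE_PLUGIN_ROOT}.
cat > "$plugin/hooks/hooks.json" <<'EOF'
{
  "hooks": {
    "SessionStart": [
      {
        "hooks": [
          { "type": "command", "command": "${CLAUDE_PLUGIN_ROOT}/vendor/tool/run.sh" }
        ]
      }
    ]
  }
}
EOF

# Built at run time: this hypothetical script never spells out the full path.
cat > "$plugin/wrapper.sh" <<'EOF'
dir=vendor
name=tool
"${CLAUDE_PLUGIN_ROOT}/$dir/$name/run.sh"
EOF

# List the files that contain the literal path; only hooks.json matches.
grep -rlF 'vendor/tool/run.sh' "$plugin"
```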

For the full rule, see [Git submodules in the marketplace repository](/docs/en/plugins/marketplace-reference#git-submodules-in-the-marketplace-repository).

## Choose a plugin source

Each plugin entry in `marketplace.json` has a `source` that tells Claude Code where to fetch that one plugin. Pick the source by where the plugin's files are stored. The table lists the sources most marketplace owners use.

| Source | Use it when | Minimal `source` value |
| :- | :- | :- |
| Relative path | The plugin's files are inside the marketplace directory itself | `"./plugins/my-first-plugin"` |
| `github` | The plugin is a GitHub repository of its own | `{ "source": "github", "repo": "your-org/my-first-plugin" }` |
| `git-subdir` | The plugin is a subdirectory of some other repository, such as a monorepo | `{ "source": "git-subdir", "url": "your-org/monorepo", "path": "tools/my-first-plugin" }` |

In a `git-subdir` source, `url` takes a git URL or an `owner/repo` GitHub shorthand.
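
A source object takes the place of the path string in the entry's `source` field, so the key `source` appears twice: once for the field and once for the type inside it. This sketch places the `github` and `git-subdir` values from the table into full entries. The repositories and `my-monorepo-plugin` are hypothetical.

```bash theme={null}
# Scratch marketplace root, separate from your real my-marketplace/.
market=$(mktemp -d)/my-marketplace
mkdir -p "$market/.claude-plugin"

# Assumption: the repositories and my-monorepo-plugin are placeholders.
cat > "$market/.claude-plugin/marketplace.json" <<'EOF'
{
  "name": "my-marketplace",
  "owner": {
    "name": "Your Name"
  },
  "plugins": [
    {
      "name": "my-first-plugin",
      "source": {
        "source": "github",
        "repo": "your-org/my-first-plugin"
      }
    },
    {
      "name": "my-monorepo-plugin",
      "source": {
        "source": "git-subdir",
        "url": "your-org/monorepo",
        "path": "tools/my-monorepo-plugin"
      }
    }
  ]
}
EOF

# Print the source type of each entry: github, then git-subdir
sed -n 's/^ *"source": "\([^"]*\)".*/\1/p' "$market/.claude-plugin/marketplace.json"
```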

A plugin can also come from one of these source types:

* `url`: a git repository by URL, on any host
* `archive`: a zip file downloaded over HTTPS
* `npm`: an npm package
* `command`: a directory produced by running a command on the machine where the plugin is installed

For the fields of every source type, and for pinning a git-based source to a `ref` or `sha`, see [Plugin sources](/docs/en/plugins/marketplace-reference#plugin-sources).

## Validate and test

As you add plugins, run `claude plugin validate ./my-marketplace` in your shell after every edit, and install from the marketplace on your own machine before you share it. Validation and installation catch different problems.

### Problems that validation reports

`claude plugin validate` reads only files inside the marketplace directory. It reports:

* JSON syntax errors, as `json: Invalid JSON syntax: <reason>`
* Missing required fields, such as `owner: Invalid input`
* A marketplace or plugin name that breaks the naming rules in the [marketplace reference](/docs/en/plugins/marketplace-reference#top-level-fields)
* A relative `source` that contains `..`
* Unknown fields at the top level or in a plugin entry, as warnings
* Problems in the `plugin.json` of each relative-path plugin, as `plugins[N] plugin.json → <field>: <message>`
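
To see what these reports look like, you can validate a file that's broken on purpose. This sketch combines three of the listed problems; the name `broken-marketplace` and the unknown field `colour` are hypothetical, and one run might not report all three at once.

```bash theme={null}
# Scratch marketplace root for a deliberately invalid file.
broken=$(mktemp -d)
mkdir -p "$broken/.claude-plugin"

# Three problems: no owner, a source with "..", and an unknown field.
# Assumption: "colour" is a made-up field name.
cat > "$broken/.claude-plugin/marketplace.json" <<'EOF'
{
  "name": "broken-marketplace",
  "plugins": [
    {
      "name": "my-first-plugin",
      "source": "./../plugins/my-first-plugin",
      "colour": "blue"
    }
  ]
}
EOF

# Run the validator only when the CLI is installed, and ignore its exit status.
if command -v claude >/dev/null 2>&1; then
  claude plugin validate "$broken" || true
fi
```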

To look up a message, see [Validation messages](/docs/en/plugins/marketplace-reference#validation-messages). For flags and exit codes, see [`plugin validate`](/docs/en/plugins/cli-reference#plugin-validate).

### Problems that surface when you add or install

A marketplace can pass `claude plugin validate` and still fail when you add it or install from it:

* **When you add the marketplace**: the exact [official marketplace names](/docs/en/plugins/marketplace-reference#reserved-names), such as `claude-plugins-official`, pass validation. When you add a marketplace with one of those names, Claude Code refuses it with a message that starts `The name '<name>' is reserved for official Anthropic marketplaces`.
* **When you install a plugin**:
  * Claude Code doesn't fetch a `github`, `git-subdir`, or other remote source until you install the plugin, so a wrong `repo` or `path` surfaces only then.
  * A relative `source` whose directory doesn't exist also fails at install, with `Source path does not exist: <path>`.
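
Running validation, add, and install in order exercises all three stages. This sketch wraps them in a hypothetical `smoke_test` function and assumes each `claude` command exits with a nonzero status when it fails.

```bash theme={null}
# Hypothetical helper. Arguments: directory, marketplace name, plugin names.
# Assumption: each claude command exits nonzero on failure.
smoke_test() {
  local dir=$1 marketplace=$2 plugin
  shift 2
  # Syntax, required fields, and paths that contain "..".
  claude plugin validate "$dir" || return 1
  # Reserved marketplace names.
  claude plugin marketplace add "$dir" || return 1
  # Wrong remote sources and missing directories.
  for plugin in "$@"; do
    claude plugin install "$plugin@$marketplace" || return 1
  done
  claude plugin list
}
```

For the walkthrough's marketplace, the call would be `smoke_test ./my-marketplace my-marketplace my-first-plugin`. The function leaves the marketplace registered and the plugins installed.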

### Test an edit to a plugin

In [the walkthrough](#create-a-marketplace), you added `my-marketplace` from a local directory with a relative-path `source`. With that setup, Claude Code reads the plugin's files directly from `my-marketplace/plugins/`. Your edits take effect at the next session start or when you run `/reload-plugins` in a session, with no change to the plugin's `version`.
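
Step 1 copied the plugin, so the files to edit are the ones under `my-marketplace/plugins/`, not the original directory. This sketch reproduces the copy in a scratch directory; the skill path `skills/hello/SKILL.md` and its text are assumptions.

```bash theme={null}
work=$(mktemp -d)
# Assumption: the hello skill lives at this path inside the plugin.
skill=skills/hello/SKILL.md

# Recreate step 1: an original plugin and a copy inside the marketplace.
mkdir -p "$work/my-first-plugin/skills/hello" "$work/my-marketplace/plugins"
echo "Greet the user." > "$work/my-first-plugin/$skill"
cp -r "$work/my-first-plugin" "$work/my-marketplace/plugins/"

# Edit the copy inside the marketplace, the one a local marketplace reads.
copy="$work/my-marketplace/plugins/my-first-plugin/$skill"
echo "Keep the greeting to one sentence." >> "$copy"

# The original is unchanged: prints "the copies differ"
cmp -s "$work/my-first-plugin/$skill" "$copy" || echo "the copies differ"
```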

If you host your marketplace in a git repository or at a URL, users who install from it get a copy in the plugin cache. For how they receive a new version, see [Keep users up to date](/docs/en/plugins/host-marketplace#keep-users-up-to-date).

### Remove the marketplace to start over

To remove everything and start over, run `claude plugin marketplace remove my-marketplace` in your shell. The command removes the marketplace and uninstalls its plugins.
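
Because removal also uninstalls the plugins, a full reset has to add the marketplace and install the plugin again. A minimal sketch with a hypothetical `reset_marketplace` function, assuming each `claude` command exits with a nonzero status when it fails:

```bash theme={null}
# Hypothetical helper. Arguments: marketplace name, directory, plugin name.
# Assumption: each claude command exits nonzero on failure.
reset_marketplace() {
  local name=$1 dir=$2 plugin=$3
  # remove takes the marketplace name, and add takes its location.
  claude plugin marketplace remove "$name" || return 1
  claude plugin marketplace add "$dir" || return 1
  claude plugin install "$plugin@$name"
}
```

For the walkthrough's marketplace, the call would be `reset_marketplace my-marketplace ./my-marketplace my-first-plugin`.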

## Host your marketplace

Once you can install a plugin from the marketplace on your own machine, as in [Create a marketplace](#create-a-marketplace), push the marketplace directory to a git host. Before you push, give the marketplace a top-level `name` that other authors are unlikely to pick, because a user [can't have two marketplaces with the same name](/docs/en/plugins/marketplace-reference#marketplace-file).

Your teammates run `claude plugin marketplace add <owner>/<repo>` in their shell for a GitHub repository, or the same command with the repository URL. They then install a plugin by name, as in [the walkthrough](#create-a-marketplace).
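
A first push might look like this sketch. The `publish_marketplace` function, the `main` branch name, and the commit message are assumptions, and it expects an empty remote repository and a configured git identity.

```bash theme={null}
# Hypothetical helper. Arguments: marketplace directory, remote URL.
# Assumptions: the remote exists and is empty, and git has a user name and email.
publish_marketplace() {
  local dir=$1 remote=$2
  git -C "$dir" init || return 1
  # Stage everything, including the hidden .claude-plugin/ folder.
  git -C "$dir" add . || return 1
  git -C "$dir" commit -m "Add plugin marketplace" || return 1
  git -C "$dir" branch -M main || return 1
  git -C "$dir" remote add origin "$remote" || return 1
  git -C "$dir" push -u origin main
}
```

With a hypothetical `your-org/my-marketplace` repository, you would run `publish_marketplace ./my-marketplace git@github.com:your-org/my-marketplace.git`, and a teammate would run `claude plugin marketplace add your-org/my-marketplace`. If a copied plugin has its own `.git` directory, delete that directory from the copy first, or git records the plugin as an embedded repository instead of committing its files.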

For private-repository access, updates, versioning, and renaming or removing entries, see [Host and maintain a marketplace](/docs/en/plugins/host-marketplace).

## Next steps

* [Host and maintain a marketplace](/docs/en/plugins/host-marketplace): pick a host, keep users up to date, and rename or remove plugins safely
* [Marketplace reference](/docs/en/plugins/marketplace-reference): `marketplace.json` fields and source types
* [Manage plugins for your organization](/docs/en/plugins/org): require your marketplace and its plugins on every machine
* [Suggest plugins by relevance](/docs/en/plugins/relevance): have Claude Code suggest a plugin from your marketplace when a session matches