# Plugin dependencies
Source: https://code.claude.com/docs/en/plugins/dependencies

Declare the plugins your plugin depends on, with version ranges such as `^1.2`, and see how Claude Code installs, resolves, and prunes them.

A plugin dependency is another plugin that your plugin relies on, such as one whose MCP server or skill it calls. For each dependency, you can declare a version constraint: a semantic-version range, such as `^2.0` or `~2.1.0`, that you've tested against.

This page is for plugin authors who declare dependencies in `plugin.json` and for marketplace maintainers who tag releases.

> [!NOTE]
>
> These cases are covered on other pages:
>
> * **Installing a plugin that has dependencies**: see [Manage installed plugins](/docs/en/plugins/install#manage-installed-plugins)
> * **Reading a dependency error**: see [Dependency errors](/docs/en/plugins/troubleshooting#dependency-errors)
> * **Declaring the npm and Bun packages that your plugin's own code needs**: see [Node.js package dependencies](/docs/en/plugins/loading#node-js-package-dependencies)

To add a constraint, start at [Declare a dependency with a version constraint](#declare-a-dependency-with-a-version-constraint). If you maintain a plugin that others depend on, [tag your releases](#tag-plugin-releases-for-version-resolution) so their constraints can resolve.

## Declare dependencies

Without a version constraint, your plugin accepts any new release of a dependency. If that release renames an MCP tool your plugin calls, your plugin breaks for everyone who updates.

With a constraint such as `~2.1.0` on a dependency from a git-backed source, users who have your plugin installed keep receiving `2.1.x` patches of the dependency and never move to `2.2`. To upgrade on your own schedule, test against a newer release and then publish a new version of your plugin with a wider constraint.
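
The following sketch shows which releases a `~2.1.0` constraint lets through. It assumes plain `major.minor.patch` versions with no pre-release suffix. The `in_tilde_range` helper and the release numbers are hypothetical, not part of Claude Code:

```bash
# Hypothetical helper: does version $1 satisfy ~$2?
# Assumes both arguments are plain major.minor.patch versions.
in_tilde_range() {
  # major.minor must match, and the patch must be at least the range's patch
  [ "${1%.*}" = "${2%.*}" ] && [ "${1##*.}" -ge "${2##*.}" ]
}

# Hypothetical release history of the dependency
for v in 2.0.9 2.1.0 2.1.4 2.2.0; do
  if in_tilde_range "$v" 2.1.0; then
    echo "$v is in range"
  else
    echo "$v is out of range"
  fi
done
```

Only `2.1.0` and `2.1.4` are in range, so users receive the patch release but stay off `2.2.0`.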

### Declare a dependency with a version constraint

List dependencies in the `dependencies` array of your plugin's `.claude-plugin/plugin.json`. The following manifest declares one unversioned dependency and one constrained dependency:

```json .claude-plugin/plugin.json theme={null}
{
  "name": "deploy-kit",
  "version": "3.1.0",
  "dependencies": [
    "audit-logger",
    { "name": "secrets-vault", "version": "~2.1.0" }
  ]
}
```

An entry can be a string: the plugin name alone, such as `"audit-logger"` in this manifest, or `"name@marketplace"` to resolve it in another marketplace. With a bare string, your plugin accepts any version of the dependency.
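
As a rough model of the two string forms, this sketch expands an entry to its `name@marketplace` identifier. It assumes a bare name resolves in the declaring plugin's own marketplace. The `qualify_entry` helper and the marketplace names are illustrative:

```bash
# Hypothetical helper: $1 is the string entry, $2 the declaring plugin's marketplace.
qualify_entry() {
  case $1 in
    *@*) echo "$1" ;;    # the entry already names a marketplace
    *)   echo "$1@$2" ;; # assumption: a bare name uses the declaring plugin's marketplace
  esac
}

qualify_entry audit-logger your-marketplace
# prints audit-logger@your-marketplace
qualify_entry audit-logger@your-shared-marketplace your-marketplace
# prints audit-logger@your-shared-marketplace
```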

To set a version constraint, use an object with these fields, each a string:

| Field | Description |
| :- | :- |
| `name` | The dependency's plugin name, as it appears in its marketplace entry. Claude Code looks it up in the same marketplace as the declaring plugin unless you set `marketplace`. Required. |
| `version` | A [semantic-version range](https://github.com/npm/node-semver#ranges) such as `~2.1.0`, `^2.0`, `>=1.4`, or `=2.1.0`. For a git-backed dependency, check that its maintainer [tags releases](#tag-plugin-releases-for-version-resolution), and see [how a constraint resolves against tags](#how-a-constraint-resolves-against-tags). |
| `marketplace` | A different marketplace to resolve `name` in. An allowlist controls cross-marketplace dependencies, as described in [Depend on a plugin from another marketplace](#depend-on-a-plugin-from-another-marketplace). |
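
A minimal sketch of a manifest that uses all three fields might look like the following. It writes to a temporary directory, and the `>=1.4` range on `audit-logger` and the `your-shared-marketplace` name are assumptions for illustration:

```bash
# Scratch plugin directory, so nothing in your project changes
dir=$(mktemp -d)
mkdir -p "$dir/.claude-plugin"

# First entry: name and version. Second entry: all three fields.
# The >=1.4 range and the marketplace name are illustrative assumptions.
cat > "$dir/.claude-plugin/plugin.json" <<'EOF'
{
  "name": "deploy-kit",
  "version": "3.1.0",
  "dependencies": [
    { "name": "secrets-vault", "version": "~2.1.0" },
    { "name": "audit-logger", "version": ">=1.4", "marketplace": "your-shared-marketplace" }
  ]
}
EOF

cat "$dir/.claude-plugin/plugin.json"
```

The second entry crosses marketplaces, so the allowlist applies to it.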

A range doesn't match pre-release versions such as `2.0.0-beta.1` unless you opt in with a pre-release suffix such as `^2.0.0-0`.
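
This sketch illustrates the opt-in for ranges of the form `^X.0.0` and `^X.0.0-0`, with `X` at least 1. It assumes node-semver's default rule, under which a pre-release matches only when the range has a pre-release suffix on the same `major.minor.patch`. The `caret_matches` helper is hypothetical:

```bash
# Hypothetical helper: does version $1 satisfy range $2?
# Handles only ^X.0.0 and ^X.0.0-0 with X >= 1.
caret_matches() {
  local base=${2#^}
  local v_core=${1%%-*}    # version without its pre-release suffix
  local b_core=${base%%-*} # range base without its pre-release suffix

  # The major version must match
  if [ "${v_core%%.*}" != "${b_core%%.*}" ]; then return 1; fi
  # A stable release with the same major version is in range
  if [ "$1" = "$v_core" ]; then return 0; fi
  # Assumed node-semver rule: the range must carry a suffix on the same core version
  [ "$base" != "$b_core" ] && [ "$v_core" = "$b_core" ]
}

for range in '^2.0.0' '^2.0.0-0'; do
  for v in 2.0.0-beta.1 2.1.0-beta.1 2.3.0; do
    if caret_matches "$v" "$range"; then result=yes; else result=no; fi
    echo "$range matches $v: $result"
  done
done
```

Under that rule, `^2.0.0-0` matches `2.0.0-beta.1` but not `2.1.0-beta.1`.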

### Bundle plugins for a team

To let users install a curated set of plugins with one command, publish a plugin whose manifest contains a `name` and a `dependencies` array. A plugin manifest needs only `name`, so this is a valid plugin.

For example, a platform team can publish role-specific bundles in an internal marketplace so users run one `claude plugin install` command instead of installing each plugin separately:

```json .claude-plugin/plugin.json theme={null}
{
  "name": "backend-standard",
  "version": "1.0.0",
  "description": "Standard plugin set for backend engineers",
  "dependencies": [
    "secrets-vault",
    "deploy-kit",
    { "name": "db-migrate", "version": "^3.0" },
    "oncall-runbook"
  ]
}
```

To add a plugin to the standard set later, publish a new `backend-standard` version with the extra dependency. When the marketplace doesn't [auto-update by default](/docs/en/plugins/loading#which-marketplaces-and-plugins-auto-update), users either turn on auto-update for the marketplace or update manually:

* **Turn on auto-update for the marketplace**: the next auto-update moves the bundle to the new version and installs [the added dependency](#when-a-dependency-installs-automatically). That install requires Claude Code v2.1.319 or later.
* **Update manually**: run `claude plugin update backend-standard` in a shell, then `/reload-plugins` in an open session to install the newly added dependencies.

For either option, your users follow the steps in [Keep plugins updated](/docs/en/plugins/install#keep-plugins-updated).
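
A minimal sketch of the author's side of that change follows. The `1.1.0` version number and the added `log-search` plugin are hypothetical, and the manifest goes to a temporary directory:

```bash
# Scratch copy of the bundle
bundle=$(mktemp -d)
mkdir -p "$bundle/.claude-plugin"

# Hypothetical new version 1.1.0 with a hypothetical extra dependency, log-search
cat > "$bundle/.claude-plugin/plugin.json" <<'EOF'
{
  "name": "backend-standard",
  "version": "1.1.0",
  "description": "Standard plugin set for backend engineers",
  "dependencies": [
    "secrets-vault",
    "deploy-kit",
    { "name": "db-migrate", "version": "^3.0" },
    "oncall-runbook",
    "log-search"
  ]
}
EOF

# After you publish, users who update manually run:
#   claude plugin update backend-standard   (in a shell)
#   /reload-plugins                         (in an open session)
```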

To deploy a bundle to everyone in an organization, an administrator adds it to `enabledPlugins` in managed settings. See [Pre-install and require plugins](/docs/en/plugins/org#pre-install-and-require-plugins).

### Depend on a plugin from another marketplace

By default, Claude Code doesn't install a dependency from a marketplace other than the declaring plugin's own, unless the user already has that dependency installed and enabled at the same scope. This default prevents one marketplace from silently installing plugins from a source the user hasn't reviewed.

To allow the install, add the target marketplace's name to the `allowCrossMarketplaceDependenciesOn` allowlist in the root marketplace's `marketplace.json`. The root marketplace is the one that hosts the plugin the user is installing.

The following `marketplace.json` allows `deploy-kit` to depend on a plugin from `your-shared-marketplace`:

```json .claude-plugin/marketplace.json theme={null}
{
  "name": "your-marketplace",
  "owner": { "name": "Your Org" },
  "allowCrossMarketplaceDependenciesOn": ["your-shared-marketplace"],
  "plugins": [
    {
      "name": "deploy-kit",
      "source": "./deploy-kit",
      "dependencies": [
        { "name": "audit-logger", "marketplace": "your-shared-marketplace" }
      ]
    }
  ]
}
```

If you leave `your-shared-marketplace` off this allowlist and a user installs `deploy-kit`, Claude Code doesn't install `audit-logger` for it. What the user sees depends on where the dependency is declared:

* **Dependency declared in the marketplace entry**: `claude plugin install` refuses the install with a message that contains `Dependency "audit-logger@your-shared-marketplace" (required by deploy-kit@your-marketplace) is in marketplace "your-shared-marketplace", which is not in the allowlist` and names the field to set
* **Dependency declared in `plugin.json`**: the install completes without `audit-logger`, and `deploy-kit` then fails to load

The allowlist check doesn't apply to a dependency that is already enabled. If a user installs `audit-logger` from `your-shared-marketplace` themselves first, at the same scope, `deploy-kit` then installs without any change to the allowlist.
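
The rules in this section can be sketched as one decision. The sketch covers only a direct dependency of the plugin being installed, so the declaring plugin's marketplace is the root marketplace. The `dependency_allowed` helper and its arguments are hypothetical:

```bash
# Hypothetical helper. Arguments:
#   $1 dependency's marketplace, $2 root marketplace,
#   $3 "yes" if already installed and enabled at the same scope,
#   remaining arguments: allowCrossMarketplaceDependenciesOn entries
dependency_allowed() {
  local dep_market=$1 root_market=$2 enabled=$3 allowed
  shift 3
  if [ "$dep_market" = "$root_market" ]; then return 0; fi # same marketplace
  if [ "$enabled" = yes ]; then return 0; fi               # allowlist check skipped
  for allowed in "$@"; do
    if [ "$allowed" = "$dep_market" ]; then return 0; fi   # on the allowlist
  done
  return 1
}

# Empty allowlist and not yet enabled
if dependency_allowed your-shared-marketplace your-marketplace no; then
  echo allowed
else
  echo blocked
fi
# prints blocked
```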

### Test a plugin and its dependency locally

If you're developing a plugin and the plugin it depends on at the same time, start Claude Code from your shell and load both with [`--plugin-dir`](/docs/en/plugins/cli-reference#flags-that-load-a-plugin-for-one-session):

```bash theme={null}
claude --plugin-dir ./my-dependency --plugin-dir ./my-plugin
```

The local copy of the dependency satisfies your plugin's dependency entry, so you don't need to install the dependency from its marketplace.

* **No `version` needed**: the dependency's local `plugin.json` doesn't need a `version`, because a [version constraint](#declare-a-dependency-with-a-version-constraint) isn't checked against a local copy.
* **Entries that name a marketplace**: an entry that names a marketplace also matches the local copy on Claude Code v2.1.242 or later.

Until you install the dependency from its marketplace, your plugin stops loading whenever the local copy is disabled or absent:

* **You disabled the local copy**: your plugin is disabled at the next plugin load, with an error that ends `is disabled — enable it or remove the dependency`. When the error names the dependency as `<name>@inline`, that identifier refers to the `--plugin-dir` copy.
* **You started a session without the dependency's `--plugin-dir` flag**: the error reports the dependency as not installed. Pass the flag again, or install the dependency from its marketplace.

When both plugins are in one parent folder, you can pass that folder to `--plugin-dir` once. If the folder isn't itself a plugin, Claude Code loads it as a [folder of plugins](/docs/en/plugins/create#load-a-folder-of-plugins). This requires Claude Code v2.1.265 or later.
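
A minimal sketch of that layout follows, assuming each plugin's `name` matches its folder name. The `^1.0` constraint is hypothetical. The script prints the `claude` command instead of running it:

```bash
# Parent folder with no .claude-plugin of its own, so it isn't itself a plugin
workspace=$(mktemp -d)
mkdir -p "$workspace/my-dependency/.claude-plugin" "$workspace/my-plugin/.claude-plugin"

# The local dependency sets no version
echo '{ "name": "my-dependency" }' > "$workspace/my-dependency/.claude-plugin/plugin.json"

# Hypothetical ^1.0 constraint, which isn't checked against the local copy
cat > "$workspace/my-plugin/.claude-plugin/plugin.json" <<'EOF'
{
  "name": "my-plugin",
  "dependencies": [{ "name": "my-dependency", "version": "^1.0" }]
}
EOF

# One flag for both plugins
echo "claude --plugin-dir $workspace"
```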

## Release a plugin that others depend on

If you maintain a plugin that other plugins depend on with a version constraint, tag its releases so those constraints can resolve. A constraint resolves against git tags on the repository that hosts the plugin. Tag the repository that the plugin's [plugin source](/docs/en/plugins/marketplace-reference#plugin-sources) in `marketplace.json` points at:

* **`github`, `url`, or `git-subdir` source**: the plugin's own repository, so the plugin's author creates the tags
* **Relative path such as `./plugins/secrets-vault`**: the marketplace repository, so the marketplace maintainer creates the tags

### Create a release tag

Tag each release as `<plugin-name>--v<version>`, where `<version>` matches the `version` field in that commit's `plugin.json`. The plugin-name prefix lets one marketplace repository host several plugins with independent version histories.
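
This sketch builds the tag name from a manifest to show the format. The `json_field` helper is hypothetical and isn't a full JSON parser: it assumes one key per line, with the top-level key appearing first:

```bash
# Hypothetical helper: print the first string value of key $1 in file $2.
# Assumes one key per line, with the top-level key appearing first.
json_field() {
  sed -n "s/^ *\"$1\": *\"\([^\"]*\)\".*/\1/p" "$2" | head -n 1
}

# Sample manifest in a temporary file
manifest=$(mktemp)
cat > "$manifest" <<'EOF'
{
  "name": "secrets-vault",
  "version": "2.1.0"
}
EOF

# <plugin-name>--v<version>
tag="$(json_field name "$manifest")--v$(json_field version "$manifest")"
echo "$tag"
# prints secrets-vault--v2.1.0
```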

To create the tag, run [`claude plugin tag`](/docs/en/plugins/cli-reference#plugin-tag) from the plugin directory, with an `origin` remote configured to receive the pushed tag:

```bash theme={null}
claude plugin tag --push
```

The command builds the tag name from the plugin's manifest. Before creating the tag, it runs these checks:

* Validates the plugin
* Checks that `plugin.json` and the marketplace entry agree on the version, when the plugin directory is inside a marketplace checkout
* Requires a clean working tree under the plugin directory
* Refuses if the tag already exists

A successful run prints `Created tag secrets-vault--v2.1.0`. With `--push`, it also prints `Pushed to origin`. Without `--push`, it prints the `git push` command to run yourself.

Pass `--dry-run` to see the plan without creating anything.

The [`claude plugin tag` reference](/docs/en/plugins/cli-reference#plugin-tag) lists the remaining flags.

You can also run `git tag secrets-vault--v2.1.0` directly, as long as you keep the `version` in `plugin.json` and in the marketplace entry in sync yourself.
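
If you tag by hand, a small wrapper can approximate three of the checks that `claude plugin tag` runs. This sketch skips plugin validation and assumes you pass in both version strings yourself. The `manual_tag` function is hypothetical:

```bash
# Hypothetical wrapper; run it from the plugin directory.
#   $1 plugin name, $2 version in plugin.json, $3 version in the marketplace entry
manual_tag() {
  local tag="${1}--v${2}"
  if [ "$2" != "$3" ]; then
    echo "plugin.json has $2 but the marketplace entry has $3" >&2
    return 1
  fi
  # Any output means uncommitted or untracked files under this directory
  if [ -n "$(git status --porcelain -- .)" ]; then
    echo "working tree is not clean" >&2
    return 1
  fi
  if git rev-parse -q --verify "refs/tags/$tag" > /dev/null; then
    echo "$tag already exists" >&2
    return 1
  fi
  # Create the tag and print the push command to run yourself
  git tag "$tag" && echo "git push origin $tag"
}
```

For example, `manual_tag secrets-vault 2.1.0 2.1.0` creates `secrets-vault--v2.1.0` in a clean checkout that doesn't have that tag yet.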

### Constrain a dependency that has a non-git source

Tag-based resolution applies only to git-backed sources. For a dependency with an `npm`, `archive`, or `command` [plugin source](/docs/en/plugins/marketplace-reference#plugin-sources), your users can get a version outside the constraint. The constraint is still checked when the plugin loads, and the dependent plugin is disabled if the installed version doesn't satisfy it.

For `npm`, `archive`, and `command` sources, the version checked is the `version` in the dependency's `plugin.json`. Set one there before you constrain that dependency, because a `plugin.json` that sets no version satisfies no constraint.
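
The load-time check for these sources can be sketched as follows, assuming a `~major.minor.patch` constraint and plain versions with no pre-release suffix. The `load_check` helper and its output strings are hypothetical:

```bash
# Hypothetical helper: $1 is the version in the dependency's plugin.json
# (empty if unset), $2 is a ~major.minor.patch constraint.
load_check() {
  local base=${2#"~"}
  if [ -z "$1" ]; then
    echo disabled # no version satisfies no constraint
  elif [ "${1%.*}" = "${base%.*}" ] && [ "${1##*.}" -ge "${base##*.}" ]; then
    echo loaded
  else
    echo disabled # installed version is outside the range
  fi
}

load_check 2.1.3 '~2.1.0' # prints loaded
load_check 3.0.0 '~2.1.0' # prints disabled
load_check ''    '~2.1.0' # prints disabled
```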

Claude Code never installs a dependency with a `command` source itself, so users [install it first](/docs/en/plugins/marketplace-reference#command-plugin-source). It also never runs a dependency's [`headersHelper`](/docs/en/plugins/host-marketplace#authenticate-archive-downloads). If a dependency's marketplace entry sets one, users install that dependency before they install your plugin.

### When a dependency installs automatically

Besides `claude plugin install`, these operations also install a missing declared dependency, and the [`command` and `headersHelper` limits](#constrain-a-dependency-that-has-a-non-git-source) apply to them too:

* `/reload-plugins`
* Auto-update of the dependent plugin's marketplace
* Re-running `claude plugin install` on the dependent plugin
* Updating the dependent plugin with `claude plugin update` or **Update now** in `/plugin`, unless [non-essential traffic is turned off](/docs/en/plugins/troubleshooting#dependency-errors). Requires Claude Code v2.1.319 or later
* `claude plugin marketplace add`

## How dependencies behave for your users

These sections describe how Claude Code resolves, checks, and combines the constraints you declare once your plugin is installed alongside others.

### How a constraint resolves against tags

To resolve `{ "name": "secrets-vault", "version": "~2.1.0" }` against tags, Claude Code looks up the highest `secrets-vault--v` tag that satisfies `~2.1.0` on the repository that hosts `secrets-vault`. If that release doesn't support a user's Claude Code version, the user can get [an earlier release](/docs/en/plugins/publish#offer-an-earlier-compatible-release) that satisfies `~2.1.0`. When no tag satisfies `~2.1.0`, the install either fails or uses the marketplace's current copy:

* **Plugin with its own repository**: the install fails with a message containing `Dependency "secrets-vault@your-marketplace" has no git tag satisfying`.
* **Plugin referenced by a relative path**: the install uses the marketplace's current copy instead, and the constraint is checked when the plugin loads. If that copy is outside the range, the dependent plugin stays disabled and `claude plugin list` shows `Requires "secrets-vault@your-marketplace" ~2.1.0, installed 3.0.0`.

If you added the marketplace as a local folder path and that folder is a git repository, a constraint on a plugin referenced by a relative path resolves against the folder's git tags. A local folder that isn't a git repository has no tags, so Claude Code installs the dependency from the folder's current contents instead.
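
The tag lookup and its two fallbacks can be sketched as follows. The sketch handles only `~major.minor.patch` ranges, ignores pre-release tags, and leaves out the Claude Code compatibility step. The helpers, their output strings, and the tag list are hypothetical:

```bash
# Hypothetical helper: read tags on stdin, print the highest version of
# plugin $1 that satisfies ~$2. The sed pattern drops pre-release tags.
highest_tilde_version() {
  sed -n "s/^$1--v\([0-9]*\.[0-9]*\.[0-9]*\)\$/\1/p" |
    while read -r v; do
      if [ "${v%.*}" = "${2%.*}" ] && [ "${v##*.}" -ge "${2##*.}" ]; then echo "$v"; fi
    done |
    sort -t. -k3,3n | tail -n 1 # numeric patch order, so 2.1.10 beats 2.1.2
}

# Hypothetical helper: $3 is "relative" or "own-repo"
resolve_dependency() {
  local v
  v=$(highest_tilde_version "$1" "$2")
  if [ -n "$v" ]; then
    echo "$1--v$v"
  elif [ "$3" = relative ]; then
    echo "marketplace copy" # constraint is checked at load instead
  else
    echo "install fails"
  fi
}

# Hypothetical tags in one repository
tags='secrets-vault--v2.0.3
secrets-vault--v2.1.10
secrets-vault--v2.1.2
secrets-vault--v2.2.0
audit-logger--v2.1.99'

echo "$tags" | resolve_dependency secrets-vault 2.1.0 own-repo # prints secrets-vault--v2.1.10
echo "$tags" | resolve_dependency secrets-vault 2.5.0 relative # prints marketplace copy
```

To try it on a real repository, pipe in the output of `git tag --list` instead of the sample list.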

### Confirm the resolved version

To confirm which version a constraint resolved to, run `claude plugin list` in your shell. A tag-resolved dependency shows its version with a 12-character commit suffix, such as `2.1.0-8713c5b11005`.

For a tag-resolved dependency, constraint checks use the tag's version rather than the `version` in `plugin.json`, even if `plugin.json` at that commit lags behind.

If you force-move a tag to a different commit, the next install fetches that commit's content instead of reusing a stale cached copy. See [Versions and updates](/docs/en/plugins/loading#versions-and-updates) for how a plugin's version becomes its cache key.
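
This sketch splits the displayed value into its version and commit parts:

```bash
# Value as shown by claude plugin list
resolved=2.1.0-8713c5b11005

# Split on the last hyphen, so a pre-release suffix stays with the version
version=${resolved%-*}
commit=${resolved##*-}

echo "$version" # prints 2.1.0
echo "$commit"  # prints 8713c5b11005
```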

### Combine constraints from several plugins

When several installed plugins constrain the same dependency and Claude Code installs or updates it from tags, it looks up the highest tag that satisfies all of their ranges.

Common combinations resolve like this:

| Plugin A requires | Plugin B requires | Result |
| :- | :- | :- |
| `^2.0` | `>=2.1` | A `2.x` version at or above `2.1.0` satisfies both plugins. |
| `~2.1` | `~3.0` | Installing plugin B fails with a `has conflicting version requirements` message. Plugin A and the dependency stay as they were. |
| `=2.1.0` | none | The dependency stays at `2.1.0`. Auto-update skips newer versions while plugin A is installed. |

If the installed plugins' ranges don't overlap, auto-update leaves that dependency at its current version, and the `/plugin` **Errors** tab shows an entry naming the constraining plugin. If they overlap but no tag falls in the overlap, auto-update falls back to the marketplace's current copy, and skips the update when that copy's `version` falls outside any installed plugin's range.
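
One way to model the combination is to write each range as a `low:high` interval that includes `low` and excludes `high`, then intersect the intervals. In this sketch, the notation, the helpers, the tagged versions, and `999.0.0` as a stand-in for "no upper bound" are all assumptions:

```bash
# Hypothetical helper: map major.minor.patch to a comparable integer.
# Assumes each part is below 1000.
version_key() {
  echo "$1" | awk -F. '{ print $1 * 1000000 + $2 * 1000 + $3 }'
}

# Hypothetical helper: ranges as low:high arguments, tagged versions on stdin
combine_ranges() {
  local low=0 high=999000000 best="" best_key=-1 range lo hi v k
  # Intersect: keep the largest lower bound and the smallest upper bound
  for range in "$@"; do
    lo=$(version_key "${range%:*}")
    hi=$(version_key "${range#*:}")
    if [ "$lo" -gt "$low" ]; then low=$lo; fi
    if [ "$hi" -lt "$high" ]; then high=$hi; fi
  done
  # Pick the highest tagged version inside the intersection
  while read -r v; do
    k=$(version_key "$v")
    if [ "$k" -ge "$low" ] && [ "$k" -lt "$high" ] && [ "$k" -gt "$best_key" ]; then
      best=$v
      best_key=$k
    fi
  done
  if [ "$low" -ge "$high" ]; then
    echo conflict # the ranges don't overlap
  else
    echo "${best:-marketplace copy}" # fallback when no tag is in the overlap
  fi
}

# Hypothetical tagged versions
versions='2.0.5
2.1.0
2.3.1
3.0.2'

echo "$versions" | combine_ranges 2.0.0:3.0.0 2.1.0:999.0.0 # ^2.0 and >=2.1, prints 2.3.1
echo "$versions" | combine_ranges 2.1.0:2.2.0 3.0.0:3.1.0   # ~2.1 and ~3.0, prints conflict
```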

When a user uninstalls the last plugin that constrains a dependency, the dependency is no longer constrained to a version range and resumes tracking its marketplace entry on the next update.

### Dependencies when your plugin loads from claude.ai

When a user turns your plugin on for their claude.ai account, Claude Code loads it as `<name>@synced`, [with no marketplace](/docs/en/plugins/loading#synced-plugins). For that copy of your plugin, Claude Code counts a dependency entry that names a marketplace as met when the user has either of these:

* **The dependency from its marketplace**: installed from the marketplace your entry names, and enabled. Claude Code checks a `version` range in your entry against the installed copy's version.
* **A claude.ai plugin of the same name**: enabled from their claude.ai account. Claude Code checks a `version` range in your entry against that plugin's `version`, and a plugin that states no `version` passes the check.

If you tell users to turn your plugin on from claude.ai, tell them to turn the dependency on there too, or to install it from its marketplace.

A claude.ai plugin meets the entry only when your plugin also loads from claude.ai.
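
The rules in this section can be sketched as one check. It assumes the providing plugin is enabled and the range has the form `~major.minor.patch`. The `entry_met` helper and its arguments are hypothetical:

```bash
# Hypothetical helper. Arguments:
#   $1 how your plugin loads: synced or marketplace
#   $2 what provides the dependency: synced or marketplace (assumed enabled)
#   $3 the provider's version, empty if a claude.ai plugin states none
#   $4 the base of a ~ range, empty if the entry has no range
entry_met() {
  if [ "$2" = synced ]; then
    # A claude.ai plugin counts only when your plugin also loads from claude.ai
    if [ "$1" != synced ]; then return 1; fi
    # A claude.ai plugin that states no version passes the check
    if [ -z "$3" ]; then return 0; fi
  fi
  if [ -z "$4" ]; then return 0; fi # no range to check
  [ "${3%.*}" = "${4%.*}" ] && [ "${3##*.}" -ge "${4##*.}" ]
}

if entry_met synced synced '' 2.1.0; then echo met; else echo unmet; fi         # prints met
if entry_met marketplace synced 2.1.3 2.1.0; then echo met; else echo unmet; fi # prints unmet
```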

## See also

* [`claude plugin prune`](/docs/en/plugins/cli-reference#plugin-prune): remove auto-installed dependencies no plugin needs anymore
* [Host a marketplace](/docs/en/plugins/host-marketplace): release channels and recommending other plugins