# Host and maintain a marketplace
Source: https://code.claude.com/docs/en/plugins/host-marketplace

Publish a plugin marketplace where users can reach it, grant access to a private one, and release updates and renames without breaking installs.

Hosting a marketplace means putting your `marketplace.json` catalog where other people can add it with `/plugin marketplace add`, install its plugins, and keep receiving your changes after you push.

This page is for the person who operates a marketplace.

> [!NOTE]
>
> These cases are covered on other pages:
>
> * **You haven't written the catalog file yet**: start with [Create a marketplace](/docs/en/plugins/create-marketplace)
> * **You want to require, restrict, or pre-install marketplaces across an organization's machines**: read [Manage plugins for your organization](/docs/en/plugins/org)

Start with [Host your marketplace](#host-your-marketplace) to pick a host and the command your users run. Read [Keep users up to date](#keep-users-up-to-date) before your first release. Read [Rename or remove a plugin](#rename-or-remove-a-plugin) before you change a plugin's `name`.

## Host your marketplace

You can host the marketplace on GitHub, on another git host, as a hosted `marketplace.json` URL, or in a directory on a shared filesystem. Send your users the add command for your host and tell them what they need on their machine:

| Host | Users run, in a Claude Code session | What users need |
| :- | :- | :- |
| GitHub | `/plugin marketplace add your-org/your-marketplace` | `git`, and for a private repository the access described under [Grant access to a private marketplace](#grant-access-to-a-private-marketplace) |
| GitLab, Bitbucket, GitHub Enterprise Server, or another git host | `/plugin marketplace add https://gitlab.example.com/team/plugins.git` | `git`, and access to the host from their machine. Send the full URL, because `owner/repo` shorthand always means github.com |
| A hosted `marketplace.json` URL | `/plugin marketplace add https://plugins.example.com/marketplace.json` | HTTPS access to the URL. Users don't need `git` for the catalog itself |
| A directory on a shared filesystem | `/plugin marketplace add /Volumes/shared/claude-plugins` | Read access to the path |

To pin a branch or tag of a GitHub or git-URL marketplace, tell users to append `#<ref>`, as in `your-org/your-marketplace#stable`. The [plugin commands reference](/docs/en/plugins/cli-reference#plugin-marketplace-add) lists every form the command accepts.

Users install a plugin as `<plugin>@<marketplace>`, combining the entry's `name` with the top-level `name` in your `marketplace.json`, as in `/plugin install code-formatter@your-marketplace`.

### Register the marketplace for everyone in a repository

To share the marketplace with everyone who works in one repository, run `claude plugin marketplace add your-org/your-marketplace --scope project` there once from your shell and commit the `.claude/settings.json` it writes. Claude Code then registers the marketplace for each teammate who [trusts the folder](/docs/en/plugins/org#require-plugins-per-repository).
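
A minimal sketch of those two steps as one shell function, assuming `claude` and `git` are on `PATH` and you run it from the repository root. The function name and the commit message are hypothetical.

```bash theme={null}
# Hypothetical helper: register a marketplace at project scope, then commit
# only the .claude/settings.json file that the add command writes.
register_marketplace() {
  claude plugin marketplace add "$1" --scope project &&
    git add .claude/settings.json &&
    git commit -m "Register the $1 plugin marketplace" -- .claude/settings.json
}
```

Call it as `register_marketplace your-org/your-marketplace`. Chaining with `&&` skips the commit when the add command fails.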

### Avoid relative-path entries in a URL-hosted marketplace

When users add your marketplace as a bare `marketplace.json` URL, Claude Code downloads only that file. An entry in your `plugins` array whose `source` is a relative path such as `./plugins/formatter` then fails at install with [`its marketplace entry path does not stay inside the marketplace directory`](/docs/en/plugins/troubleshooting#plugins-with-relative-paths-fail-in-url-based-marketplaces). Give every entry a source that can be fetched on its own, such as a `github` repository or an `archive` URL, or host the marketplace in a git repository so Claude Code clones the whole tree.
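
One way to catch these entries before you publish is a text search over the catalog. This is a rough sketch rather than a JSON parser: it assumes each `source` key sits on the same line as its value, and it matches only paths that start with `./` or `../`. The function name and the sample catalog are hypothetical.

```bash theme={null}
# Hypothetical helper: print each line whose "source" value starts with ./ or ../
find_relative_sources() {
  grep -nE '"source"[[:space:]]*:[[:space:]]*"\.\.?/' "$1"
}

# Hypothetical catalog with one relative-path entry and one github entry.
catalog=$(mktemp)
cat > "$catalog" <<'EOF'
{
  "name": "your-marketplace",
  "owner": { "name": "Your Org" },
  "plugins": [
    { "name": "formatter", "source": "./plugins/formatter" },
    { "name": "linter", "source": { "source": "github", "repo": "your-org/linter" } }
  ]
}
EOF

find_relative_sources "$catalog"  # prints line 5, the formatter entry
```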

### Stay within the download limits for hosted files

When users add your marketplace as a `marketplace.json` URL, or install an entry with an [`archive`](/docs/en/plugins/marketplace-reference#archive-plugin-source) source, Claude Code downloads the file from your server. The download fails when it exceeds a limit in this table, so size your files and configure your server to stay inside them.

| File | Largest download | Time for your server to respond | Redirects |
| :- | :- | :- | :- |
| `marketplace.json` from a `url` marketplace source | 5 MiB | 10 seconds | A redirect to a different origin must use `https://` and can't point at a loopback, link-local, or cloud-metadata host, so a redirect from `https://` to `http://` fails |
| Zip from an `archive` plugin source | 256 MiB | 120 seconds | At most five. Every redirect target must use `https://` and can't point at a loopback, link-local, or cloud-metadata host |

When a redirect points to a different origin, the redirected request carries none of the headers you configured on the marketplace source or the plugin entry.

After an archive downloads, the install fails when the zip exceeds any of these extraction limits:

* **Entries**: 100,000 files and directories
* **File size**: 512 MiB for any one file, uncompressed
* **Total size**: 1 GiB uncompressed
* **Compression ratio**: uncompressed content 50 times the size of the zip
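
The size limits above can be checked before you upload. This sketch assumes the zip was built from the directory you pass and measures the directory instead of reading the zip, so the entry count can differ slightly from what Claude Code counts. The function name is hypothetical.

```bash theme={null}
# Hypothetical helper: compare a plugin directory and its zip with the limits.
# Assumption: the zip ($2) contains exactly the contents of the directory ($1).
check_archive_limits() {
  mib=$((1024 * 1024))
  zip_size=$(($(wc -c < "$2")))
  entries=$(($(find "$1" -mindepth 1 | wc -l)))
  total=$(($(find "$1" -type f -exec cat {} + | wc -c)))
  # -size +Nc selects files larger than N bytes.
  oversized=$(find "$1" -type f -size +$((512 * mib))c)

  failed=0
  if [ "$zip_size" -gt $((256 * mib)) ]; then echo "zip is over 256 MiB"; failed=1; fi
  if [ "$entries" -gt 100000 ]; then echo "over 100,000 entries"; failed=1; fi
  if [ -n "$oversized" ]; then echo "over 512 MiB: $oversized"; failed=1; fi
  if [ "$total" -gt $((1024 * mib)) ]; then echo "over 1 GiB uncompressed"; failed=1; fi
  if [ "$total" -gt $((50 * zip_size)) ]; then echo "compression ratio is over 50"; failed=1; fi
  return "$failed"
}
```

For example, `check_archive_limits ./my-plugin ./my-plugin-2.1.0.zip` prints nothing and returns 0 when every limit holds, which makes it usable as a release step.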

### Edit plugins in place on a shared directory

When users add your marketplace from a shared directory, Claude Code reads plugins with relative-path sources directly from that directory instead of copying them. Users see your edits when they next start a session or run `/reload-plugins`, without an update step or a version bump.

### Keep plugin files out of Git LFS

Keep the files your plugins need out of [Git LFS](https://git-lfs.com). When users add a marketplace hosted in a git repository, or install a git-based plugin it lists, Claude Code clones that marketplace or plugin repository onto their machine. The clone never downloads LFS content, so LFS-tracked files arrive as pointer files.
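
Git LFS marks the paths it tracks with `filter=lfs` in `.gitattributes`, so a search for that attribute is a quick way to see what would arrive as a pointer. This sketch assumes the rules live in `.gitattributes` files inside the repository. The function name and the sample rule are hypothetical.

```bash theme={null}
# Hypothetical helper: list every LFS rule in the .gitattributes files under $1,
# skipping the .git directory.
list_lfs_rules() {
  find "$1" -name .git -prune -o -name .gitattributes -type f \
    -exec grep -Hn 'filter=lfs' {} +
}

# Hypothetical repository that tracks *.bin files with LFS.
repo=$(mktemp -d)
echo '*.bin filter=lfs diff=lfs merge=lfs -text' > "$repo/.gitattributes"

list_lfs_rules "$repo"
```

No output means no rule was found. For each rule it prints, check whether the pattern matches a file that a plugin needs.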

### Share files within a marketplace with symlinks

To share files between your plugin and other parts of the same marketplace, create symbolic links inside your plugin directory. When Claude Code copies the plugin into its cache, it handles each symlink by where the target resolves:

* **Within the plugin's own directory**: the symlink is preserved as a relative symlink in the cache, so it keeps resolving to the copied target at runtime.
* **Elsewhere within the same marketplace**: the symlink is dereferenced. The target's content is copied into the cache in its place. This lets a meta-plugin's `skills/` directory link to skills defined by other plugins in the marketplace.
* **Outside the marketplace**: the symlink is skipped for security.

For plugins installed from a local path, or from a [`command` source](/docs/en/plugins/marketplace-reference#command-plugin-source) whose `mode` is the default `copy`, Claude Code preserves only symlinks that resolve within the plugin's own directory and skips all others.

The following command, run from the plugin's root directory, creates a link from inside a marketplace plugin to a shared skill defined by a sibling plugin. On Windows, use `mklink /D` from an elevated Command Prompt or with Developer Mode enabled:

```bash theme={null}
# The target resolves from the link's directory (./skills), so ../.. is the plugin's parent
ln -s ../../shared-plugin/skills/foo ./skills/foo
```
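
To predict which of the three cases a link falls into, resolve it and compare the result with the plugin and marketplace roots. This is a sketch of the rule as described here, not Claude Code's own code. It assumes `realpath` is installed, and the function name and `meta-plugin` layout are hypothetical.

```bash theme={null}
# Hypothetical helper. Arguments: symlink, plugin root, marketplace root.
classify_symlink() {
  target=$(realpath "$1") || return 1
  plugin_root=$(realpath "$2") || return 1
  market_root=$(realpath "$3") || return 1
  # Test the plugin root first, because it is also inside the marketplace root.
  case $target in
    "$plugin_root"/*) echo preserved ;;
    "$market_root"/*) echo dereferenced ;;
    *) echo skipped ;;
  esac
}

# Hypothetical layout: two sibling plugins, one linking to the other's skill.
market=$(mktemp -d)
meta="$market/plugins/meta-plugin"
mkdir -p "$meta/skills" "$market/plugins/shared-plugin/skills/foo"
ln -s ../../shared-plugin/skills/foo "$meta/skills/foo"

classify_symlink "$meta/skills/foo" "$meta" "$market"  # prints dereferenced
```

For a local-path install or a `command` source in `copy` mode, read `dereferenced` as skipped too.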

## Distribute through organization settings

On a Team or Enterprise plan, you can also distribute the marketplace through the [**Marketplaces** tab or page in **Organization settings**](https://claude.ai/admin-settings/skills?tab=marketplaces). Organization sync reads the repository through your organization's GitHub or GitLab connection on claude.ai, so your users' git credentials aren't involved.

Organization sync is stricter about the repository than `/plugin marketplace add` is:

* **Marketplace repository**: on github.com and gitlab.com, it must be private or internal
* **Plugin sources**: organization sync accepts only some [source types](/docs/en/plugins/marketplace-reference#plugin-sources)
* **Top-level `bin/` directory**: claude.ai rejects a plugin that has one and syncs the rest of the marketplace. The error message starts with `Plugin contains a top-level bin/ directory`. Keep executables in another directory, such as `scripts/`, and reference them as `${CLAUDE_PLUGIN_ROOT}/scripts/<name>` from your hooks or MCP server configs

[Sync your organization's plugins from a repository](https://claude.com/docs/plugins/org-sync) on claude.com lists the accepted sources, the GitLab setup, and the `bin/` error, and [Manage plugins for your organization](https://claude.com/docs/plugins/admin) covers the admin workflow.
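
A short loop can flag the `bin/` problem before a sync reports it. This sketch assumes your plugins live in the marketplace repository under `plugins/<name>/`. The function name and the sample plugins are hypothetical.

```bash theme={null}
# Hypothetical helper: print each top-level bin/ directory.
# Assumption: every plugin is a direct child of <marketplace>/plugins.
find_bin_dirs() {
  for plugin in "$1"/plugins/*/; do
    if [ -d "${plugin}bin" ]; then
      echo "${plugin}bin"
    fi
  done
}

# Hypothetical marketplace: one plugin with bin/, one with scripts/.
market=$(mktemp -d)
mkdir -p "$market/plugins/formatter/bin" "$market/plugins/linter/scripts"

find_bin_dirs "$market"  # prints only the formatter plugin's bin directory
```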

## Grant access to a private marketplace

When a user adds, installs from, or updates your marketplace, Claude Code runs `git` on their machine with interactive prompts turned off and relies on whatever credentials that machine already holds. Claude Code has no git token of its own, and `marketplace.json` has no field for one.

You choose whether the clone runs over SSH or HTTPS by the form of the add command you send users:

* **GitHub `owner/repo`**: Claude Code probes `ssh -T git@github.com` and clones over SSH when the probe succeeds. If the probe fails, or the SSH clone itself fails, it usually clones over HTTPS. Users on machines without a GitHub SSH key can set `CLAUDE_CODE_PLUGIN_PREFER_HTTPS=1` to skip the probe and clone over HTTPS.
* **`git@host:path.git`**: SSH.
* **`https://example.com/repo.git`**: HTTPS.

Tell users what each protocol needs on their machine:

* **SSH**: the key must work without a passphrase prompt, for example because it's loaded in `ssh-agent`. The host must already be in `known_hosts`.
* **HTTPS**: Claude Code leaves the user's git credential helper enabled but forbids it from prompting, and doesn't run askpass programs such as one set in `GIT_ASKPASS`. A credential the helper already stores works; one it would have to ask for fails. On GitHub, `gh auth login` followed by `gh auth setup-git` stores one.
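
Users can approximate these conditions with a prompt-free `git ls-remote`. The settings below are standard git and OpenSSH options chosen for this sketch, not necessarily the ones Claude Code uses, and the function name is hypothetical.

```bash theme={null}
# Hypothetical helper: return 0 when git can read the remote without prompting.
# GIT_TERMINAL_PROMPT=0 turns off git's terminal prompts.
# An empty GIT_ASKPASS stops git from running an askpass program.
# BatchMode=yes turns off ssh passphrase and host-key prompts.
# credential.interactive=false asks credential helpers not to prompt.
can_reach_remote() {
  GIT_TERMINAL_PROMPT=0 GIT_ASKPASS='' GIT_SSH_COMMAND='ssh -o BatchMode=yes' \
    git -c credential.interactive=false ls-remote "$1" HEAD > /dev/null
}
```

Run it with the URL from your add command, as in `can_reach_remote https://gitlab.example.com/team/plugins.git`. A helper that ignores `credential.interactive` may still open its own dialog, so treat any prompt as a failure.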

For a GitHub Enterprise Server host, users need git access to that host from their machine. See [Plugin marketplaces on GHES](/docs/en/github-enterprise-server#plugin-marketplaces-on-ghes) for what each Claude Code surface needs to reach a GHES-hosted marketplace.

If you [distribute through organization settings](#distribute-through-organization-settings) on claude.ai instead, your users' git credentials aren't involved.

### Serve users who have no git-host account

Users without a git-host account can add a marketplace you serve as a `marketplace.json` URL or from a shared directory, but they can install only the plugins whose entry sources they can also reach. An entry that points at a private `github` repository still fails at install for them, because Claude Code fetches it with the same non-interactive `git` it uses for a git-hosted marketplace.

These entry sources need no git account:

* **`archive`**: a zip downloaded over HTTPS. Users need neither `git` nor an account, only network access to the URL. Pin each archive with `sha256` so Claude Code refuses a changed download. To send credentials with the download, see [Authenticate archive downloads](#authenticate-archive-downloads).
* **A public git repository**: Claude Code clones a public `url` or `git-subdir` source over HTTPS without credentials when the entry gives an `https://` URL. For a `github` source, or a `git-subdir` source written as `owner/repo`, tell users without a GitHub SSH key to set `CLAUDE_CODE_PLUGIN_PREFER_HTTPS=1`.

Keep `CLAUDE_CODE_PLUGIN_PREFER_HTTPS=1` in your instructions even if `claude plugin install` succeeds without it from the shell on a machine with no SSH key. For a `github` source, that command can fall back to HTTPS on its own, printing `SSH not configured, cloning via HTTPS`. Installs and updates from `/plugin` inside a session don't fall back, so without the variable they fail for users who have no GitHub SSH key.

For a team on one network, a `directory` marketplace on a shared filesystem also works without git accounts. Users need only read access to the path.
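
To pin an `archive` entry, compute the digest from the exact zip you upload. This sketch assumes `sha256` sits inside `source` beside `url` and holds the hex digest, so check the placement against the [marketplace reference](/docs/en/plugins/marketplace-reference#archive-plugin-source). The function names are hypothetical.

```bash theme={null}
# Hypothetical helper: print a file's SHA-256 digest in hex.
# Uses sha256sum where it exists and falls back to shasum.
sha256_of() {
  if command -v sha256sum > /dev/null 2>&1; then
    sha256sum "$1"
  else
    shasum -a 256 "$1"
  fi | cut -d ' ' -f 1
}

# Hypothetical helper. Arguments: plugin name, download URL, local zip.
# Assumption: "sha256" belongs inside "source".
archive_entry() {
  digest=$(sha256_of "$3")
  cat <<EOF
{
  "name": "$1",
  "source": { "source": "archive", "url": "$2", "sha256": "$digest" }
}
EOF
}
```

For example, `archive_entry my-plugin https://registry.example.com/plugins/my-plugin-2.1.0.zip ./my-plugin-2.1.0.zip` prints an entry to paste into `plugins`. Regenerate it whenever you rebuild the zip.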

### What background auto-update does with credentials

Background auto-update is Claude Code's unattended refresh of marketplaces and installed plugins after a session starts. It's off for your marketplace until a user or admin turns it on, as covered under [Keep users up to date](#keep-users-up-to-date).

When it's on for a private marketplace, the background check for new commits uses the user's configured git credential helpers and never prompts. Each kind of remote and helper gives a different result:

* **SSH remotes**: a key loaded in `ssh-agent` authenticates the check.
* **HTTPS remotes with a stored credential**: a helper that can supply a stored credential without prompting authenticates the check. Git Credential Manager, the macOS Keychain helper, and `git-credential-store` work this way once they hold a credential for the host.
* **HTTPS remotes with a helper that needs to prompt**: the helper can't answer in the background. The update fails quietly and the existing checkout stays in place, so the user's plugins keep working from the last synced state.

After the check, Claude Code does one of the following:

* **The checkout is up to date**: Claude Code leaves it as it is.
* **The check finds new commits, or fails because it can't reach or authenticate to the remote**: Claude Code clones the marketplace again and replaces the existing checkout with the new clone. If that clone fails, the existing checkout stays in place. The re-clone can [time out on large repositories](/docs/en/plugins/troubleshooting#git-clone-timed-out-after-120s).

To keep a private marketplace current, or to keep it working when the check fails, a user can do either of the following:

* **Store a credential**: sign in to the credential helper first so it holds a credential for the host. For GitHub, run `gh auth login`, then `gh auth setup-git`.
* **Keep the checkout on failure**: if the user sets `CLAUDE_CODE_PLUGIN_KEEP_MARKETPLACE_ON_FAILURE=1`, Claude Code keeps the existing checkout without attempting the re-clone when the background check can't reach or authenticate to the remote. Plugins keep working from the last synced state.

Setting `GITHUB_TOKEN` or another provider token in the environment doesn't authenticate the background check on its own. A token takes effect only through a credential helper, such as the `gh` CLI's helper, which reads `GH_TOKEN` and `GITHUB_TOKEN`.
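
A user can ask git directly whether a helper already holds an HTTPS credential for the host. This sketch uses `git credential fill` with prompts turned off as a stand-in for the background check, which may differ in detail. The function name is hypothetical.

```bash theme={null}
# Hypothetical helper: return 0 when a credential helper supplies an HTTPS
# credential for the host without prompting. The output of "credential fill"
# contains the secret, so it is discarded.
has_stored_credential() {
  printf 'protocol=https\nhost=%s\n\n' "$1" |
    GIT_TERMINAL_PROMPT=0 GIT_ASKPASS='' \
      git -c credential.interactive=false credential fill > /dev/null 2>&1
}
```

For example, `has_stored_credential github.com` should fail on a machine that has a token in the environment but no helper that reads it. Success shows that a credential exists, not that it grants access to your repository.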

## Roll out to a whole company

Rolling a plugin out to a company involves you as the marketplace owner, an administrator who controls managed settings, and each person who uses Claude Code. You can run the rollout without the administrator, in which case each person adds the marketplace and installs the plugin themselves.

| Who | What they do | Where it's covered |
| :- | :- | :- |
| You, the marketplace owner | Keep the catalog in a repository only the company can read, send the add command for your host, and say what each person needs on their machine | [Host your marketplace](#host-your-marketplace) and [Grant access to a private marketplace](#grant-access-to-a-private-marketplace) |
| An administrator | Registers the marketplace and turns its plugins on for everyone with `extraKnownMarketplaces` and `enabledPlugins` in managed settings, and sets `autoUpdate` there | [Require a marketplace and its plugins](/docs/en/plugins/org#require-a-marketplace-and-its-plugins) and [Set update policy](/docs/en/plugins/org#set-update-policy) |
| Each person | Needs read access to a private git repository, with credentials already stored on their machine. Without an administrator, they also run the add and install commands | [Add a private marketplace](/docs/en/plugins/install#add-a-private-marketplace) |
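
As the owner, you can hand the administrator a draft of their row. This sketch writes one to a temporary file. The key names come from the table, but the nesting is an assumption to check against [Require a marketplace and its plugins](/docs/en/plugins/org#require-a-marketplace-and-its-plugins).

```bash theme={null}
# Draft only: the administrator merges this into managed settings.
# Assumption: entries are keyed by marketplace name, and enabledPlugins is
# keyed by <plugin>@<marketplace>.
draft=$(mktemp)
cat > "$draft" <<'EOF'
{
  "extraKnownMarketplaces": {
    "your-marketplace": {
      "source": { "source": "github", "repo": "your-org/your-marketplace" },
      "autoUpdate": true
    }
  },
  "enabledPlugins": {
    "code-formatter@your-marketplace": true
  }
}
EOF

cat "$draft"
```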

For users who have no git-host account, these sections each cover one way to reach them:

* **Entry sources that need no git account**: [Serve users who have no git-host account](#serve-users-who-have-no-git-host-account)
* **A pre-populated plugins directory**: [Seed containers and CI](/docs/en/plugins/org#seed-containers-and-ci)
* **claude.ai organization settings**: [Distribute through organization settings](#distribute-through-organization-settings), where your users' git credentials aren't involved

## Keep users up to date

Your changes reach users through background auto-update, once it's turned on for your marketplace, or when users update the plugin themselves. In both cases a user gets a new copy of a plugin only when its computed version changes, as described under [Release a new version](#release-a-new-version).

### Turn on auto-update

Background auto-update is off for your marketplace by default, and `marketplace.json` has no field to turn it on. A user or an admin turns it on:

* **Tell users to turn it on**: each user goes to **Marketplaces** in `/plugin`, selects your marketplace, and turns on auto-update.
* **Ask an admin to set it**: if an admin sets `"autoUpdate": true` on your marketplace's `extraKnownMarketplaces` entry in managed settings, it's on for everyone who receives those settings. See [Set update policy](/docs/en/plugins/org#set-update-policy).

Without auto-update, users receive your changes when they run `/plugin marketplace update <name>` in a session or `claude plugin update <plugin>@<name>` in the shell.

For auto-update timing, see [When auto-update runs](/docs/en/plugins/loading#when-auto-update-runs).

### Release a new version

To release a new version to users, change the plugin's `version`. Users get a new copy only when the plugin's computed version differs from the one they have. That version comes from `plugin.json` first, then from the marketplace entry, per [Versions and updates](/docs/en/plugins/loading#versions-and-updates).

`version` doesn't control a plugin that users [load in place](/docs/en/plugins/loading#find-plugins-on-disk) from a marketplace they added from a local path. Claude Code loads your current files at every session start, whatever the version string says.

For every install other than an in-place load or one from a `command` source, either increase `version` on each release or omit it:

* **Bump `version` on each release**: users stay on their cached copy until the string changes. If you set `"version": "1.0.0"` and push new commits without changing it, users don't receive them.
* **Omit `version`**: users track your commits instead. Leave `version` out of both `plugin.json` and the marketplace entry.

Don't set `version` in both `plugin.json` and the marketplace entry. If you do, Claude Code uses the `plugin.json` value without warning, and `claude plugin validate` reports the mismatch as `Entry declares version "<a>" but <path>/plugin.json says "<b>"`.
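
If you bump `version` by hand, a release check can stop you from shipping an unchanged string. This sketch assumes `version` is set only in `plugin.json` and sits on its own line there. The function names and sample files are hypothetical.

```bash theme={null}
# Hypothetical helper: print the first "version" value, or nothing when absent.
# Assumption: the key starts its own line.
read_version() {
  sed -n '/^[[:space:]]*"version"[[:space:]]*:[[:space:]]*"\([^"]*\)".*/{s//\1/p;q;}' "$1"
}

# Hypothetical helper. Arguments: last released plugin.json, current plugin.json.
# Fails when version is set and unchanged. An omitted version passes.
check_release() {
  old=$(read_version "$1")
  new=$(read_version "$2")
  if [ -n "$new" ] && [ "$new" = "$old" ]; then
    echo "version is still $new, so users keep their cached copy" >&2
    return 1
  fi
}

work=$(mktemp -d)
printf '{\n  "name": "code-formatter",\n  "version": "1.0.0"\n}\n' > "$work/old.json"
printf '{\n  "name": "code-formatter",\n  "version": "1.0.1"\n}\n' > "$work/new.json"

check_release "$work/old.json" "$work/new.json" && echo "ok to release"
```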

### Hold users on one version

To hold users on a version, choose which ref, commit, or tag they get:

* **`ref` and `sha` on the plugin entry**: `ref` names a branch or tag and `sha` names a commit for a `github`, `url`, or `git-subdir` source. See [Plugin sources](/docs/en/plugins/marketplace-reference#plugin-sources).
* **`#<ref>` on the add command**: users who add `your-org/your-marketplace#stable` get that branch or tag of the catalog. For two release lines at once, see [Run release channels](#run-release-channels).
* **`<plugin>--v<version>` tags**: a dependency's version range resolves against these tags. See [Release a plugin that others depend on](/docs/en/plugins/dependencies#tag-plugin-releases-for-version-resolution).

[Release a new version](#release-a-new-version) says when a changed entry reaches users.
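
A minimal sketch of the first option, which prints a `github` entry pinned to a ref and a commit. The `sha` sits inside `source` beside `ref`. The function name is hypothetical.

```bash theme={null}
# Hypothetical helper. Arguments: plugin name, owner/repo, ref, commit SHA.
# "sha" belongs inside "source", beside "ref".
pinned_entry() {
  sha=$4
  # Accept only lowercase hex of exactly 40 characters.
  case $sha in
    *[!0-9a-f]*) echo "not a hex SHA: $sha" >&2; return 1 ;;
  esac
  if [ "${#sha}" -ne 40 ]; then
    echo "not a full SHA: $sha" >&2
    return 1
  fi
  printf '{ "name": "%s", "source": { "source": "github", "repo": "%s", "ref": "%s", "sha": "%s" } }\n' \
    "$1" "$2" "$3" "$sha"
}
```

In a clone of the plugin repository with a hypothetical `v2.1.0` tag, `pinned_entry code-formatter your-org/code-formatter v2.1.0 "$(git rev-parse 'v2.1.0^{commit}')"` fills in the commit. The `^{commit}` suffix resolves an annotated tag to the commit it points at.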

### Change the command of a command source

If you change the `command` of a [`command` source](/docs/en/plugins/marketplace-reference#command-plugin-source), or switch its `mode`, Claude Code runs the new command only after a user installs or updates the plugin again.

After a user's copy of your marketplace picks up the change, that user sees the following:

* **No more background runs**: the [once-per-session run](/docs/en/plugins/loading#when-a-command-source-re-runs) of the command stops for that user, so the tool's new output doesn't reach them.
* **An entry in the `/plugin` Errors tab**: the entry shows the new command and the `claude plugin update` command to run.

Tell users to run the `claude plugin update` command that entry shows, in a terminal. Claude Code shows them the new command and asks them to accept it.

## Run release channels

To offer stable and early-access tracks, host two marketplaces whose entries point at different refs of the same plugin, and let each user add the one they want.

Give the two `marketplace.json` files different `name` values. Claude Code identifies a marketplace by its `name`, so a user can't have two marketplaces with the same name registered at once.

With these two catalogs, users who add `stable-tools` install `code-formatter` from the `stable` branch, and users who add `latest-tools` install it from `latest`:

```json theme={null}
{
  "name": "stable-tools",
  "owner": { "name": "Your Org" },
  "plugins": [
    { "name": "code-formatter", "source": { "source": "github", "repo": "your-org/code-formatter", "ref": "stable" } }
  ]
}
```

```json theme={null}
{
  "name": "latest-tools",
  "owner": { "name": "Your Org" },
  "plugins": [
    { "name": "code-formatter", "source": { "source": "github", "repo": "your-org/code-formatter", "ref": "latest" } }
  ]
}
```

Give the two refs different `plugin.json` versions, or omit `version` so the commit SHA distinguishes them. Updates are detected by comparing versions, so a ref that moves without a version change leaves users on the cached copy.

To assign the channels to user groups instead of letting users choose, an admin gives each group the matching `extraKnownMarketplaces` entry, as described under [Set update policy](/docs/en/plugins/org#set-update-policy).
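
As a sketch, this loop drafts one settings fragment per group. It assumes each catalog lives in its own hypothetical repository, `your-org/stable-tools` and `your-org/latest-tools`, and the shape of the `extraKnownMarketplaces` entry is an assumption to check against the [settings reference](/docs/en/settings-reference#extraknownmarketplaces).

```bash theme={null}
# Drafts only: an admin merges each file into one group's managed settings.
# Assumption: the repository names and the entry nesting are illustrative.
out=$(mktemp -d)
for channel in stable latest; do
  cat > "$out/${channel}-group.json" <<EOF
{
  "extraKnownMarketplaces": {
    "${channel}-tools": {
      "source": { "source": "github", "repo": "your-org/${channel}-tools" }
    }
  }
}
EOF
done

ls "$out"
```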

## Rename or remove a plugin

A plugin's `name` is its identifier. Users reference it in the `enabledPlugins` and `pluginConfigs` settings keys and in `/plugin install`, so changing it breaks every existing install.

To change the label users see in `/plugin` without breaking anything, set `displayName` in `plugin.json` and keep `name` unchanged.

### Migrate users with a renames map

When you must change a `name`, add a top-level `renames` map to `marketplace.json` so Claude Code migrates existing users instead of reporting [`Plugin "<name>" not found in marketplace`](/docs/en/plugins/troubleshooting#plugin-not-found-in-marketplace). Do the same when you remove an entry from `plugins`.

Map each former name to its current name, or to `null` when the plugin is gone. This marketplace renames `formatter` to `code-formatter` and records that `legacy-linter` was removed:

```json theme={null}
{
  "name": "your-marketplace",
  "owner": { "name": "Your Org" },
  "plugins": [
    { "name": "code-formatter", "source": "./plugins/code-formatter" }
  ],
  "renames": {
    "formatter": "code-formatter",
    "legacy-linter": null
  }
}
```

After you push, a user who still has the old name enabled sees one of these results:

* **Renamed entry**: the plugin loads under its new name. `claude plugin list` and the plugin's details under `/plugin` show `Renamed to "code-formatter" in the "your-marketplace" marketplace` once, and Claude Code rewrites the old key to the new one in `enabledPlugins` and `pluginConfigs` in the user, project, and local settings scopes.
* **`null` entry**: the old key is dropped from those scopes and the user sees `Removed from the "your-marketplace" marketplace`.
* **Enabled in managed settings**: the plugin still loads under its new name, but Claude Code can't rewrite managed settings, so the notice recurs until an admin updates `enabledPlugins` there.

If users see [`Plugin "<name>" not cached at <path>`](/docs/en/plugins/troubleshooting#plugin-not-cached-at) for a renamed plugin, have them run `/reload-plugins` in a Claude Code session.

Treat `renames` as append-only history. Keep old entries after everyone has migrated. When you rename again, add a second entry rather than editing the first, because Claude Code follows the chain from the oldest name.

In your shell, run `claude plugin validate .` after editing the map. It rejects a chain that cycles or that ends anywhere other than `null` or a name in `plugins`, with `renames.<name>: chain does not resolve`.
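
The chain rule can be sketched as a loop. This models the behavior described here and isn't the validator's code. It assumes a hypothetical second rename from `code-formatter` to `fmt`, and writes the map as `old new` lines instead of JSON.

```bash theme={null}
# Hypothetical data: names in "plugins", and the renames map as "old new" lines.
plugins="fmt"
renames="formatter code-formatter
code-formatter fmt
legacy-linter null"

# Hypothetical helper: follow the chain until it reaches a listed plugin or null.
resolve_name() {
  name=$1
  seen=" "
  while :; do
    case " $plugins null " in
      *" $name "*) echo "$name"; return 0 ;;
    esac
    # A name visited twice means the chain cycles.
    case $seen in
      *" $name "*) echo "$1: chain cycles" >&2; return 1 ;;
    esac
    seen="$seen$name "
    name=$(printf '%s\n' "$renames" | awk -v n="$name" '$1 == n { print $2 }')
    if [ -z "$name" ]; then
      echo "$1: chain ends at an unlisted name" >&2
      return 1
    fi
  done
}

resolve_name formatter      # prints fmt
resolve_name legacy-linter  # prints null
```

Both renames stay in the map, so a user on `formatter` and a user on `code-formatter` each reach `fmt`.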

### Uninstall removed plugins from users' machines

To uninstall a removed plugin from users' machines rather than leave a copy behind, set `"forceRemoveDeletedPlugins": true` at the top level of `marketplace.json`. After a user's copy of your marketplace [picks up your changes](#turn-on-auto-update), Claude Code does the following when it starts a session on that user's machine:

1. Compares what users installed from your marketplace against the entries and the `renames` map, and treats any plugin that is neither listed nor renamed as removed.
2. Uninstalls newly removed plugins at user scope, and at project and local scope for the folder that the session started in. Plugins installed only through managed settings stay in place.
3. Lists each uninstalled plugin under **Needs attention** on the **Installed** tab in `/plugin`.

On v2.1.348 or later, removed plugins stay installed for users whose `github` or `git` marketplace source has a [`path` field](/docs/en/plugins/marketplace-reference#fields-by-type) other than `.claude-plugin/marketplace.json`.

## Authenticate archive downloads

To authenticate an [`archive`](/docs/en/plugins/marketplace-reference#archive-plugin-source) download, such as a download from a private registry, set the HTTP headers Claude Code sends with it. You can set `headers` in either of these places:

* **The marketplace's `url` source**: the `url` source you registered the marketplace from, such as an [`extraKnownMarketplaces`](/docs/en/settings-reference#extraknownmarketplaces) entry.
* **The plugin's entry**: on Claude Code v2.1.238 or later, the plugin's `marketplace.json` entry, beside `source`.

In either place, set a `headersHelper` command instead of `headers` when the value is short-lived, such as a token your registry generates on request. Claude Code runs the command and sends the JSON object it prints as that place's headers. `headersHelper` requires Claude Code v2.1.238 or later.

The [marketplace reference](/docs/en/plugins/marketplace-reference#plugin-entries) lists the `headers` and `headersHelper` entry fields.

The place you choose decides which downloads get the headers and when Claude Code runs the command:

| Place | Downloads that get the headers | When Claude Code runs a `headersHelper` set there |
| :- | :- | :- |
| Marketplace `url` source | Archive downloads on the marketplace URL's origin, meaning the same scheme, host, and port | Before each fetch of the marketplace's `marketplace.json` and before each archive download on that origin. Claude Code reuses one run's output for up to 60 seconds |
| Plugin entry | That entry's download only | Only when a user [installs or updates that one plugin by itself](#how-users-accept-a-headershelper-command) |

For a header name that's set twice, Claude Code sends one value:

* **Set in both places**: the plugin entry's value
* **Set in `headers` and by the command in the same place**: the command's value
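
Taken together, the two rules amount to a merge in which later sources win. This sketch models that order for an archive on the marketplace URL's origin. The function name and header values are hypothetical.

```bash theme={null}
# Hypothetical helper: merge "Name: value" lines, keeping the last value per name.
merge_headers() {
  printf '%s\n' "$@" |
    awk -F': ' 'NF { line[$1] = $0 } END { for (n in line) print line[n] }' |
    sort
}

# Hypothetical values for the four places a header can come from.
marketplace_headers='Authorization: Bearer static-org
X-Team: platform'
marketplace_helper='Authorization: Bearer minted-org'
entry_headers='Authorization: Bearer static-entry'
entry_helper='Authorization: Bearer minted-entry'

# Lowest precedence first.
merge_headers "$marketplace_headers" "$marketplace_helper" "$entry_headers" "$entry_helper"
# Authorization: Bearer minted-entry
# X-Team: platform
```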

### Add a headersHelper to a plugin entry

This entry sets `headersHelper` beside `source`. It also sets [`"strict": false`](/docs/en/plugins/marketplace-reference#strict-mode), which Claude Code requires of a `marketplace.json` entry that sets `headersHelper`:

```json theme={null}
{
  "name": "my-plugin",
  "description": "Formatting commands for internal services",
  "strict": false,
  "source": {
    "source": "archive",
    "url": "https://registry.example.com/plugins/my-plugin-2.1.0.zip"
  },
  "headersHelper": "/opt/bin/mint-registry-token.sh"
}
```

To check the entry, run `claude plugin install my-plugin@your-marketplace` in your shell. Claude Code shows you the command and the archive URL, and downloads the zip after you accept.

### Write the headersHelper command

Whether you set `headersHelper` on a marketplace's `url` source or on a plugin entry, write the command to meet these requirements:

* **Command text**: at most 500 characters of printable ASCII, with no run of four or more spaces.
* **Output**: print one JSON object of header names and string values on stdout, then exit 0 within 10 seconds.
* **Shell and working directory**: Claude Code runs the command through `sh`, or through `cmd.exe` on Windows. The working directory is the configuration directory, which is `~/.claude` or [`CLAUDE_CONFIG_DIR`](/docs/en/env-vars#variables). Give an absolute path or a command on `PATH`, because a relative path resolves against that directory, not the user's project.
* **Variables Claude Code removes**: when the command is set in a `marketplace.json` entry, or in a project's `.claude/settings.json` or `.claude/settings.local.json`, Claude Code removes from the environment every variable whose name looks like a credential, by the [same rule it applies to an MCP `headersHelper`](/docs/en/mcp#which-variables-a-helper-can-read). `ANTHROPIC_API_KEY` and `MY_REGISTRY_TOKEN` are both removed, so have the command read its credential from a file or a credential store. This removal doesn't apply to a command set in user settings, a `--settings` file, or managed settings.
* **Variables Claude Code sets**: `CLAUDE_CODE_MARKETPLACE_URL` and `CLAUDE_CODE_MARKETPLACE_NAME` for a `url` source's command, and `CLAUDE_CODE_PLUGIN_NAME` and `CLAUDE_CODE_PLUGIN_ARCHIVE_URL` for an entry's command. `CLAUDE_CODE_MARKETPLACE_NAME` is unset on the first fetch after a user adds a marketplace by URL, because that fetch is what supplies the name.
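
The command-text rule is easy to test before you publish. A minimal sketch, assuming printable ASCII means the range from space to `~`; the function name is hypothetical.

```bash theme={null}
# Hypothetical helper: return 0 when the text meets the command-text rule.
check_command_text() {
  # Delete every byte from space to ~. Anything left, including a tab or a
  # newline, is not printable ASCII.
  leftover=$(($(printf '%s' "$1" | LC_ALL=C tr -d ' -~' | wc -c)))
  if [ "$leftover" -ne 0 ]; then echo "not printable ASCII" >&2; return 1; fi
  if [ "${#1}" -gt 500 ]; then echo "over 500 characters" >&2; return 1; fi
  case $1 in
    *"    "*) echo "run of four or more spaces" >&2; return 1 ;;
  esac
}

check_command_text "/opt/bin/mint-registry-token.sh" && echo "command text is valid"
```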

A command that mints a bearer token prints an object like this one:

```json theme={null}
{"Authorization": "Bearer eyJhbGciOiJSUzI1NiJ9"}
```
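
A minimal sketch of a helper that prints such an object. It reads an existing token from a file instead of minting one, because minting depends on your registry. The function name, the token file, and the allowed character set are assumptions.

```bash theme={null}
# Hypothetical helper: print an Authorization header from a token file.
# Reading a file avoids environment variables that Claude Code may remove.
print_headers() {
  token=$(tr -d '\r\n' < "$1") || return 1
  # Assumption: the token uses only these characters, none of which need
  # escaping inside a JSON string.
  case $token in
    '' | *[!A-Za-z0-9._~+/=-]*) echo "missing or malformed token" >&2; return 1 ;;
  esac
  printf '{"Authorization": "Bearer %s"}\n' "$token"
}

# Hypothetical token file, created here so the sketch runs on its own.
token_file=$(mktemp)
echo 'example-token' > "$token_file"

print_headers "$token_file"  # prints {"Authorization": "Bearer example-token"}
```

In a real script, end with a call to the function that passes an absolute path. Errors go to stderr with a non-zero status, so stdout holds only the JSON object.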

### When Claude Code skips a headersHelper command or drops its output

In the following cases, Claude Code skips the `headersHelper` command, cancels the request, or drops headers that come from `headers` or from the command's output:

* **Command fails**: if the command exits non-zero, runs past 10 seconds, or prints anything other than a JSON object of string values, the fetch or download the command was run for doesn't happen.
* **Marketplace URL doesn't start with `https://`**: that `url` source's command doesn't run, and requests carry only the headers listed in its `headers` field.
* **Redirect leaves the origin**: when a download is redirected off the archive URL's origin, the redirected request carries no `headers` values or command output from either the marketplace `url` source or the plugin entry.
* **Entry sets a routing or identity header**: Claude Code drops request-routing and client-identity names such as `Host`, `Cookie`, and `X-Forwarded-*` from an entry's `headers` and command output, and keeps authentication names such as `Authorization`. Every `marketplace.json` entry is filtered this way. For an inline plugin entry in settings, see [`extraKnownMarketplaces`](/docs/en/settings-reference#extraknownmarketplaces).
* **Command set in an `--add-dir` directory's settings**: the command is ignored, on a `url` source and on an [inline plugin entry](/docs/en/settings-reference#extraknownmarketplaces) alike, and only that file's `headers` are sent.
* **Managed settings block the command**: setting [`disableCommandPluginSources`](/docs/en/settings-reference#disablecommandpluginsources) to `true` blocks `headersHelper` commands, and [`allowManagedHooksOnly`](/docs/en/settings-reference#allowmanagedhooksonly) blocks them too unless `disableCommandPluginSources` is explicitly `false`. Under either block, Claude Code still runs the command for a marketplace that managed settings themselves declare.

### How users accept a headersHelper command

Each time a user installs or updates a single plugin from one of the following places, they see the entry's `headersHelper` command and archive URL, and the command runs only after they accept:

* **Terminal session**: from the plugin's own view in `/plugin`.
* **Shell**: with `claude plugin install` or `claude plugin update`.
* **VS Code extension**: from the [**Manage plugins** dialog](/docs/en/vs-code-guide#manage-plugins), with version 2.1.290 or later of the extension.

In a non-interactive shell, pass [`--yes`](/docs/en/plugins/cli-reference#plugin-install) to accept the command. To accept only the command that a previous `--json` run displayed, pass [`--accept-command`](/docs/en/plugins/cli-reference#plugin-install) with the `sha256` the run reported.

In all three places, Claude Code runs only the command it showed, for the archive URL it showed. If the entry's command or archive URL changed after it was shown, Claude Code refuses the install or update. A change to the URL's query string alone doesn't count as a change, except in the VS Code extension or with `--accept-command`.
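
The two non-interactive options can be sketched as shell functions. The plugin ID and function names are hypothetical, and the sketch assumes `--accept-command` takes the reported `sha256` as its value. Check the CLI reference for the exact syntax.

```shell
#!/bin/sh
# Hypothetical plugin ID in <plugin>@<marketplace> form.
plugin_id="deploy-tools@your-marketplace"

# Accept whatever command the entry declares at install time.
install_accepting_current() {
  claude plugin install "$plugin_id" --yes
}

# Step 1 of a reviewed install: display the command and its sha256.
show_command() {
  claude plugin install "$plugin_id" --json
}

# Step 2: accept only the reviewed command.
# Assumption: the sha256 from step 1 is passed as the flag's value.
install_accepting_reviewed() {
  claude plugin install "$plugin_id" --accept-command "$1"
}
```

The reviewed path may suit automation better: if the entry's command or archive URL changes after the review, the install is refused instead of running something nobody looked at.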

If a user on v2.1.339 or later [types `/plugin install`](/docs/en/plugins/install#install-a-plugin) in one of these forms, the `headersHelper` command or [`command` source](/docs/en/plugins/marketplace-reference#command-plugin-source) runs without a prompt, and the user sees the command afterward:

* `<plugin>@<marketplace>`, typed or picked from the command's suggestion list, for the official marketplace or one [declared in user settings](/docs/en/plugins/loading#check-which-stage-a-plugin-reached), a `--settings` file, or managed settings
* A [git address](/docs/en/plugins/install#install-from-a-git-address) such as `owner/repo`, alone or after [`--marketplace`](/docs/en/plugins/install#add-a-marketplace-and-install-in-one-command)

### Installs and updates that refuse a command instead of asking

On any operation other than a single-plugin install or update, Claude Code neither runs an entry's command nor downloads its archive. The plugin stays at its installed version or stays uninstalled, and the user sees one of these results:

* **Installing several plugins at once, from a plugin suggestion, or as another plugin's dependency**: Claude Code refuses the plugin that has the command and directs the user to that plugin's own view in `/plugin`. In a bulk install, the other plugins still install. A plugin that depends on the refused plugin fails to install until the user installs the refused plugin on its own.
* **Background auto-update, or session start for a plugin whose archive was never downloaded**: Claude Code lists the plugin in the `/plugin` Errors tab so the user knows to install or update it themselves.
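
One way for users to avoid the dependency refusal is to install each plugin as its own operation, dependency first. This is a sketch under that assumption, and the function and plugin names are hypothetical.

```shell
#!/bin/sh
# Hypothetical helper: runs one single-plugin install per argument, in order,
# and stops at the first install that fails.
install_in_order() {
  for id in "$@"; do
    claude plugin install "$id" || return 1
  done
}

# Example with made-up names: internal-sdk has the headersHelper command,
# and deploy-tools depends on it.
# install_in_order internal-sdk@your-marketplace deploy-tools@your-marketplace
```

Because each iteration is a single-plugin install, the user sees and accepts the command for the dependency before the dependent plugin installs.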

### When a marketplace `url` source's command runs

You declare a marketplace `url` source's `headersHelper` in a settings file, such as an [`extraKnownMarketplaces`](/docs/en/settings-reference#extraknownmarketplaces) entry, rather than in the catalog the marketplace publishes. Claude Code therefore doesn't ask the user to accept it on each install or update. Instead, the settings file that declares it decides when Claude Code runs it:

| Settings file | When Claude Code runs the command |
| :- | :- |
| User settings, a `--settings` file, or a managed settings file on the machine | Without asking, including during a background marketplace refresh |
| A project's `.claude/settings.json` or `.claude/settings.local.json` | Only after the user accepts the [workspace trust dialog](/docs/en/permissions#what-runs-before-you-trust-a-folder) for that folder itself. A `-p` or SDK session doesn't count as accepting it, and neither does trust granted to a parent folder |
| Server-managed settings | In an interactive session where Claude Code [asks for approval](/docs/en/server-managed-settings#security-approval-dialogs), only after the user approves the delivered settings. In an interactive session where Claude Code skips the dialog, without asking |

For an [inline plugin entry](/docs/en/settings-reference#extraknownmarketplaces) in one of these files, Claude Code requires the same folder trust or settings approval as for a marketplace-level command in that file. Each install or update also follows [How users accept a headersHelper command](#how-users-accept-a-headershelper-command).
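
As a minimal sketch of the `--settings` case, the function below prints a settings file that declares a `url` source with a command. The marketplace name, helper path, and file name are hypothetical, and the placement of `headersHelper` inside the `source` object is an assumption to confirm against the settings reference.

```shell
#!/bin/sh
# Hypothetical names throughout.
# Assumption: headersHelper sits next to url inside the source object.
print_settings() {
  cat <<'EOF'
{
  "extraKnownMarketplaces": {
    "your-marketplace": {
      "source": {
        "source": "url",
        "url": "https://plugins.example.com/marketplace.json",
        "headersHelper": "/usr/local/bin/marketplace-headers"
      }
    }
  }
}
EOF
}

# Write the file, then pass it to a session:
# print_settings > marketplace-settings.json
# claude --settings marketplace-settings.json
```

Loaded with `--settings`, the command runs without asking. The same block in a project's `.claude/settings.json` waits for the user to trust that folder.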

## Depend on and recommend other plugins

An entry can declare dependencies on other plugins. See [Plugin dependencies](/docs/en/plugins/dependencies) for version ranges, the `<plugin>--v<version>` git-tag convention that those ranges resolve against, and dependencies on another marketplace's plugins.
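
A release step that follows the tag convention could look like this sketch. The function names, the plugin name and version, and the `origin` remote are assumptions for illustration.

```shell
#!/bin/sh
# Hypothetical helper: builds a tag in <plugin>--v<version> form.
release_tag() {
  printf '%s--v%s\n' "$1" "$2"
}

# Hypothetical helper: tags the current commit and pushes the tag.
# Assumption: the remote is named origin.
tag_release() {
  tag=$(release_tag "$1" "$2")
  git tag "$tag" && git push origin "$tag"
}

release_tag deploy-tools 1.4.0   # prints deploy-tools--v1.4.0
```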

To have Claude Code suggest a plugin when a project matches it, add a `relevance` block to the entry with the signals that identify the project. Users see these suggestions only when an admin lists your marketplace in `pluginSuggestionMarketplaces`. For the signals and the enablement step, see [Plugin relevance](/docs/en/plugins/relevance).

## Work around what a marketplace can't do

Some things owners ask for have no field in `marketplace.json`. Here is the nearest option for each:

* **Restrict what else users install**: the marketplace allowlist is a managed setting, `strictKnownMarketplaces`. See [Restrict what users can install](/docs/en/plugins/org#restrict-what-users-can-install).
* **Install or enable a plugin without the user asking**: no entry field installs a plugin. Managed `enabledPlugins` does that for a fleet; see [Pre-install and require plugins](/docs/en/plugins/org#pre-install-and-require-plugins).
* **Show different entries to different users**: entries carry no audience field, and every user who adds the marketplace sees the whole catalog. Host separate marketplaces for separate audiences.
* **Mark a plugin deprecated**: there is no deprecation state. Instead, remove the entry, map its name to `null` in `renames`, and optionally set `forceRemoveDeletedPlugins`.
* **Turn on auto-update for your users**: each user turns it on under **Marketplaces** in `/plugin`, or an admin sets `autoUpdate` in managed settings. See [Turn on auto-update](#turn-on-auto-update).
* **Carry git credentials**: no marketplace field holds a git token. Access to a git-hosted marketplace or plugin follows the user's git setup, per [Grant access to a private marketplace](#grant-access-to-a-private-marketplace). For `archive` sources, an entry can set [`headers` or `headersHelper`](#authenticate-archive-downloads) instead.
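
For the deprecation workaround, the sketch below prints a catalog after a plugin has been retired. All names and paths are hypothetical, and it assumes `renames` and `forceRemoveDeletedPlugins` are top-level fields, so check the marketplace reference before you copy it.

```shell
#!/bin/sh
# Hypothetical catalog: old-linter no longer has an entry in "plugins",
# and "renames" maps its name to null.
# Assumption: renames and forceRemoveDeletedPlugins are top-level fields.
print_catalog() {
  cat <<'EOF'
{
  "name": "your-marketplace",
  "owner": { "name": "Your Org" },
  "plugins": [
    { "name": "deploy-tools", "source": "./plugins/deploy-tools" }
  ],
  "renames": { "old-linter": null },
  "forceRemoveDeletedPlugins": true
}
EOF
}

print_catalog
```

The `forceRemoveDeletedPlugins` line is the optional part. If you leave it out, also drop the trailing comma after `renames` so the JSON stays valid.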

## Next steps

* [Marketplace reference](/docs/en/plugins/marketplace-reference): `marketplace.json` fields, source types, and validation messages
* [Manage plugins for your organization](/docs/en/plugins/org): require, restrict, or seed your marketplace across your organization's machines
* [Plugin dependencies](/docs/en/plugins/dependencies): tag releases so plugins that depend on yours can resolve versions
* [Troubleshoot plugins](/docs/en/plugins/troubleshooting): the errors your users see when adding or updating from your marketplace