# Install and manage plugins
Source: https://code.claude.com/docs/en/plugins/install

Install Claude Code plugins from a marketplace on any surface you use, choose an install scope, and update or remove them later.

Installing a plugin adds its skills, agents, hooks, and MCP servers to Claude Code on your machine.

This page is for anyone using plugins on their own machine or account, whether in the terminal, the desktop app, an IDE, or a cloud session: it covers installing, choosing a scope, adding marketplaces, and keeping plugins updated.

> [!NOTE]
>
> These cases are covered on other pages:
>
> * **You use claude.ai chat or Cowork, not Claude Code**: see [Plugins on claude.ai and in Cowork](https://claude.com/docs/plugins/overview)
> * **Claude Code printed an error**: find it in [Troubleshoot plugins](/docs/en/plugins/troubleshooting)

Start with [Install a plugin](#install-a-plugin). If someone sent you an install command whose `@` name isn't `claude-plugins-official`, [add that marketplace](#add-a-marketplace) first.

## Install a plugin

As an example, this section installs [`commit-commands`](https://github.com/anthropics/claude-plugins-official/tree/main/plugins/commit-commands) from [Anthropic's official marketplace](/docs/en/plugins/anthropic-marketplaces), which adds commands for committing, pushing, and opening pull requests.

The same steps install any other plugin: substitute its name and its marketplace's name wherever `commit-commands` and `claude-plugins-official` appear. If that plugin comes from a different marketplace, [add the marketplace](#add-a-marketplace) first.

Pick the tab for where you run Claude Code.

> [tab] Terminal
>
> Start Claude Code with `claude` in your project. To install at [user scope](#choose-an-install-scope) without a confirmation step, type `/plugin install` with the plugin's name and marketplace, or pick the plugin from the command's suggestion list. Requires Claude Code v2.1.339 or later.
>
> ```text theme={null}
> /plugin install commit-commands@claude-plugins-official
> ```
>
> If installing the plugin runs a command, see [when the command runs without a prompt](/docs/en/plugins/host-marketplace#how-users-accept-a-headershelper-command). To review the plugin and choose a scope first, follow these steps:
>
> **1. Open the plugin's details with the install command**
>
> Run `/plugin install` with the plugin's name alone, without picking a suggestion. If several marketplaces list that name, check the **Marketplace** row in the details pane.
>
> ```text theme={null}
> /plugin install commit-commands
> ```
>
> To browse instead, run `/plugin` with no plugin name: the panel opens on the **Discover** tab, which lists the plugins from your marketplaces, and you can type to search, then press **Enter** on a plugin to open its details.
>
> **2. Review what the plugin adds**
>
> The details pane shows the plugin's description. It can also show:
>
> * **Will install**: the commands, agents, skills, hooks, and MCP and LSP servers the plugin adds.
> * **Last updated**: shown for a plugin in Anthropic's official marketplace.
> * **Context cost**: for a plugin in Anthropic's official marketplace, two token estimates. **Every turn** is what the plugin adds to each message you send, and **When invoked** is what its skills and agents add once Claude loads them. To see the estimates, open the plugin from the **Marketplaces** tab in `/plugin`.
>
> Plugins from a local or custom marketplace can show `Components will be discovered at installation` instead.
>
> A plugin can run hooks and MCP servers, so read the pane before you install. See [Plugin security and trust](/docs/en/plugins/security).
>
> **3. Choose a scope**
>
> Select one of the three install options:
>
> * **Install for you (user scope)**: you get the plugin in every project on this machine
> * **Install for all collaborators on this repository (project scope)**: it's enabled for everyone who works in this repository
> * **Install for you, in this repo only (local scope)**: you get it in this repository only
>
> [Choose an install scope](#choose-an-install-scope) says which settings file each one writes to and which applies when the same plugin is set at more than one.
>
> After you select a scope, Claude Code installs the plugin, then prints an install summary.
>
> **4. Read the install summary**
>
> The end of the summary tells you whether the plugin is usable in this session yet:
>
> * **Active now**: `Plugin is now active.`
> * **Active, but a server needs setup**: `Plugin is now active.` is followed by a note that starts `Its bundled MCP server needs`. The plugin's [bundled MCP server](/docs/en/plugins/components#include-a-packaged-mcpb-server) can't start until you set its options. Select the plugin on the **Installed** tab in `/plugin` and choose **Configure**.
> * **Reload needed**: `Run /reload-plugins to apply.` The panel closes and Claude Code runs that reload for you. If the reload would [invalidate the prompt cache](/docs/en/prompt-caching#enabling-or-disabling-a-plugin), it warns and leaves the plugin pending instead. Run `/reload-plugins --force` to activate it anyway, which costs one uncached request.
> * **Load error**: the summary includes `The plugin couldn't` or `Part of the plugin didn't load`. Open the **Errors** tab in `/plugin` for the reason, then see [After install: plugin not working](/docs/en/plugins/troubleshooting#plugin-installed-but-not-working).
>
> **5. Confirm the plugin works**
>
> Type `/` and look for the plugin's skills under its name, in the form `/<plugin>:<skill>`. For `commit-commands`, `/commit-commands:commit` appears. Two other places list the plugin too:
>
> * Open the **Installed** tab in `/plugin`, which lists the plugin with its scope.
> * In your shell, run `claude plugin list`, which prints the same list with `Version`, `Scope`, and `Status` lines.
>
> If `/commit-commands:commit` doesn't appear, see [After install: plugin not working](/docs/en/plugins/troubleshooting#plugin-installed-but-not-working).
>
> Installing from any other marketplace requires one extra step first: [add the marketplace](#add-a-marketplace). Claude Code adds Anthropic's official marketplace for you the first time you start an interactive terminal session, which is why the example skips that step. If you found a plugin on [claude.com/marketplace](https://claude.com/marketplace), its **Claude Code** button copies the install command in its [shell form](#install-from-your-shell), `claude plugin install <name>@claude-plugins-official`.

> [tab] Desktop app
>
> In a local or SSH session in the desktop app's **Code** tab:
>
> **1. Open the plugin browser**
>
> Click the **+** button next to the prompt box and select **Add plugins**. If the **+** menu shows **Plugins** instead of **Add plugins**, select **Plugins**, then **Browse plugins**. If **Browse plugins** is missing, select **Manage plugins**. The plugin browser opens with the plugins from your marketplaces.
>
> **2. Select the plugin**
>
> Find `commit-commands` and select it.
>
> **3. Choose a scope**
>
> Choose a [scope](#choose-an-install-scope): your user account, this project, or local-only.
>
> To enable, disable, or uninstall a plugin later, see [Install plugins in the desktop app](/docs/en/desktop#install-plugins).

> [tab] VS Code
>
> In the Claude Code panel in VS Code:
>
> **1. Open Manage plugins**
>
> Type `/plugins` in the prompt box to open **Manage plugins**.
>
> **2. Install the plugin**
>
> On the **Plugins** tab, search for `commit-commands` and click **Install**. If the tab lists no plugins, add `anthropics/claude-plugins-official` on the **Marketplaces** tab first.
>
> **3. Choose a scope**
>
> Choose a [scope](#choose-an-install-scope): **Install for you**, **Install for this project**, or **Install locally**.
>
> To configure, turn off, or uninstall a plugin later, see [Manage plugins in VS Code](#manage-plugins-in-vs-code).

> [tab] Cloud session
>
> To use a plugin in a [cloud session](/docs/en/cloud-environments), add it to your claude.ai account at [claude.ai/customize/plugins](https://claude.ai/customize/plugins), then start a new session. You can [pick a listed plugin, add a marketplace, or upload a plugin](https://claude.com/docs/plugins/overview#find-and-add-a-plugin). On Team and Enterprise plans, an [Owner](/docs/en/server-managed-settings#access-control) controls which of these you can use. For a self-hosted environment, see [what differs on Amazon Bedrock or Google Cloud's Agent Platform](/docs/en/self-hosted-environments-configuration#what-differs-from-sessions-on-the-anthropic-api).
>
> Plugins you install on your computer at user or local scope aren't available in cloud sessions. For plugins your organization distributes through managed settings, see [Manage plugins for your organization](/docs/en/plugins/org). For the rest of your setup, see [What carries over from your setup](/docs/en/cloud-environments#what-carries-over-from-your-setup).

### Choose an install scope

You can enable a plugin for yourself, for everyone in a repository, or for yourself in one repository. Each scope records the plugin in its own settings file:

* **User scope**: the plugin is enabled for you in every project on this machine. The entry goes in `enabledPlugins` in `~/.claude/settings.json`.
* **Project scope**: the plugin is enabled for everyone who works in this repository. The entry goes in `.claude/settings.json`, which you commit. Committing that entry turns the plugin on for your collaborators but doesn't download it to their machines. Each collaborator also runs `claude plugin install <name>@<marketplace> --scope project` once per clone; see [Enabled in project settings but not installed](/docs/en/plugins/loading#enabled-in-project-settings-but-not-installed).
* **Local scope**: the plugin is enabled for you in this repository only. The entry goes in `.claude/settings.local.json`.
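To check which of these files mention a plugin, you can search all three from your shell. This is a minimal sketch: both function names are hypothetical, and it assumes each entry is keyed by the quoted `<name>@<marketplace>` ID.

```bash theme={null}
# Hypothetical helper: print the settings file that a scope writes to.
# The project and local paths are relative, so run it from the repository root.
scope_settings_file() {
  case "$1" in
    user)    echo "$HOME/.claude/settings.json" ;;
    project) echo ".claude/settings.json" ;;
    local)   echo ".claude/settings.local.json" ;;
    *)       echo "unknown scope: $1" >&2; return 1 ;;
  esac
}

# Hypothetical helper: print each scope whose settings file contains the plugin ID.
# Assumption: the ID appears in the file as a quoted "<name>@<marketplace>" string.
scopes_mentioning() {
  for scope in user project local; do
    file=$(scope_settings_file "$scope")
    if [ -f "$file" ] && grep -qF "\"$1\"" "$file"; then
      echo "$scope"
    fi
  done
}

# Usage: scopes_mentioning commit-commands@claude-plugins-official
```

The search matches text only, so it reports a scope whether the entry there turns the plugin on or off.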

A plugin's author can make it start turned off with the [`defaultEnabled`](/docs/en/plugins/manifest-reference#defaultenabled) field. Such a plugin installs but stays off until you turn it on, either with `claude plugin enable <name>` in your shell or from the **Installed** tab of `/plugin` in a session.

When the same plugin is set at several scopes, the local setting overrides the project setting, and the project setting overrides the user setting. See [Find where a plugin is enabled](/docs/en/plugins/loading#find-where-a-plugin-is-enabled) for the full rule.
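The override order amounts to "the most specific scope with a value wins." The sketch below models only these three scopes and isn't Claude Code's implementation. The `effective_setting` function is hypothetical, and an empty string stands for a scope with no entry.

```bash theme={null}
# Hypothetical helper. Arguments, in order: local, project, and user values.
# Prints the first non-empty value, or "unset" when no scope has an entry.
effective_setting() {
  for value in "$1" "$2" "$3"; do
    if [ -n "$value" ]; then
      echo "$value"
      return 0
    fi
  done
  echo "unset"
}

effective_setting false true true   # prints false: local overrides project and user
effective_setting "" true false     # prints true: project overrides user
```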

The terminal, the desktop app's local sessions, and the VS Code extension on one computer read the same settings files, so a plugin you install at user scope in any of them is available in the other two.

### JetBrains, non-interactive runs, and the Agent SDK

Some places you run Claude Code have no plugin browser of their own:

* **JetBrains IDEs**: the JetBrains plugin runs Claude Code in the IDE's terminal, so use the **Terminal** tab's steps there.
* **`claude -p`**: `/plugin` doesn't run, and Claude replies `/plugin isn't available in this environment.` Plugins you already installed do load. Install and manage them from your shell with [`claude plugin` commands](#install-from-your-shell).
* **Agent SDK**: load plugins through the SDK's plugin option. See [Load plugins in the Agent SDK](/docs/en/agent-sdk/plugins).
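Because `/plugin` doesn't run under `claude -p`, a non-interactive job has to install the plugin in a separate step first. A minimal sketch, assuming the plugin's marketplace is already added; `run_with_plugin` and the example prompt are hypothetical.

```bash theme={null}
# Hypothetical helper: install a plugin from the shell, then start a
# non-interactive run. The run starts only if the install succeeds.
# $1 = <plugin>@<marketplace>, $2 = prompt
run_with_plugin() {
  claude plugin install "$1" && claude -p "$2"
}

# Usage (hypothetical prompt):
# run_with_plugin commit-commands@claude-plugins-official "Summarize the staged changes"
```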

If Claude Code reports that a plugin enabled in the repository's `.claude/settings.json` isn't installed, see [Enabled in project settings but not installed](/docs/en/plugins/loading#enabled-in-project-settings-but-not-installed).

> [!TIP]
>
> If you're a plugin author testing a copy of your plugin on disk, start Claude Code from your shell with `--plugin-dir` to load it for one session instead of installing it. See [Flags that load a plugin for one session](/docs/en/plugins/cli-reference#flags-that-load-a-plugin-for-one-session).

### Plugins from your claude.ai account

Your claude.ai account is a separate source of plugins, alongside the marketplaces you install from:

* **What arrives**: every plugin you turn on for your claude.ai account, and every plugin your organization turns on for its members. In a terminal session they sync in the background each time you start Claude Code while signed in with that account; in Cowork sessions they download when the session starts.
* **Where you see them**: in `/plugin`, and in `claude plugin list` under the ID `<name>@synced`. You can turn one off at your own scope unless your organization requires it.
* **What doesn't go the other way**: plugins you install with `/plugin` or `claude plugin install` stay on this machine and aren't added to your claude.ai account.

For sync timing, sign-in requirements, and turning sync off, see [Plugins synced from claude.ai](/docs/en/plugins/loading#synced-plugins).
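Since synced plugins carry the `@synced` suffix, you can filter for them in your shell. A minimal sketch, assuming each ID appears on its own line of the `claude plugin list` output; `list_synced` is a hypothetical name.

```bash theme={null}
# Hypothetical helper: print only the lines that contain an @synced plugin ID.
# Returns a nonzero status when no line matches.
list_synced() {
  claude plugin list | grep -F '@synced'
}

# Usage: list_synced || echo "no synced plugins"
```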

### Install from your shell

Run `claude plugin install` in your shell to install a plugin without starting a Claude Code session, for example from a setup script.

* **Scope**: user scope by default. Pass `--scope project` or `--scope local` to change it.
* **Loading the plugin**: start a new session, or run `/reload-plugins` in a session that's already open.
* **The marketplace on a new machine**: the official marketplace isn't registered until someone opens an interactive Claude Code session on the machine. A script that installs from it on a new machine must run `claude plugin marketplace add anthropics/claude-plugins-official` before the install. See [Add and install from your shell](#add-and-install-from-your-shell).

```bash theme={null}
claude plugin install formatter@your-org --scope project
```

In a terminal, the command prints `Installed plugin: formatter@your-org (scope: project)` when it finishes.

Some plugins install by running a command that their marketplace names, called a [`command` source](/docs/en/plugins/marketplace-reference#command-plugin-source). `claude plugin install` shows you that command and asks you to accept it before it runs. A script has no one to answer that prompt, so pass `--yes` there to accept it.
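A setup script for a new machine can combine these steps: register the official marketplace, then install without waiting on a prompt. This is a minimal sketch that assumes the marketplace isn't registered yet; `setup_official_plugin` is a hypothetical name.

```bash theme={null}
# Hypothetical helper for a machine where no interactive session has run yet.
# $1 = plugin name in the official marketplace
setup_official_plugin() {
  # Register the marketplace first, and stop if that fails.
  claude plugin marketplace add anthropics/claude-plugins-official || return 1
  # Install at the default user scope. --yes accepts a command source unattended.
  claude plugin install "$1@claude-plugins-official" --yes
}

# Usage: setup_official_plugin commit-commands
```

Because `--yes` accepts the marketplace's command without anyone reading it, use it only for plugins you've already reviewed.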

For the other `claude plugin install` flags, see [plugin install](/docs/en/plugins/cli-reference#plugin-install).

## Add a marketplace

You only need this section when the plugin you want isn't in Anthropic's official marketplace, for example one a coworker published.

A marketplace is a catalog of plugins, and Claude Code has to know about a marketplace before you can install from it. You add a marketplace once. After that, its plugins appear on the **Discover** tab and install with `/plugin install <plugin>@<marketplace>` in a session or `claude plugin install <plugin>@<marketplace>` in your shell, where `<marketplace>` is the name the marketplace registered under. To do both in one step, see [Add a marketplace and install in one command](#add-a-marketplace-and-install-in-one-command).

In a Claude Code session, run `/plugin marketplace add` followed by the marketplace's source: a GitHub repository, a git repository on any host, a local directory or file, or a hosted `marketplace.json`.

| Source | What you type | Example |
| :- | :- | :- |
| GitHub repository | `owner/repo`. Add `#ref` to pin a branch or tag. | `/plugin marketplace add anthropics/claude-plugins-official`, or `/plugin marketplace add your-org/plugins#v1.2.0` to pin the `v1.2.0` tag |
| Git repository on any host | The full clone URL. Add `#ref` to pin a branch or tag. | `/plugin marketplace add https://gitlab.example.com/your-group/your-marketplace.git#v1.0.0` |
| Local directory or file | A relative or absolute path to a directory that holds `.claude-plugin/marketplace.json`, or to the JSON file itself. Start a relative path with `./` or `../`, because Claude Code reads a bare `name/name` as a GitHub repository. | `/plugin marketplace add ./my-marketplace` |
| Hosted `marketplace.json` | Its `https://` URL | `/plugin marketplace add https://example.com/marketplace.json` |

From your shell, `claude plugin marketplace add` takes the same sources.
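For example, a script can pin a marketplace to a branch or tag by appending `#ref` to the source. A minimal sketch; `add_pinned_marketplace` is a hypothetical name, and the repository and tag come from the table above.

```bash theme={null}
# Hypothetical helper: add a git-hosted marketplace pinned to a ref.
# $1 = owner/repo or clone URL, $2 = branch or tag
add_pinned_marketplace() {
  # Quote the argument so the shell passes the # through literally.
  claude plugin marketplace add "$1#$2"
}

# Usage: add_pinned_marketplace your-org/plugins v1.2.0
```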

> [!TIP]
>
> `/plugin market` also works as a shorter form of `/plugin marketplace`.

Include the `https://` prefix on every URL, or use the `git@host:path` form for SSH. If you type a bare `gitlab.example.com/your-group/your-marketplace.git`, Claude Code reads it as GitHub `owner/repo` shorthand and rejects it.
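A script can catch that mistake before it calls the command by checking the source's shape. This sketch approximates the rules above and isn't Claude Code's parser; `check_source` and its labels are hypothetical.

```bash theme={null}
# Hypothetical helper: label a marketplace source, or fail on a bare host path.
check_source() {
  src=${1%%#*}   # drop an optional #ref, which can itself contain slashes
  case "$src" in
    https://*|git@*:*) echo "url" ;;
    ./*|../*|/*)       echo "local" ;;
    */*/*)             echo "missing https:// prefix: $1" >&2; return 1 ;;
    */*)               echo "github" ;;
    *)                 echo "unrecognized source: $1" >&2; return 1 ;;
  esac
}

check_source "your-org/plugins#v1.2.0"   # prints github
check_source ./my-marketplace            # prints local
```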

To confirm the add worked, run `/plugin` in a Claude Code session and look for the marketplace on the **Marketplaces** tab. If the add fails, match the error message in [Troubleshoot plugins](/docs/en/plugins/troubleshooting#add-a-marketplace).

### Add a marketplace and install in one command

To install a plugin from a marketplace you haven't added yet, name the marketplace source with `--marketplace` on the install command, in a session or from your shell. The source takes [the same forms as `/plugin marketplace add`](#add-a-marketplace), such as GitHub `owner/repo`, a git URL, or a local path. Give the plugin name by itself, without an `@marketplace` suffix.

#### Add and install in a session

Run `/plugin install` in a Claude Code session with the plugin and the source. Requires Claude Code v2.1.275 or later. In a session, the source can't contain spaces.

```text theme={null}
/plugin install deploy-helper --marketplace your-org/plugins
```

On v2.1.339 or later, if you type the command with a git address such as `owner/repo`, the plugin installs at user scope without a confirmation step. On earlier versions, or with a local path or a hosted `marketplace.json` URL, you first confirm the marketplace if you haven't added it yet, then choose an [install scope](#choose-an-install-scope) in the plugin's details.

#### Add and install from your shell

In your shell, without starting a session, run `claude plugin install` with the plugin and the source. Requires Claude Code v2.1.292 or later.

```bash theme={null}
claude plugin install deploy-helper --marketplace your-org/plugins
```

The shell command adds the marketplace without a confirmation step. A marketplace you've already added from that source is reused. A new one is added under the same [organization policy checks](/docs/en/plugins/org#restrict-what-users-can-install) as `claude plugin marketplace add`, and is declared in your user settings even when you pass `--scope project`.

If you haven't added that marketplace yet, your terminal shows `Added marketplace: <name> (declared in user settings)`, and the command then [installs the plugin](#install-from-your-shell).
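A script that also runs on versions older than v2.1.292 can fall back to adding the marketplace and installing as two commands. A minimal sketch under these assumptions: both function names are hypothetical, you pass the version as plain `major.minor.patch`, and you know the name the marketplace registers under.

```bash theme={null}
# Hypothetical helper: succeed when version $1 is at least version $2.
# Sorts both numerically by field and checks that $2 comes first.
version_at_least() {
  lowest=$(printf '%s\n%s\n' "$2" "$1" | sort -t. -k1,1n -k2,2n -k3,3n | head -n 1)
  [ "$lowest" = "$2" ]
}

# Hypothetical helper.
# $1 = Claude Code version, $2 = plugin, $3 = source, $4 = marketplace name
install_from_source() {
  if version_at_least "$1" 2.1.292; then
    claude plugin install "$2" --marketplace "$3"
  else
    claude plugin marketplace add "$3" && claude plugin install "$2@$4"
  fi
}

# Usage ("your-org" is an assumed marketplace name):
# install_from_source 2.1.292 deploy-helper your-org/plugins your-org
```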

### Install from a git address

To install a plugin straight from its git repository, run `/plugin install` with the repository's address in a terminal session. Use a GitHub `owner/repo`, an `https://` clone URL without a username, or a `git@` address. Claude Code installs without a confirmation step, so clone the repository and [read the plugin's source](/docs/en/plugins/security#review-a-plugin-before-you-install) first. Requires Claude Code v2.1.337 or later.
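One way to start that review is to clone into a throwaway directory and list every file the repository contains. A minimal sketch using plain git; `clone_for_review` is a hypothetical name, and the URL in the usage line is a placeholder.

```bash theme={null}
# Hypothetical helper: shallow-clone a repository into a temporary directory
# and print the paths of its files, skipping git's own metadata.
clone_for_review() {
  dir=$(mktemp -d) || return 1
  git clone --quiet --depth 1 "$1" "$dir/plugin" || return 1
  find "$dir/plugin" -path '*/.git' -prune -o -type f -print | sort
}

# Usage (placeholder URL):
# clone_for_review https://github.com/your-org/deploy-helper.git
```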

Type `/plugin install` yourself, then type or paste the address, as in this example:

```text theme={null}
/plugin install your-org/deploy-helper
```

When the repository holds one plugin, Claude Code installs it at [user scope](#choose-an-install-scope) and runs `/reload-plugins`. When it holds several, Claude Code shows their names, and you install one with `/plugin install <plugin>@<marketplace>`.

### Add a private marketplace

A private marketplace is one in a repository you need credentials to clone, on GitHub or any other git host. You add it with the same `/plugin marketplace add` or `claude plugin marketplace add` command as a public one. Claude Code clones it with the git credentials already on your machine and never prompts, so each way of connecting has a requirement:

* **HTTPS**: your git credential helpers apply, so access you set up with `gh auth login`, the macOS Keychain, or `git-credential-store` works. Git's prompts and askpass programs are off, including one set in `GIT_ASKPASS`, so the clone fails instead of prompting when git would have to ask for a credential.
* **SSH**: the host must already be in your `known_hosts` file and the key must work without a passphrase prompt. If your git setup names an SSH program in `GIT_SSH_COMMAND`, `GIT_SSH`, or your git config's `core.sshCommand`, Claude Code runs that program.
* **GitHub `owner/repo` shorthand**: Claude Code checks whether your SSH key authenticates to `github.com`, then clones over SSH if it does and over HTTPS if it doesn't. Set [`CLAUDE_CODE_PLUGIN_PREFER_HTTPS=1`](/docs/en/env-vars#variables) to skip that check and always clone over HTTPS.

The same credentials apply when you run `/plugin install`, `/plugin marketplace update`, and `claude plugin update`.
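To test your credentials before you add the marketplace, you can query the repository with git's prompts turned off. This sketch approximates the no-prompt behavior described above rather than reproducing what Claude Code runs; `reachable_without_prompt` is a hypothetical name and the URL is a placeholder.

```bash theme={null}
# Hypothetical helper: succeed when git can read the repository without asking
# for input. The parentheses keep the exports inside a subshell.
reachable_without_prompt() (
  export GIT_TERMINAL_PROMPT=0   # no username or password prompt on the terminal
  export GIT_ASKPASS=            # an empty value turns off askpass programs
  # BatchMode makes ssh fail instead of asking for a passphrase or host approval.
  export GIT_SSH_COMMAND="${GIT_SSH_COMMAND:-ssh -o BatchMode=yes}"
  git ls-remote "$1" HEAD >/dev/null 2>&1
)

# Usage (placeholder URL):
# reachable_without_prompt git@github.com:your-org/plugins.git && echo "credentials work"
```

Setting `GIT_SSH_COMMAND` takes precedence over `GIT_SSH` and `core.sshCommand`, so drop that line if your setup names its SSH program in one of those.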

On a GitHub Enterprise Server host, see [Plugin marketplaces on GHES](/docs/en/github-enterprise-server#plugin-marketplaces-on-ghes) for the credentials each operation needs.

If your organization registers the marketplace for you through managed settings, you don't add it yourself. See [Pre-install and require plugins](/docs/en/plugins/org#pre-install-and-require-plugins).

### Add a marketplace from claude.ai

In terminal sessions where [plugins sync from your claude.ai account](/docs/en/plugins/loading#synced-plugins), claude.ai can also list plugin marketplaces for you, such as your organization's plugin library and your own claude.ai uploads. You add one of these by its name rather than by a source. Adding a marketplace from claude.ai requires Claude Code v2.1.273 or later.

Add a claude.ai marketplace from the `/plugin` panel or from your shell:

* **Inside a session**: run `/plugin` and go to the **Marketplaces** tab, which lists the marketplaces from claude.ai. Select one there to add it.
* **From your shell**: run `claude plugin marketplace list`, which prints them in a `From claude.ai:` section. Then run `claude plugin marketplace add` with the `--claudeai` flag and the name shown in the list.

For example, this command adds a marketplace named `claudeai-organization-library`:

```bash theme={null}
claude plugin marketplace add --claudeai claudeai-organization-library
```

Claude Code registers the marketplace under a local name that starts with `claudeai-`, derived from the name that claude.ai lists it under. For example, a marketplace listed as "Organization library" becomes `claudeai-organization-library`. Install its plugins by that name, for example with `claude plugin install <plugin>@claudeai-organization-library`.
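Adding the marketplace and installing from it can be chained in your shell. A minimal sketch, assuming you pass the `claudeai-` name as in the example above; `install_from_claudeai` and the plugin name `formatter` are hypothetical here.

```bash theme={null}
# Hypothetical helper: add a claude.ai marketplace by name, then install from it.
# $1 = marketplace name, $2 = plugin name
install_from_claudeai() {
  claude plugin marketplace add --claudeai "$1" || return 1
  claude plugin install "$2@$1"
}

# Usage (hypothetical plugin name):
# install_from_claudeai claudeai-organization-library formatter
```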

If you sign out, or sign in to a different claude.ai organization, the marketplace stays configured but shows no plugins, and the plugins you already installed from it keep loading.

The `From claude.ai:` section can also list git-based marketplaces shared through claude.ai, and it prints a source for each of those. Add them by that source as in [Add a marketplace](#add-a-marketplace), not with `--claudeai`.

## Manage installed plugins

The **Installed** tab in `/plugin` lists your plugins with actions to enable, disable, update, or uninstall each one. In a Claude Code session, run `/plugin` and press **Tab** to reach it, or run `/plugin enable`, `/plugin disable`, or `/plugin uninstall` to open the panel and make that change there.

Disabled plugins other than your favorites are grouped under a collapsed header at the bottom of the list. Use these keys on the list:

* Type to filter by name or description.
* Press **Space** to enable or disable the selected plugin, and **f** to favorite it.
* Press **Enter** to open a plugin's details.

A plugin's details menu offers **Disable plugin** or **Enable plugin**, **Update now**, and **Uninstall**. Two more items appear for plugins that take settings, and a plugin can show both:

* **Configure options**: shown when the plugin's manifest declares [`userConfig` options](/docs/en/plugins/manifest-reference#user-configuration) you can change. It opens the dialog for those options.
* **Configure**: shown when a marketplace plugin includes a [bundled MCP server](/docs/en/plugins/components#include-a-packaged-mcpb-server). It sets that server's own `user_config` settings.

The tab can also show plugins at **Managed** scope. Your organization installed those through [managed settings](/docs/en/settings#settings-files), and you can't enable, disable, or uninstall them here.

For a synced plugin that your organization requires on claude.ai, see [Manage plugins synced from claude.ai](#manage-plugins-synced-from-claude-ai).

When you close the `/plugin` panel with pending changes you made in it, Claude Code runs `/reload-plugins` for you to apply them. If the reload would [invalidate the prompt cache](/docs/en/prompt-caching#enabling-or-disabling-a-plugin), it warns and leaves the changes pending instead. Run `/reload-plugins --force` to apply them anyway.

### Manage plugins synced from claude.ai

The **Installed** tab in `/plugin` also lists the [plugins synced from your claude.ai account](/docs/en/plugins/loading#synced-plugins). Synced plugins appear in terminal sessions on Claude Code v2.1.273 or later.

* **Enable or disable**: use the **Installed** tab, unless your organization marked the plugin as required.
* **Remove**: turn the plugin off on claude.ai.

When Claude Code syncs an added or removed plugin into an interactive session, that session can show `Plugins changed. Run /reload-plugins to activate.` Run `/reload-plugins` there to load the change, or leave it for the next time you start Claude Code.

### Uninstall a plugin the project enables

When you choose **Uninstall** for a plugin that this repository's `.claude/settings.json` enables, whether from the **Installed** tab or with `/plugin uninstall`, Claude Code asks whether to disable it for you or uninstall it for everyone:

* **Disable for me**: Claude Code writes `false` for the plugin in your `.claude/settings.local.json` and leaves it installed for the project.
* **Uninstall for everyone**: Claude Code removes the plugin from the shared `.claude/settings.json`.
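From your shell, `--scope` can express the same choice. A minimal sketch, assuming that disabling at local scope and uninstalling at project scope match the two menu options; `drop_project_plugin` and its `me` and `everyone` arguments are hypothetical.

```bash theme={null}
# Hypothetical helper. $1 = me or everyone, $2 = <plugin>@<marketplace>
# Assumption: these scopes match "Disable for me" and "Uninstall for everyone".
drop_project_plugin() {
  case "$1" in
    me)       claude plugin disable "$2" --scope local ;;
    everyone) claude plugin uninstall "$2" --scope project ;;
    *)        echo "expected me or everyone" >&2; return 1 ;;
  esac
}

# Usage: drop_project_plugin me formatter@your-org
```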

### See what an installed plugin adds to your sessions

In your shell, run `claude plugin details <name>` for an installed plugin. The `Always-on` line is the number of tokens the plugin adds to every session where it's enabled, and the per-component rows show which skill or agent contributes most. For the full output and what each figure means, see [Measure what a plugin costs](/docs/en/plugins/measure#measure-what-a-plugin-costs).
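To compare several plugins, you can print only that line for each one. A minimal sketch, assuming the figure appears on a line containing `Always-on`; `always_on_cost` is a hypothetical name.

```bash theme={null}
# Hypothetical helper: print each plugin's name followed by its Always-on line.
always_on_cost() {
  for name in "$@"; do
    printf '%s: ' "$name"
    claude plugin details "$name" | grep -F 'Always-on' || echo "no Always-on line"
  done
}

# Usage: always_on_cost commit-commands formatter
```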

### Find plugins you no longer use

On the **Installed** tab in `/plugin`, check the [**Not used recently** header](/docs/en/plugins/measure#not-used-recently-in-/plugin) for unused plugins that still add startup and context cost, then disable or uninstall them.

### Plugins with dependencies

A plugin can declare other plugins that it depends on. When you install, enable, disable, or uninstall a plugin from a marketplace, Claude Code takes those dependencies into account:

* **Install**: Claude Code also installs and enables the plugin's declared dependencies at the same scope. The success message lists them.
* **Enable**: Claude Code also enables the plugin's dependencies that are installed but disabled. If a declared dependency isn't installed, the enable fails and the message tells you to install it first.
* **Disable**: when another enabled plugin still needs the one you named, Claude Code refuses and prints a chained command that disables both in the right order.
* **Uninstall**: auto-installed dependencies stay until you run `claude plugin prune` in your shell; see [plugin prune](/docs/en/plugins/cli-reference#plugin-prune).

If you loaded the plugin with `--plugin-dir` instead, see [Test a plugin and its dependency locally](/docs/en/plugins/dependencies#test-a-plugin-and-its-dependency-locally).
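Because an uninstall without `--prune` leaves auto-installed dependencies behind, a full cleanup then takes a second command. A minimal sketch at the default user scope; `uninstall_and_prune` is a hypothetical name.

```bash theme={null}
# Hypothetical helper: uninstall a plugin, then prune leftover dependencies.
# The prune runs only if the uninstall succeeds.
uninstall_and_prune() {
  claude plugin uninstall "$1" && claude plugin prune
}

# Usage: uninstall_and_prune formatter@your-org
```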

### Manage plugins from your shell

You can also manage plugins without starting a Claude Code session. In your shell, run `claude plugin install`, `enable`, `disable`, or `uninstall` as ordinary terminal commands; they change the same settings the `/plugin` panel does. Each takes `--scope` to target one scope, and uses a default scope when you omit it:

* `enable` and `disable` act on the most specific scope whose settings already list the plugin.
* `install` and `uninstall` act on user scope.

For example, these commands disable and re-enable a plugin, then uninstall it at project scope:

```bash theme={null}
claude plugin disable formatter@your-org
claude plugin enable formatter@your-org
claude plugin uninstall formatter@your-org --scope project
```

## Keep plugins updated

Plugins update automatically when the marketplace they came from has auto-update turned on. After a session starts, Claude Code refreshes those marketplaces and updates the on-disk copies of the plugins you installed from them.

To load the new versions in a running session, run [`/reload-plugins`](/docs/en/plugins/cli-reference#reload-plugins). Otherwise, they load no later than the next time you start Claude Code.

These are the auto-update defaults for each kind of marketplace:

* **On by default**: `claude-plugins-official` and the other [official marketplace names](/docs/en/plugins/security#official-marketplace-names) except `knowledge-work-plugins` and `first-party-plugins`, plus [marketplaces added from claude.ai](#add-from-claude-ai).
* **Off by default**: most other marketplaces, including the community marketplace, third-party marketplaces, and local development marketplaces.

For when auto-update runs, which plugins it skips, and the environment variables that turn it off, see [When auto-update runs](/docs/en/plugins/loading#when-auto-update-runs).

### Turn auto-update on or off for a marketplace

In a Claude Code session, run `/plugin` and go to the **Marketplaces** tab. Select the marketplace to open its menu, then turn auto-update on or off.

### Update plugins now

To update one plugin, open it on the **Installed** tab in `/plugin` during a session and select **Update now**, or run `claude plugin update <plugin>@<marketplace>` in your shell.

No command updates every plugin at once. To update all the plugins you installed from one marketplace, go to the **Marketplaces** tab in `/plugin`, select the marketplace, and choose **Update marketplace**. That refreshes the marketplace's listing, updates the plugins you installed from it, and reports any plugin it left for you to update yourself.

**Update marketplace** skips a plugin that has a [`command` source](/docs/en/plugins/marketplace-reference#command-plugin-source) or a marketplace entry that sets a `headersHelper` command. Update such a plugin from its view on the **Installed** tab or with `claude plugin update <plugin>@<marketplace>`.

If you run `claude plugin marketplace update` in your shell with no name, it refreshes every marketplace's listing but leaves your installed plugins at their current versions.
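To update a fixed set of plugins from a script, you can loop over their IDs. A minimal sketch; `update_plugins` is a hypothetical name, and it assumes a failed update exits with a nonzero status.

```bash theme={null}
# Hypothetical helper: update each <plugin>@<marketplace> ID in turn.
# Continues after a failure and returns 1 if any update failed.
update_plugins() {
  failed=0
  for plugin in "$@"; do
    claude plugin update "$plugin" || failed=1
  done
  return "$failed"
}

# Usage: update_plugins commit-commands@claude-plugins-official formatter@your-org
```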

### Auto-update from a private marketplace

For a private marketplace, see [What background auto-update does with credentials](/docs/en/plugins/host-marketplace#what-background-auto-update-does-with-credentials) for how background auto-updates authenticate over SSH and HTTPS, and [Troubleshoot plugins](/docs/en/plugins/troubleshooting#add-a-marketplace) for the messages you see when they fail.

## Manage marketplaces

The **Marketplaces** tab in `/plugin` lists every marketplace you registered, along with its source. Select one to browse its plugins, update its listing, turn auto-update on or off, or remove it.

You can also list, update, and remove marketplaces with commands, from your shell or inside a session:

| Action | In your shell | Inside a session |
| :- | :- | :- |
| List marketplaces | `claude plugin marketplace list` | `/plugin marketplace list` |
| Update a marketplace's listing | `claude plugin marketplace update <name>` | `/plugin marketplace update <name>` |
| Remove a marketplace | `claude plugin marketplace remove <name>` | `/plugin marketplace remove <name>` |

Removing a marketplace can [uninstall the plugins you installed from it](/docs/en/plugins/cli-reference#plugin-marketplace-remove). The **Remove marketplace** option in the **Marketplaces** tab lists those plugins before you confirm.

## Manage plugins in VS Code

To manage plugins in the [VS Code extension](/docs/en/vs-code), type `/plugins` in the prompt box to open the plugins dialog. Changes you make there apply to the sessions open in that VS Code window.

### Configure a plugin in VS Code

After you install a plugin from the VS Code extension's [plugins dialog](#manage-plugins-in-vs-code), a form asks for the plugin's required [configuration options](/docs/en/plugins/components#user-configuration) that aren't set yet and have no default. To set or change any option, click the **Configure options** gear icon on the plugin's row. If the row has a **More actions** (three dots) button instead, select **Configure options** from its menu.

Sensitive text fields are masked, and a secret you saved earlier shows **(unchanged)**. Leave the field blank to keep the saved value. After you save changes in the form that **Configure options** opens, the open sessions reload their plugins and the plugins dialog shows **Restart Claude to apply plugin changes**.

### Turn off or uninstall a plugin in VS Code

To turn a plugin off in VS Code, type `/plugins` in the prompt box and use the toggle on its row in the **Plugins** tab. If your project's shared `.claude/settings.json` turns the plugin on, the VS Code extension asks first. Select **Disable for me** to turn it off only for you, or **Disable for everyone** to change that file.

How you uninstall a plugin from the [scope](#choose-an-install-scope) shown on its row depends on the [**New Look** setting](/docs/en/vs-code-settings#turn-the-new-look-on-or-off):

* **Setting on**: select **More actions > Uninstall** on the row
* **Setting off**: click the trash icon on the row

### Manage marketplaces in VS Code

To add, update, or remove a marketplace in VS Code, type `/plugins` in the prompt box and open the **Marketplaces** tab:

* Enter a GitHub repository, URL, or local path to add a marketplace
* Click the refresh icon to update a marketplace's plugin list
* Click the trash icon to remove a marketplace. Before you confirm, check the installed plugins the prompt names, because removing the marketplace can [uninstall them](#manage-marketplaces)

## Next steps

* [Anthropic's marketplaces](/docs/en/plugins/anthropic-marketplaces): where to browse the official marketplace's plugins
* [Plugin loading reference](/docs/en/plugins/loading): why a plugin loaded, didn't load, or didn't change after an update
* [Plugin security and trust](/docs/en/plugins/security): what to review before you install a plugin from a marketplace you don't know
* [Troubleshoot plugins](/docs/en/plugins/troubleshooting): install and marketplace error messages with their fixes
* [Create a plugin](/docs/en/plugins/create): build your own