# Plugin loading reference
Source: https://code.claude.com/docs/en/plugins/loading

Trace where Claude Code loads each plugin from, which settings file decides whether it loads, and why an update changed nothing.

Use this page when a plugin didn't load, loaded a different copy than you expected, or didn't pick up an update, and you want to see which source, settings scope, or file on disk decided that. It gives the rules Claude Code applies when a session starts and each time you run `/reload-plugins`. You can also ask Claude to read this page and diagnose your setup.

> [!NOTE]
>
> These cases are covered on other pages:
>
> * **Install, enable, disable, and update steps**: see [Install and manage plugins](/docs/en/plugins/install)
> * **You have a specific error message**: see [Troubleshoot plugins](/docs/en/plugins/troubleshooting)

Start with [Check which stage a plugin reached](#check-which-stage-a-plugin-reached) for the three stages an installed plugin passes through, or go to the section that matches what you're seeing:

* A plugin you turned off still loads: [Find where a plugin is enabled](#find-where-a-plugin-is-enabled)
* An update changed nothing: [Versions and updates](#versions-and-updates)
* You're looking at the files under `~/.claude/plugins/`: [Find plugins on disk](#find-plugins-on-disk)
* A `--plugin-dir` plugin didn't load, or a same-named plugin loaded instead: [Name conflicts](#name-conflicts)
* A plugin under `~/.claude/skills/` or `.claude/skills/` didn't load, and no error says why: [Skills-directory plugins blocked by managed settings](#skills-directory-plugins-blocked-by-managed-settings)

## Check which stage a plugin reached

An `enabledPlugins` entry becomes a plugin you can use in stages: your settings declare it, Claude Code fetches it to disk, and the running session loads it. When a plugin doesn't behave as a settings file suggests, check which stage it reached:

* **Declared, in settings**: `enabledPlugins` says which plugins should be on, and `extraKnownMarketplaces` says which marketplaces should exist. When you run `claude plugin marketplace add`, Claude Code writes the marketplace to `extraKnownMarketplaces` in your user settings as well as to disk
* **Fetched, on disk under `~/.claude/plugins/`**: the records of what Claude Code has fetched, and the fetched files themselves:
  * `known_marketplaces.json` records each marketplace Claude Code has fetched, with its `source`, `installLocation`, `lastUpdated`, and `autoUpdate`. There is one `known_marketplaces.json` per user, so a marketplace you add in one project is available in every project
  * `installed_plugins.json` records each install with its `scope`, `installPath`, and `version`
  * `cache/` holds the plugin files
* **Loaded, in the running session**: the plugin set Claude Code loaded at startup or at the last reload. After you install, update, enable, or disable a plugin outside the `/plugin` panel, run [`/reload-plugins`](/docs/en/plugins/cli-reference#reload-plugins) in the session or start a new session
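
You can check the first two stages from your shell. This is a minimal sketch, assuming that both files contain the plugin's id as a quoted JSON string. The `check_stage` helper and the `formatter@acme` id are hypothetical.

```shell
# Hypothetical helper: report whether a plugin id is declared and fetched.
# Assumption: both files contain the id as a quoted JSON string.
check_stage() {
  id=$1 settings=$2 root=$3
  # Stage 1: does this settings file mention the id, as true or as false?
  if grep -qF "\"$id\"" "$settings" 2>/dev/null; then
    echo "declared: yes"
  else
    echo "declared: no"
  fi
  # Stage 2: is there an install record for the id?
  if grep -qF "\"$id\"" "$root/installed_plugins.json" 2>/dev/null; then
    echo "fetched: yes"
  else
    echo "fetched: no"
  fi
}

# Hypothetical id, checked against your user settings only.
check_stage formatter@acme "$HOME/.claude/settings.json" "$HOME/.claude/plugins"
```

The third stage lives in the running session rather than in a file, so check it in `/plugin`.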

### Plugins and marketplaces that aren't on disk at session start

Plugins load at session start from `installed_plugins.json` and the cache without using the network. After the session starts, Claude Code checks the declared marketplaces in the background:

* **A marketplace that settings declare but `known_marketplaces.json` lacks**: Claude Code clones the marketplace and can download enabled plugins that aren't cached yet. In an interactive session, Claude Code then reloads plugins
* **A declared marketplace whose source changed in settings**: Claude Code re-fetches it from the new source

If you see `Plugin "<name>" not cached at <path>` in the `/plugin` **Errors** tab, follow [the fix in Troubleshoot plugins](/docs/en/plugins/troubleshooting#plugin-not-cached-at).

## Find where a plugin came from

Every plugin has an id of the form `<name>@<origin>`, which is what you see in settings files and in `claude plugin list --json`. The part after `@` tells you where Claude Code found the plugin:

| ID ends in | How the plugin got there | How you turn it on or off |
| :- | :- | :- |
| `@<marketplace>` | You installed it from a marketplace you added | `"<name>@<marketplace>": true` or `false` under `enabledPlugins` in a settings file |
| `@inline` | You started Claude Code with `--plugin-dir` or `--plugin-url`, set [`CLAUDE_CODE_PLUGIN_DIRS`](/docs/en/env-vars#variables), or an Agent SDK app passed the `plugins` option. It loads for that session only | On for the session unless the manifest sets `defaultEnabled: false` or a settings file sets `"<name>@inline": false` |
| `@skills-dir` | You saved a plugin directory that has a `.claude-plugin/plugin.json` under `~/.claude/skills/` or the project's `.claude/skills/` | The manifest's `defaultEnabled`, unless a settings file sets `"<name>@skills-dir"` to `true` or `false` |
| `@synced` | You or your organization turned it on for your claude.ai account, and Claude Code [downloaded it](#synced-plugins) | On unless the manifest sets `defaultEnabled: false` [where that applies](#control-which-synced-plugins-load) or a settings file sets `"<name>@synced": false`. If your organization marks a plugin as required, disabling it yourself has no effect |
| `@builtin` | It's [built into Claude Code](/docs/en/plugins/mods/overview#mods-built-into-claude-code) | Enable or disable it in `/plugin`. You can't turn off some built-in plugins, such as the [built-in guard](/docs/en/plugins/mods/admin#know-what-happens-by-default) |

For a marketplace plugin, `<name>` is the entry name in `marketplace.json`; for `@inline` and `@skills-dir` it's the `name` in the plugin's manifest.

The origin names in this table are reserved, so no marketplace can be named `inline`, `skills-dir`, `synced`, or `builtin`.
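
Because those names are reserved, the suffix alone is enough to classify an id. This minimal sketch shows the idea; the `plugin_origin` helper and the example ids are hypothetical.

```shell
# Hypothetical helper: classify a plugin id by the text after its last "@".
plugin_origin() {
  origin=${1##*@}
  case $origin in
    # Reserved names can never be a marketplace.
    inline|skills-dir|synced|builtin) echo "$origin" ;;
    # Anything else names the marketplace the plugin came from.
    *) echo "marketplace: $origin" ;;
  esac
}

plugin_origin formatter@acme    # prints "marketplace: acme"
plugin_origin formatter@synced  # prints "synced"
```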

### Entry name and manifest name

A marketplace plugin has two names, and they can differ:

* **The entry name in `marketplace.json`**: the install and enable key. It's what you write in `enabledPlugins`, what the cache directory is named after, and what `claude plugin list` shows
* **The `name` in the manifest**: what the plugin's components are namespaced under, and what [name conflicts](#name-conflicts) compare

### Plugins shared through a repository

To share a plugin through a repository, list it under `enabledPlugins` in `.claude/settings.json` or place it under `.claude/skills/`. Claude Code doesn't scan a project's `.claude/plugins/` directory.

An Anthropic-hosted cloud session doesn't add the marketplaces a repository lists under [`extraKnownMarketplaces`](/docs/en/settings-reference#extraknownmarketplaces), because that requires the workspace trust dialog, which the session doesn't show.
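
The `.claude/skills/` route needs a plugin directory that has a `.claude-plugin/plugin.json`. This minimal sketch creates that layout, assuming a manifest with only a `name` is enough to start from. The `scaffold_repo_plugin` helper is hypothetical.

```shell
# Hypothetical helper: create <repo>/.claude/skills/<name>/.claude-plugin/plugin.json.
# Assumption: a manifest with only "name" is a usable starting point.
scaffold_repo_plugin() {
  repo=$1 name=$2
  meta="$repo/.claude/skills/$name/.claude-plugin"
  # Leave an existing manifest untouched.
  if [ -e "$meta/plugin.json" ]; then
    echo "$meta/plugin.json already exists" >&2
    return 1
  fi
  mkdir -p "$meta"
  printf '{\n  "name": "%s"\n}\n' "$name" > "$meta/plugin.json"
}
```

For example, `scaffold_repo_plugin . formatter` at the repository root creates a plugin whose id is `formatter@skills-dir`, because the id uses the `name` in the manifest.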

#### Trust check and component limits for repository plugins

A project-scope plugin is checked into the repository and reaches every collaborator who clones it. Because that content comes from the repository rather than from you, it loads only after the same trust check that applies to project allow rules in `.claude/settings.json`. Trusting a parent folder or running with `-p` isn't enough. Components that run code are restricted further:

* MCP servers it declares go through the [same per-server approval](/docs/en/mcp#project-scope) as a project `.mcp.json`
* MCP servers it declares as an [MCP bundle](/docs/en/plugins/manifest-reference#mcpservers) (a `.mcpb` or `.dxt` file) or in a file outside the plugin directory are skipped. Declare them inline or in a `.mcp.json` inside the plugin directory
* [Background monitors](/docs/en/plugins/components#monitors) don't load

Neither the trust check nor these component limits apply to a plugin under your own `~/.claude/skills/`.

For how to write `--plugin-dir` and skills-directory plugins, see [Create plugins](/docs/en/plugins/create#develop-without-a-marketplace).

#### Check why a repository plugin didn't load

If a plugin in your repository's `.claude/skills/` doesn't load, check where the session is running:

* **In a subdirectory**: when you start the session below the repository root, a plugin in the root's `.claude/skills/` doesn't load. Claude Code reads the `.claude/skills/` of the session's [primary working directory](/docs/en/permissions#working-directories) and, unlike for plain skills and commands, doesn't [search parent directories](/docs/en/skills#discovery-from-parent-and-nested-directories) for plugins. Launch from the repository root instead, or [move the session there with `/cd`](/docs/en/permissions#move-the-session-to-another-directory) on v2.1.246 or later
* **From the desktop app, in a worktree**: the plugin may load from the main checkout's `.claude/skills/` rather than the worktree's. See [Worktree sessions from the desktop app](/docs/en/worktrees#worktree-sessions-from-the-desktop-app)
* **In a folder you haven't trusted**: the plugin loads only after you accept the [workspace trust dialog](/docs/en/permissions#what-runs-before-you-trust-a-folder) for that folder
* **In an organization that manages Claude Code**: see [Skills-directory plugins blocked by managed settings](#skills-directory-plugins-blocked-by-managed-settings)
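
To rule out the subdirectory case, list the plugin folders that sit directly under the directory you launch from. This minimal sketch checks the layout only, not trust or managed settings, and the `list_skills_dir_plugins` helper is hypothetical.

```shell
# Hypothetical helper: print the plugin folders under <dir>/.claude/skills/.
# Like the lookup described above, it doesn't search parent directories.
list_skills_dir_plugins() {
  for manifest in "$1"/.claude/skills/*/.claude-plugin/plugin.json; do
    # Skip the unexpanded pattern when nothing matches.
    [ -f "$manifest" ] || continue
    dir=${manifest%/.claude-plugin/plugin.json}
    # Print the folder name, which can differ from the manifest's name.
    echo "${dir##*/}"
  done
}

list_skills_dir_plugins "$PWD"
```

If this prints nothing from your current directory but prints the folder from the repository root, the launch directory is the likely cause.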

### Skills-directory plugins blocked by managed settings

If a plugin folder in `~/.claude/skills/` or a project's `.claude/skills/` didn't load, your administrator may have blocked it through [managed settings](/docs/en/managed-settings). These folders come from you or your repository rather than from a marketplace, so Claude Code skips them when your administrator sets one of these restrictions:

* **Customization locked to plugins**: [`strictPluginOnlyCustomization`](/docs/en/settings-reference#strictpluginonlycustomization) set to `true` or to an array naming one or more kinds of customization to lock. Locking any one kind, such as `mcp`, skips the whole plugin, whichever components it has
* **Marketplace sources restricted**: a [`strictKnownMarketplaces`](/docs/en/settings-reference#strictknownmarketplaces) allowlist that lacks a `{ "source": "skills-dir" }` entry, or a [`blockedMarketplaces`](/docs/en/settings-reference#blockedmarketplaces) list that includes one

`/plugin` and `claude plugin list` show no plugin and no error for a skipped folder. Its `/<name>:<skill>` commands and agents are missing, as are its hooks and MCP servers.

Unless skills are among the locked kinds, a `SKILL.md` at the folder's root still loads as a plain skill. In that case `/<name>` keeps working, and the `/plugin` **Installed** tab lists that skill under **Skills**.

To confirm the block or work around it:

* **Confirm the cause**: run `/status` in a Claude Code session. If the `Setting sources` line lists `Enterprise managed settings`, ask your administrator whether one of these settings applies to you. If the line doesn't list it, see [Check why a repository plugin didn't load](#check-why-a-repository-plugin-didnt-load) for other causes
* **Load the whole plugin**: add it to a [marketplace](/docs/en/plugins/create-marketplace#create-a-marketplace) your organization allows and install it from there. To load it for one session instead, start `claude` from your shell with [`--plugin-dir`](/docs/en/plugins/cli-reference#flags-that-load-a-plugin-for-one-session) and the folder's path. That works unless your administrator has also turned off the flag
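
The rules in this section can be sketched as one decision, for a folder that has a `SKILL.md` at its root. This is a model, not Claude Code's own code. The helpers and their argument format are hypothetical, and the sketch assumes that `true` locks every kind and that the kind for skills is named `skills`.

```shell
# Hypothetical helper: succeed when word $2 is in the space-separated list $1.
has_word() {
  case " $1 " in *" $2 "*) return 0 ;; *) return 1 ;; esac
}

# Hypothetical model. Arguments:
#   locked: "true", the locked kinds, or "" when nothing is locked
#   allow:  the allowlisted source types, or "unset" when there's no allowlist
#   block:  the blocked source types, or ""
skills_dir_result() {
  locked=$1 allow=$2 block=$3
  # Assumption: "true" locks every kind, and the skills kind is named "skills".
  if [ "$locked" = true ] || has_word "$locked" skills; then
    echo "nothing loads"
  elif [ -n "$locked" ] || has_word "$block" skills-dir ||
    { [ "$allow" != unset ] && ! has_word "$allow" skills-dir; }; then
    echo "plain skill only"
  else
    echo "whole plugin"
  fi
}

skills_dir_result mcp unset ""      # prints "plain skill only"
skills_dir_result "" skills-dir ""  # prints "whole plugin"
```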

### Plugins synced from claude.ai

A plugin you turn on for your claude.ai account also loads in Claude Code, alongside the plugins you install from marketplaces. That includes plugins your organization turns on for its members. Each of these plugins loads as `<name>@synced`, with no marketplace and no [install record](#check-which-stage-a-plugin-reached).

In terminal sessions, a synced plugin's skills, agents, hooks, MCP servers, and LSP servers all load, with the same trust as a marketplace plugin you installed.

For the components Cowork loads, see the [component support table](https://claude.com/docs/plugins/platform-support#compare-component-support-by-app) on claude.com.

Synced plugins load in Cowork sessions, cloud sessions, and terminal sessions where you sign in with your claude.ai account:

* **[Cowork](https://claude.com/product/cowork)**: Claude Code downloads them into the session's own environment when the session starts
* **[Cloud sessions](/docs/en/claude-code-on-the-web)**: they download when you start a session or Claude starts a thread in your [project](/docs/en/claude-projects). For a self-hosted environment, see [what differs on Amazon Bedrock or Google Cloud's Agent Platform](/docs/en/self-hosted-environments-configuration#what-differs-from-sessions-on-the-anthropic-api)
* **Terminal sessions**: each time you start Claude Code, it syncs once in the background, downloading new and updated plugins and removing the ones that you or your organization turned off. Syncing in terminal sessions requires Claude Code v2.1.273 or later

#### Sync timing in cloud Cowork sessions

If you turn a plugin on or off for your claude.ai account during a Cowork session that runs in the cloud, keep working in that session. If nothing has changed after a few messages, start a new session.

#### Sync timing in terminal sessions

Because the terminal sync runs in the background, it can finish after your session has started. When it adds or removes a synced plugin in an interactive session, you may see `Plugins changed. Run /reload-plugins to activate.` in that session. Run `/reload-plugins` there to load the change, or leave it for the next time you start Claude Code.

If you turn a plugin on or off for your claude.ai account during a terminal session, Claude Code downloads or removes it at the next start.

#### Sign-in requirements for terminal sync

To sync plugins from claude.ai in your terminal, sign in with your claude.ai account.

If you signed in with `/login` and your claude.ai plugins are missing, check whether you're in one of these sessions, where they don't sync or load:

* A session where `ANTHROPIC_AUTH_TOKEN`, `CLAUDE_CODE_OAUTH_TOKEN`, or an `apiKeyHelper` script supplies the credential in place of that sign-in
* A session that doesn't [fetch feature flags from Anthropic](/docs/en/env-vars#features-that-need-feature-flag-fetching), such as one where you set `CLAUDE_CODE_DISABLE_NONESSENTIAL_TRAFFIC`. If you set only `DISABLE_TELEMETRY` or `DO_NOT_TRACK`, plugins can still sync on v2.1.341 or later. Plugins don't sync if you also point `ANTHROPIC_BASE_URL` at a host other than Anthropic's
* A session in [bare mode](/docs/en/headless#start-faster-with-bare-mode) or one you start with `--safe-mode`
* A session you start with a [`--setting-sources`](/docs/en/cli-reference#cli-flags) list that leaves out `user`
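
You can check the environment-variable cases in this list before you launch. This minimal sketch looks only at variables exported in your shell, so it misses `apiKeyHelper`, bare mode, and launch flags. It assumes any non-empty value counts as set, and the `sync_blockers` helper is hypothetical.

```shell
# Hypothetical helper: name the exported variables that can stop plugin sync.
# It prints variable names only, never their values.
# Assumption: any non-empty value counts as set.
sync_blockers() {
  for var in ANTHROPIC_AUTH_TOKEN CLAUDE_CODE_OAUTH_TOKEN \
    CLAUDE_CODE_DISABLE_NONESSENTIAL_TRAFFIC; do
    if [ -n "$(printenv "$var")" ]; then
      echo "$var is set"
    fi
  done
  # With a telemetry opt-out set, a non-Anthropic base URL also stops sync.
  if [ -n "$(printenv DISABLE_TELEMETRY)$(printenv DO_NOT_TRACK)" ] &&
    [ -n "$(printenv ANTHROPIC_BASE_URL)" ]; then
    echo "check the host in ANTHROPIC_BASE_URL"
  fi
}

sync_blockers
```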

If you signed in on an earlier version of Claude Code, that sign-in doesn't cover plugins until Claude Code renews it in the background. To get access sooner, run `/login` again. Plugin sync then starts the next time you start Claude Code.

#### Control which synced plugins load

You can turn synced plugins off one at a time, except a plugin your organization requires, or turn off every synced plugin:

* **One plugin**: `claude plugin disable <name>@synced` in your shell and the `/plugin` **Installed** tab in a session both save `"<name>@synced": false` in your user-level [`enabledPlugins`](/docs/en/settings-reference#enabledplugins). To keep the plugin out of a project's terminal sessions, set the same key in the project's committed `.claude/settings.json`
* **Every synced plugin, in a machine's terminal sessions**: set [`syncClaudeAiPlugins`](/docs/en/settings-reference#syncclaudeaiplugins) to `false` in your user settings. Your organization can also set it in [managed settings](/docs/en/managed-settings). Claude Code stops downloading, and at the next start it moves the plugins it already synced to `~/.claude/plugins/.trash/` and no longer loads them. If your organization turns off the **Plugins and skills** setting on claude.ai, plugins stop syncing too
* **A plugin your organization requires**: a plugin that your organization marks as required on claude.ai loads even if you disabled it earlier. `claude plugin disable` refuses it with `Plugin "<name>@synced" is required by your organization and can't be disabled here. Contact your admin to change it.`, and `claude plugin list` marks it `required by your org`
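
For a terminal session, these controls can be read as checks in order. This is a rough model, and the `synced_plugin_loads` helper is hypothetical. It covers a plugin whose manifest doesn't set `defaultEnabled: false`.

```shell
# Hypothetical model of whether a synced plugin loads in a terminal session.
# Arguments: syncClaudeAiPlugins, required by the org, and the enabledPlugins
# value ("false" or "unset").
synced_plugin_loads() {
  sync=$1 required=$2 setting=$3
  if [ "$sync" = false ]; then
    echo no   # Turns off every synced plugin
  elif [ "$required" = true ]; then
    echo yes  # Loads even if you disabled it earlier
  elif [ "$setting" = false ]; then
    echo no
  else
    echo yes
  fi
}

synced_plugin_loads true false false  # you disabled it: prints "no"
synced_plugin_loads true true false   # required by the org: prints "yes"
```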

To remove a plugin on claude.ai, see [Manage installed plugins](/docs/en/plugins/install#manage-installed-plugins).

In a cloud Cowork session started from a claude.ai chat, Claude Code ignores [`defaultEnabled: false`](/docs/en/plugins/manifest-reference#defaultenabled) when it loads a synced plugin. To keep the plugin off there, [turn it off for your account on claude.ai](https://claude.com/docs/plugins/overview#manage-installed-plugins), unless your organization requires it.

## Find where a plugin is enabled

You can set an `enabledPlugins` entry in any of six sources. The table lists them from lowest precedence to highest and shows who each one applies to. For the settings files themselves, see [Settings files and who they affect](/docs/en/settings#where-settings-live).

| Source | Where you set it | Reaches |
| :- | :- | :- |
| `--add-dir` | `.claude/settings.json` or `.claude/settings.local.json` in a directory you pass with `--add-dir` | This session only, and every other source overrides it. Can be [skipped until you save trust for the directory](#enabled-in-an-add-dir-directory-but-not-loaded) |
| `user` | `~/.claude/settings.json` | You, in every project |
| `project` | `.claude/settings.json` | Everyone who clones the repository |
| `local` | `.claude/settings.local.json` | You, in this repository only |
| `flag` | The `--settings` value you pass at launch | This session only |
| `managed` | [Managed settings](/docs/en/managed-settings) | Every user the policy covers. `true` force-enables and `false` blocks, and no other source overrides them |

These sources merge key by key. For each plugin id, the value that applies is the one from the highest-precedence source that mentions the id. A source that doesn't mention the id leaves the value from the lower-precedence source in effect.
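
One way to picture the merge is to walk the sources from lowest to highest and let each mention of the id replace the previous one. This is a minimal sketch of that rule, not Claude Code's own code. The `resolve_enabled` helper, its `<source> <id> <value>` input format, and the plugin ids are hypothetical.

```shell
# Hypothetical model: the highest-precedence source that mentions the id wins.
resolve_enabled() {
  id=$1 table=$2 result="unset"
  # Lowest precedence first, so a later match replaces an earlier one.
  for src in add-dir user project local flag managed; do
    value=$(printf '%s\n' "$table" |
      awk -v s="$src" -v i="$id" '$1 == s && $2 == i { print $3 }')
    # A source that doesn't mention the id leaves the result unchanged.
    if [ -n "$value" ]; then
      result="$value ($src)"
    fi
  done
  echo "$result"
}

# Hypothetical entries, one "<source> <id> <value>" per line.
entries='user formatter@acme false
project formatter@acme true
user linter@acme true'

resolve_enabled formatter@acme "$entries"  # prints "true (project)"
resolve_enabled linter@acme "$entries"     # prints "true (user)"
```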

### Disabled in user settings but still loads

If you set a plugin to `false` in `~/.claude/settings.json` and it still loads, a `true` in a higher-precedence source is overriding it. The plugin's row in `claude plugin list` and in `/plugin` shows `Disabled in ~/.claude/settings.json but still loads — project settings enable it, which overrides your user setting`. The message names the source that overrode you: `project`, `project, gitignored` for `.claude/settings.local.json`, `cli flag`, or `managed`.

To opt out of a project-enabled plugin on your machine, set the id to `false` in `.claude/settings.local.json`, which has higher precedence than the project file.
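
This minimal sketch writes that opt-out for a project that has no `.claude/settings.local.json` yet. The `opt_out` helper is hypothetical, and it refuses to overwrite an existing file.

```shell
# Hypothetical helper: create settings.local.json with one id set to false.
opt_out() {
  file="$1/.claude/settings.local.json"
  # Never replace settings that are already there.
  if [ -e "$file" ]; then
    echo "$file exists, so add the entry by hand" >&2
    return 1
  fi
  mkdir -p "$1/.claude"
  printf '{\n  "enabledPlugins": {\n    "%s": false\n  }\n}\n' "$2" > "$file"
}
```

Run it as `opt_out . <name>@<marketplace>` from the project root. The `flag` and `managed` sources still override this file.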

### Enabled in an `--add-dir` directory but not loaded

Until you save trust for the added directory, Claude Code skips its [`extraKnownMarketplaces`](/docs/en/permissions#what-runs-before-you-trust-a-folder) entries. In an interactive terminal session, it also skips `enabledPlugins` entries set to `true`. Answering the prompt that `--add-dir` shows doesn't save that trust. To save it, start a session in the directory and accept the [workspace trust dialog](/docs/en/permissions#project-allow-rules-and-workspace-trust). If no dialog appears, [set the trust key yourself](/docs/en/permissions#what-runs-before-you-trust-a-folder). The trust check requires Claude Code v2.1.319 or later.

> [!NOTE]
>
> A directory inside a [pull request worktree](/docs/en/worktrees#branch-from-a-pull-request) can be skipped even after you trust it, so pass your main checkout's copy to `--add-dir` instead.

Claude Code reads an `enabledPlugins` entry of `true` in one of the added directory's files only when the setting sources that file needs are on:

* **`.claude/settings.json`**: `project`
* **`.claude/settings.local.json`**: `project` and `local`

Check which setting sources the session loads. You set them with [`--setting-sources`](/docs/en/cli-reference#cli-flags). In the CLI, `user`, `project`, and `local` are all on by default.

For example, if you run `claude --setting-sources user --add-dir ./shared` in your shell, Claude Code reads neither file in `./shared`. Pass the list that matches the file holding the `true`:

* **`settings.json`**: `--setting-sources user,project`
* **`settings.local.json`**: `--setting-sources user,project,local`
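
The mapping from a `--setting-sources` list to the files read can be sketched as follows. The `add_dir_files` helper is hypothetical, and it assumes you already saved trust for the directory.

```shell
# Hypothetical model: print the added directory's files whose "true" entries
# are read for a comma-separated --setting-sources list.
# Assumption: trust for the directory is already saved.
add_dir_files() {
  # Both files need "project", so stop when it's missing.
  case ",$1," in *,project,*) ;; *) return 0 ;; esac
  echo .claude/settings.json
  # The local file also needs "local".
  case ",$1," in *,local,*) echo .claude/settings.local.json ;; esac
}

add_dir_files user,local    # prints nothing
add_dir_files user,project  # prints ".claude/settings.json"
```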

### Enabled in project settings but not installed

By default, a plugin enabled only in your project's `.claude/settings.json` doesn't load at session start until you install it on your machine. If the marketplace is already on your machine when the session starts, the `/plugin` **Errors** tab shows a line ending in [`isn't installed here`](/docs/en/plugins/troubleshooting#plugin-is-enabled-in-project-settings-but-isnt-installed-here).

> [!NOTE]
>
> If the marketplace isn't on your machine yet, [add it](/docs/en/plugins/install#add-a-marketplace) before you install. Find its source in the `extraKnownMarketplaces` setting of `.claude/settings.json`, or ask the project's maintainer.

To install, run this in a shell from the project, using the plugin's key in `enabledPlugins`:

```shell
claude plugin install <name>@<marketplace> --scope project
```

To load the plugin, run `/reload-plugins` in your session or start a new session. Repeat the install in each of your clones, or use `--scope user` to cover all your projects.

A plugin can load without an install when it's:

* **In a [seed directory](/docs/en/plugins/org#seed-containers-and-ci)**: you have nothing to run
* **Listed by a [relative path](/docs/en/plugins/marketplace-reference#plugin-sources) in a marketplace you added from a local path**: you have nothing to run, because the plugin loads at session start
* **Listed by a relative path, such as `./plugins/formatter`, in the `marketplace.json` of a git marketplace you've added**: run `/reload-plugins` to load it for the current session only. To load it for one [non-interactive `-p` run](/docs/en/headless), set [`CLAUDE_CODE_SYNC_PLUGIN_INSTALL=1`](/docs/en/env-vars)

Claude Code fetches a plugin with an external source only when one of these sources sets the plugin to `true`:

* Your user settings
* A `.claude/settings.local.json` that git doesn't track
* The `--settings` flag
* Managed settings
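
If you rely on `.claude/settings.local.json`, you can ask git whether it tracks the file. This minimal sketch assumes that "tracked" means listed in git's index, and the `local_settings_state` helper is hypothetical.

```shell
# Hypothetical helper: report whether git tracks the project's local settings.
# Assumption: "tracked" means the file is in git's index.
local_settings_state() {
  # --error-unmatch makes git fail when the path isn't in the index.
  if git -C "$1" ls-files --error-unmatch .claude/settings.local.json \
    >/dev/null 2>&1; then
    echo tracked
  else
    echo "not tracked"
  fi
}

local_settings_state .
```

A result of `tracked` means a `true` in that file doesn't trigger the fetch. The helper also prints `not tracked` when the file doesn't exist.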

## Find plugins on disk

Claude Code keeps plugin files and state records under a plugins root, which is `~/.claude/plugins` unless you set [`CLAUDE_CODE_PLUGIN_CACHE_DIR`](/docs/en/env-vars). Every path in the table except `synced/` and `.trash/` is relative to that root. Those two stay under `~/.claude/plugins`.

| Path | What it holds |
| :- | :- |
| `cache/<marketplace>/<plugin>/<version>/` | One directory per installed version of a marketplace plugin. `<plugin>` is the marketplace entry name and `<version>` is the [resolved version](#versions-and-updates). `${CLAUDE_PLUGIN_ROOT}` points at this directory, so its path changes with every version |
| `data/<plugin-id>/` | The plugin's persistent directory, [named from its plugin ID](/docs/en/plugins/components#path-variables-and-persistent-data), created on first use, and kept across updates. `${CLAUDE_PLUGIN_DATA}` points at this directory. By default, Claude Code deletes it when you uninstall the plugin's only remaining installation. For `--keep-data` and the other cases where it's kept, see [plugin uninstall](/docs/en/plugins/cli-reference#plugin-uninstall) |
| `marketplaces/<name>/` | The clone or download of a marketplace added from GitHub, another Git host, or a URL. A marketplace added from a local `file` or `directory` source has no copy here, and its `installLocation` in `known_marketplaces.json` is the path you gave |
| `mcpb/` | The files Claude Code extracts from the [MCP bundles](/docs/en/plugins/components#include-a-packaged-mcpb-server) that plugins declare. Requires Claude Code v2.1.324 or later |
| `synced/` | The plugins Claude Code [synced from your claude.ai account](#synced-plugins) |
| `.trash/` | Plugins that the claude.ai sync removed, such as after you turn one off on claude.ai or stop syncing |
| `installed_plugins.json` and `known_marketplaces.json` | The records of what Claude Code has installed and which marketplaces it has fetched, described under [Check which stage a plugin reached](#check-which-stage-a-plugin-reached). A [marketplace hosted on claude.ai](/docs/en/plugins/install#add-from-claude-ai) is recorded in `known_marketplaces_claudeai.json` instead |
| `flagged-plugins.json` | Plugins Claude Code flagged as removed because their marketplace delisted them; see [Host a marketplace](/docs/en/plugins/host-marketplace) |
| `installed_plugins.set-aside.<date>.<hash>.json` and `installed_plugins.unreadable.<date>.<hash>.kept` | Dated copies that Claude Code saves before it drops install records no version of Claude Code can use, or before it rebuilds an unreadable `installed_plugins.json`. See [the recovery notes](/docs/en/plugins/troubleshooting#installed-plugins-json-could-not-be-read-and-was-rebuilt). They age out on the [`cleanupPeriodDays`](/docs/en/settings-reference#cleanupperioddays) schedule |
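
To turn a path from the table into a full path, apply the root rule and its two exceptions. This is a minimal sketch; the `plugin_path` helper and the `acme`, `formatter`, and `1.0.0` names are hypothetical.

```shell
# Hypothetical helper: expand a path from the table to an absolute path.
plugin_path() {
  case $1 in
    # These two always stay under ~/.claude/plugins.
    synced|synced/*|.trash|.trash/*) root="$HOME/.claude/plugins" ;;
    # Everything else follows CLAUDE_CODE_PLUGIN_CACHE_DIR when it's set.
    *) root="${CLAUDE_CODE_PLUGIN_CACHE_DIR:-$HOME/.claude/plugins}" ;;
  esac
  echo "$root/$1"
}

# Hypothetical marketplace, entry name, and version.
plugin_path cache/acme/formatter/1.0.0
plugin_path synced
```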

### In-place and copied plugins

Claude Code loads some plugins in place from where you keep them and copies the rest into the cache, according to their origin:

* **`--plugin-dir` and skills-directory plugins**: on your machine, the directory loads in place. A `--plugin-url` archive or a `--plugin-dir` `.zip` is extracted into a session temp directory first
* **Relative-path plugins in a marketplace you added from a local path**: the plugin loads in place from its path inside the marketplace folder. Your edits to the source directory take effect at the next session start or `/reload-plugins`, without a version bump. The plugin's hook processes and MCP and LSP servers receive a `CLAUDE_PLUGIN_ROOT` that points at the source directory
* **`command`-source plugins in [link mode](/docs/en/plugins/marketplace-reference#command-plugin-source)**: the directory that the command printed loads in place, through links in the cache entry
* **Every other marketplace plugin**: Claude Code copies the plugin into `cache/<marketplace>/<plugin>/<version>/` at install and loads that copy. Files outside the plugin directory aren't copied, so when a script inside a copied plugin reads a path above the plugin root, such as `../shared`, it doesn't find them
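
This small demonstration shows why `../shared` resolves for an in-place plugin but not for a copied one. It uses `cp -R` in a temp directory as a stand-in for the install, and every directory and file name in it is hypothetical.

```shell
# Hypothetical layout: a plugin and a sibling folder in one marketplace.
work=$(mktemp -d)
mkdir -p "$work/acme/formatter" "$work/acme/shared" "$work/cache/acme/formatter"
echo "helper" > "$work/acme/shared/lib.sh"

# Stand-in for the install: only the plugin's own directory is copied.
cp -R "$work/acme/formatter" "$work/cache/acme/formatter/1.0.0"

# Hypothetical helper: look for ../shared/lib.sh from a plugin root.
finds_shared() {
  if [ -f "$1/../shared/lib.sh" ]; then echo found; else echo missing; fi
}

finds_shared "$work/acme/formatter"              # prints "found"
finds_shared "$work/cache/acme/formatter/1.0.0"  # prints "missing"
```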

### Paths that escape the plugin directory

Whether a plugin loads in place or from a cached copy, Claude Code doesn't let it declare components outside its own directory. It rejects a component path that resolves outside the plugin root, whether the path is declared in `plugin.json` or in a marketplace entry:

* **A path that points outside the plugin as written**, such as `../shared-utils`
* **A symlink that leads outside the plugin**, other than [links between plugins within one marketplace](/docs/en/plugins/host-marketplace#share-files-within-a-marketplace-with-symlinks)
* **On macOS and Linux, a path that contains a backslash anywhere in it**, even when the path stays inside the plugin. Components declared with backslash paths therefore load on Windows only, so write component paths with forward slashes, such as `./commands/deploy.md`

A rejected path appears as a [`path escapes plugin directory`](/docs/en/errors#path-escapes-plugin-directory) error, and the plugin loads without that component.
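
You can approximate these checks before you publish. This minimal sketch applies the macOS and Linux rules, assumes `realpath` is available and the component exists, and leaves out the exception for links within one marketplace. The `check_component` helper is hypothetical.

```shell
# Hypothetical check of a component path ($2) against a plugin root ($1).
# Assumption: realpath is installed and the component exists on disk.
check_component() {
  # A backslash anywhere in the path is rejected on macOS and Linux.
  case $2 in *\\*) echo "rejected: backslash"; return 0 ;; esac
  # realpath resolves both ".." segments and symlinks.
  root=$(realpath "$1") || return 1
  target=$(realpath "$1/$2") || return 1
  case $target in
    "$root"|"$root"/*) echo ok ;;
    *) echo "rejected: outside the plugin" ;;
  esac
}
```

For example, run `check_component . ./commands/deploy.md` from the plugin root. Comparing resolved paths catches a symlink that looks local as written.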

### Cleanup of previous versions

When you update or uninstall a plugin, Claude Code writes an `.orphaned_at` marker into the previous version directory. A background cleanup removes that directory once the marker is at least 14 days old, and skips a version that it sees a session on the same machine still using.

The cleanup runs only while `installed_plugins.json` records at least one install. After you uninstall your last plugin, orphaned directories stay until you install another.
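
To see which directories are old enough for cleanup, list the markers by age. This read-only sketch assumes the marker file's modification time reflects its age, and it can't tell whether a session still uses a version. The `old_orphans` helper is hypothetical.

```shell
# Hypothetical helper: print version directories with a marker 14+ days old.
# Assumption: the marker's modification time reflects its age.
old_orphans() {
  # -mtime +13 matches files last modified at least 14 full days ago.
  find "$1/cache" -name .orphaned_at -mtime +13 -exec dirname {} \;
}
```

Run it as `old_orphans ~/.claude/plugins`, or pass your `CLAUDE_CODE_PLUGIN_CACHE_DIR` if you set one.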

### Node.js package dependencies

When Claude Code copies a plugin into the cache, it also installs the plugin's Node.js package dependencies there, so the plugin's hooks and MCP servers can load them.

This section covers the npm and Bun packages a plugin declares in its own `package.json`. For plugins that depend on other plugins, see [plugin dependency versions](/docs/en/plugins/dependencies).

#### When the dependency install runs

Claude Code installs the dependencies into the copied version directory each time it creates one:

* When you install a plugin
* When Claude Code updates a plugin to a new version
* At session start when an enabled plugin isn't cached yet, such as on a new machine

For a relative-path plugin [loaded in place](#in-place-and-copied-plugins) from a marketplace you added from a local path, Claude Code doesn't install the dependencies into the source directory. Install them there yourself, or from a hook into [`${CLAUDE_PLUGIN_DATA}`](/docs/en/plugins/components#path-variables-and-persistent-data).

The install runs only when the plugin's root directory contains both a `package.json` and a supported lockfile.

The lockfile decides which package manager Claude Code runs:

| Lockfile | Package manager |
| :- | :- |
| `bun.lock` | Bun |
| `npm-shrinkwrap.json` or `package-lock.json` | npm |

If a plugin contains more than one of these lockfiles, Claude Code uses the first match, checking in order: `bun.lock`, `npm-shrinkwrap.json`, `package-lock.json`.

Claude Code skips the install in these lockfile cases:

* **`bun.lockb`**: Bun's binary lockfile can't be checked. Ship a text `bun.lock` or an npm lockfile instead
* **`yarn.lock` or `pnpm-lock.yaml`**: replace it with an npm lockfile
* **A lockfile in a format Claude Code doesn't read**: an npm lockfile needs a `lockfileVersion` of `2` or `3`, which npm 7 or later writes, and a `bun.lock` needs a `lockfileVersion` no higher than `2`

Include an npm lockfile to reach the most users. Claude Code runs the matched lockfile's package manager from the user's `PATH`, and it doesn't fall back to another lockfile if that package manager is missing.

For a plugin distributed through an npm source, use `npm-shrinkwrap.json`, because npm excludes `package-lock.json` from published packages.
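
The selection order can be sketched as a first-match loop. This is a model rather than Claude Code's own code: the `pick_package_manager` helper is hypothetical, and it leaves out the `lockfileVersion` check.

```shell
# Hypothetical model: print the package manager for a plugin root, or "skip".
# It doesn't check lockfileVersion.
pick_package_manager() {
  # No package.json means no install.
  if [ ! -f "$1/package.json" ]; then
    echo skip
    return 0
  fi
  # The first supported lockfile in this order wins.
  for lock in bun.lock npm-shrinkwrap.json package-lock.json; do
    if [ -f "$1/$lock" ]; then
      case $lock in
        bun.lock) echo "bun ($lock)" ;;
        *) echo "npm ($lock)" ;;
      esac
      return 0
    fi
  done
  # No lockfile, or only an unsupported one such as yarn.lock.
  echo skip
}

pick_package_manager .
```

Because `bun.lock` comes first, a plugin that ships both lockfiles needs Bun on the user's `PATH`.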

#### Limits on the dependency install

Claude Code constrains this dependency install so that no code from the plugin or its packages executes during it, and bounds how long it can run:

* **Registry packages only**: every dependency must be a registry package pinned in the lockfile to an exact version. A plugin with a git, GitHub, folder, workspace, or linked dependency gets no install
* **`https` downloads**: a download link in the lockfile must use `https`, unless it points at the installing user's own default npm registry
* **A separate install folder**: the package manager runs in a folder of its own that holds only a copy of the checked dependency list, so npm and Bun don't read the plugin's `.npmrc`, `.env`, or `bunfig.toml`. When the install succeeds, Claude Code moves the resulting `node_modules` into the plugin
* **Frozen resolution**: the install uses exactly the versions the lockfile pins, and Claude Code skips it when `package.json` and the lockfile don't list the same dependencies
* **No lifecycle scripts**: `--ignore-scripts` keeps `preinstall`, `install`, and `postinstall` scripts from running, so dependencies that build native modules in those scripts download but don't compile during this install
* **No overrides or patches**: a plugin whose `package.json` sets npm `overrides` gets no install from an npm lockfile, and a plugin that sets Bun `patchedDependencies` gets no install from `bun.lock`
* **60-second timeout**: Claude Code stops an install that runs longer and treats it as failed
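
Plugin authors can approximate three of these limits locally: the separate folder, frozen resolution, and no lifecycle scripts. This sketch swaps in `npm ci` as a stand-in, which is an assumption rather than the command Claude Code is documented to run. The `try_install` helper is hypothetical and expects a `package-lock.json`.

```shell
# Hypothetical dry run for a plugin root that has a package-lock.json.
# Assumption: npm ci is a close enough stand-in for the automatic install.
try_install() {
  scratch=$(mktemp -d)
  # Copy only these two files, so the plugin's .npmrc and .env stay behind.
  cp "$1/package.json" "$1/package-lock.json" "$scratch/" || return 1
  # npm ci installs the locked versions and fails if the two files disagree.
  (cd "$scratch" && npm ci --ignore-scripts)
}
```

Run `time try_install .` from the plugin root to compare the duration with the 60-second limit. A pass doesn't cover the registry, `https`, or overrides checks.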

Claude Code fetches an npm-source plugin before this dependency install, and none of the package's own install scripts run during the fetch. See [npm plugin source](/docs/en/plugins/marketplace-reference#npm-plugin-source).

You can't turn the automatic install off. No setting or environment variable disables it.

In restricted networks, see the [network access requirements](/docs/en/network-config#network-access-requirements) for the hosts to allow.

#### When the dependency install fails or is skipped

If the install fails or is skipped, the plugin still loads, but the parts of it that need the missing packages may not work.

`/plugin` and `claude plugin list` show a note on an enabled plugin when its cached copy has a lockfile and a `package.json` that lists runtime dependencies, but has no `node_modules` directory. The note says whether the install didn't finish or can't run for this plugin. See [the troubleshooting entry](/docs/en/plugins/troubleshooting#the-packages-it-lists-are-not-installed) for what to do in each case.
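
The condition behind that note can be sketched as a check on the cached directory. The function `packages_missing` is hypothetical. It reads runtime dependencies from the `dependencies` field and checks the lockfile names listed in the code, which include the Yarn, pnpm, and `bun.lockb` lockfiles because the note also appears when one of those keeps the install from running.

```python
import json
from pathlib import Path

# Lockfiles the install uses, then lockfiles for which it is skipped.
LOCKFILES = (
    "package-lock.json",
    "npm-shrinkwrap.json",
    "bun.lock",
    "bun.lockb",
    "yarn.lock",
    "pnpm-lock.yaml",
)


def packages_missing(plugin_dir: Path) -> bool:
    """Hypothetical helper: True when declared packages aren't on disk."""
    package_json = plugin_dir / "package.json"
    if not package_json.is_file():
        return False
    has_lockfile = any((plugin_dir / name).is_file() for name in LOCKFILES)
    # Read runtime dependencies from the "dependencies" field.
    data = json.loads(package_json.read_text(encoding="utf-8"))
    has_runtime_deps = bool(data.get("dependencies"))
    has_modules = (plugin_dir / "node_modules").is_dir()
    return has_lockfile and has_runtime_deps and not has_modules
```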

When the automatic install can't provide a dependency, install it from a hook into the [persistent data directory](/docs/en/plugins/components#path-variables-and-persistent-data). Use this approach for packages that need their lifecycle scripts to build, Python dependencies, plugins locked with Yarn or pnpm, and dependencies that aren't registry packages, such as git dependencies.
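
A minimal sketch of a script that a hook could run for Python dependencies follows. It assumes the hook passes two paths as arguments: the plugin's requirements file and its persistent data directory. The names `ensure_python_deps`, `python-packages`, and `requirements.sha256` are hypothetical, and `pip` must be available to the interpreter that runs the script.

```python
import hashlib
import subprocess
import sys
from pathlib import Path


def ensure_python_deps(requirements: Path, data_dir: Path, run=subprocess.run) -> bool:
    """Hypothetical helper: install only when the requirements file changed."""
    digest = hashlib.sha256(requirements.read_bytes()).hexdigest()
    stamp = data_dir / "requirements.sha256"  # hypothetical file name
    if stamp.is_file() and stamp.read_text(encoding="utf-8") == digest:
        return False  # Same requirements as the last successful install.

    target = data_dir / "python-packages"  # hypothetical directory name
    target.mkdir(parents=True, exist_ok=True)
    run(
        [sys.executable, "-m", "pip", "install", "--upgrade",
         "--target", str(target), "-r", str(requirements)],
        check=True,
    )
    # Written only after pip succeeds, so a failed install retries next time.
    stamp.write_text(digest, encoding="utf-8")
    return True


if __name__ == "__main__" and len(sys.argv) == 3:
    # Assumption: the hook passes <requirements file> <data directory>.
    ensure_python_deps(Path(sys.argv[1]), Path(sys.argv[2]))
```

The stamp file keeps repeated hook runs cheap: `pip` runs again only when a plugin update changes the requirements file.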

## Versions and updates

If a plugin's author pushed new commits and `claude plugin update` prints `<name> is already at the latest version (<version>).`, the version Claude Code computes for the plugin is unchanged, so the plugin's files on disk don't change.

Claude Code computes a version for every plugin it installs, and that version is how it detects an update. `claude plugin update` and background auto-update compute the version again and don't replace the cached copy when it matches what `installed_plugins.json` records. An update that you start can still [retry an unfinished dependency install](/docs/en/plugins/troubleshooting#the-packages-it-lists-are-not-installed) in that copy.

The version also names the plugin's cache directory.

One reason the computed version stays the same across commits is a manifest that pins `"version"`. See [How Claude Code computes the version](#how-claude-code-computes-the-version) for the resolution order.

If you added a marketplace from a local path, a plugin [loaded in place](#in-place-and-copied-plugins) from it loads its current source files at every session start, whatever its version string says. For a plugin from a [marketplace hosted on claude.ai](/docs/en/plugins/install#add-from-claude-ai), Claude Code uses the version that claude.ai records for the plugin and doesn't read the manifest's `version`.

### How Claude Code computes the version

For a marketplace you added by source, Claude Code picks the rule by the `source` type of the plugin's marketplace entry. The [marketplace reference](/docs/en/plugins/marketplace-reference#plugin-sources) lists the source types. For every source type in that list except `command`, the version resolves in this order:

1. The `version` field in the plugin's manifest comes first
2. Then the `version` field in the plugin's marketplace entry
3. When neither is set, the version comes from the source type:

| Source type | Version when no `version` field is set |
| :- | :- |
| `github`, `url`, or `git-subdir` | The commit SHA of the source, shortened to 12 characters. A `git-subdir` version also carries a hash of the subdirectory path |
| `archive` | The SHA-256 digest, shortened to 12 characters: the `sha256` pin in the marketplace entry, or the digest of the downloaded file when there is no pin |
| Relative path inside a Git-hosted marketplace | The commit SHA of the installed directory |
| Local directory, when neither the plugin directory nor its marketplace is a git repository | `unknown` |
| `npm` | `unknown` |

Claude Code doesn't take the version from a repository that encloses the install path, such as a git-managed `~/.claude`.

For a `command` source, Claude Code always derives the version from what the command produced: a 12-character hash on its own, or `<manifest version>-<hash>` when the manifest sets one. The marketplace entry's `version` is ignored for command sources. For what the hash covers, see [Copy mode and link mode](/docs/en/plugins/marketplace-reference#copy-mode-and-link-mode).
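
These rules can be sketched as one function. It is a model of the order on this page, not Claude Code's implementation. The function `compute_version`, its parameters, and the label `local` (a local directory outside any git repository) are hypothetical. The sketch leaves out `git-subdir` and relative-path sources because this page doesn't give their exact format.

```python
import hashlib


def compute_version(source_type, manifest_version=None, entry_version=None, *,
                    commit_sha="", sha256_pin="", archive_bytes=b"", output_hash=""):
    """Hypothetical model of the version resolution order."""
    if source_type == "command":
        # The marketplace entry's version is ignored for command sources.
        short_hash = output_hash[:12]
        return f"{manifest_version}-{short_hash}" if manifest_version else short_hash

    if manifest_version:  # 1. The manifest comes first.
        return manifest_version
    if entry_version:  # 2. Then the marketplace entry.
        return entry_version

    # 3. Otherwise the source type decides.
    if source_type in ("github", "url"):
        return commit_sha[:12]
    if source_type == "archive":
        # The pin wins. Without one, hash the downloaded file.
        digest = sha256_pin or hashlib.sha256(archive_bytes).hexdigest()
        return digest[:12]
    if source_type in ("npm", "local"):  # "local" is a hypothetical label
        return "unknown"
    raise NotImplementedError(f"not modeled here: {source_type}")


print(compute_version("github", "1.0.0", "2.0.0"))  # 1.0.0
print(compute_version("npm"))  # unknown
print(compute_version("command", "1.0.0", output_hash="0123456789abcdef"))
# 1.0.0-0123456789ab
```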

Because the manifest comes first, a manifest that pins `"version": "1.0.0"` keeps every user on the cached copy until its author changes the string, however many commits they push. To let users track commits instead, leave `version` out of both the manifest and the entry. [Host a marketplace](/docs/en/plugins/host-marketplace) covers which choice fits which release setup.
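
A minimal sketch of the difference, assuming a `github` source: the update check compares the newly computed version with the recorded one, so a pinned manifest hides the new commit. The two functions and the commit SHAs are hypothetical.

```python
def version_for(manifest: dict, entry: dict, commit_sha: str) -> str:
    """Hypothetical helper: manifest, then entry, then the 12-character SHA."""
    return manifest.get("version") or entry.get("version") or commit_sha[:12]


def replaces_cached_copy(manifest: dict, entry: dict, old_sha: str, new_sha: str) -> bool:
    """Hypothetical helper: True when a new commit changes the version."""
    recorded = version_for(manifest, entry, old_sha)  # saved at install time
    computed = version_for(manifest, entry, new_sha)  # computed at update time
    return computed != recorded


OLD_SHA, NEW_SHA = "a" * 40, "b" * 40  # placeholder commit SHAs
pinned = {"name": "hello-plugin", "version": "1.0.0"}
tracking = {"name": "hello-plugin"}

print(replaces_cached_copy(pinned, {}, OLD_SHA, NEW_SHA))  # False
print(replaces_cached_copy(tracking, {}, OLD_SHA, NEW_SHA))  # True
# A version left in the marketplace entry pins the plugin as well.
print(replaces_cached_copy(tracking, {"version": "1.0.0"}, OLD_SHA, NEW_SHA))  # False
```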

### When Claude Code refreshes a marketplace before an install

When you install a plugin, Claude Code looks it up in its local copy of the marketplace catalog. You can run `/plugin install` in a session or `claude plugin install` in your shell, and name the plugin with or without its marketplace. The table shows which of those combinations refresh the local copy.

| Plugin name | Command | What Claude Code refreshes |
| :- | :- | :- |
| `name@marketplace` | `/plugin install` or `claude plugin install` | The named marketplace, before the lookup |
| `name` alone | `/plugin install` | Only marketplaces that have auto-update on, and only after the lookup misses |
| `name` alone | `claude plugin install` | Nothing. It reads the cached catalogs without refreshing |

The refresh before a `name@marketplace` install doesn't depend on the marketplace's auto-update setting or on `DISABLE_AUTOUPDATER`.

When the refresh fails, the install proceeds from the cached catalog and `claude plugin install` reports `marketplace not refreshed`.

Claude Code skips the refresh before a `name@marketplace` install when:

* The marketplace was added from a local `file` or `directory` source, or is defined inline in settings with a [`settings` source](/docs/en/settings-reference#extraknownmarketplaces)
* A [seed directory](/docs/en/env-vars) supplies the marketplace
* Claude Code refreshed the marketplace within the last 30 seconds
* You set `CLAUDE_CODE_DISABLE_NONESSENTIAL_TRAFFIC`
* [Managed settings](/docs/en/plugins/org#restrict-what-users-can-install) block the marketplace, in which case Claude Code also refuses the install
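
The table and the skip conditions combine into one decision, sketched below. The `Marketplace` class, its fields, and the function `refreshes` are hypothetical. The sketch applies the skip conditions only to `name@marketplace` installs, as this page states them, and counts any non-empty value of the environment variable as set.

```python
from dataclasses import dataclass


@dataclass
class Marketplace:
    """Hypothetical record of the facts the decision depends on."""
    source: str
    auto_update: bool = False
    seeded: bool = False
    blocked: bool = False
    seconds_since_refresh: float = float("inf")


def refreshes(plugin: str, command: str, market: Marketplace, env: dict,
              lookup_missed: bool = False) -> bool:
    """Hypothetical helper: True when the install refreshes this marketplace."""
    if "@" in plugin:
        # name@marketplace: refresh first, regardless of auto-update.
        skipped = (
            market.source in ("file", "directory", "settings")
            or market.seeded
            or market.seconds_since_refresh < 30
            # Any non-empty value counts as set.
            or bool(env.get("CLAUDE_CODE_DISABLE_NONESSENTIAL_TRAFFIC"))
            or market.blocked
        )
        return not skipped
    if command == "/plugin install":
        # Bare name in a session: auto-update marketplaces, after a miss.
        return market.auto_update and lookup_missed
    return False  # Bare name in the shell: cached catalogs only.


market = Marketplace(source="github", auto_update=True)
print(refreshes("hello@example-marketplace", "claude plugin install", market, {}))  # True
print(refreshes("hello", "claude plugin install", market, {}, lookup_missed=True))  # False
```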

### When auto-update runs

In an interactive session, after you send your first message, Claude Code waits a random delay of up to ten minutes. It then refreshes every marketplace with auto-update on and updates the plugins installed from them on disk.

To load the new versions in a running session, run [`/reload-plugins`](/docs/en/plugins/cli-reference#reload-plugins). Otherwise, they load no later than the next time you start Claude Code.

#### Which marketplaces and plugins auto-update

To decide whether a marketplace auto-updates, Claude Code uses the first of these that applies:

1. **`autoUpdate` on its `extraKnownMarketplaces` entry** in a settings file
2. **`autoUpdate` on its `known_marketplaces.json` entry**, which the auto-update toggle under `/plugin` **Marketplaces** writes. When your user, project, or local settings also declare the marketplace under `extraKnownMarketplaces`, the toggle writes `autoUpdate` there as well
3. **The default**: on for Anthropic's official marketplaces such as `claude-plugins-official`, off for `knowledge-work-plugins` and `first-party-plugins`, on for [marketplaces added from claude.ai](/docs/en/plugins/install#add-from-claude-ai), and off for most other marketplaces

If you set the [environment variable](/docs/en/env-vars) `DISABLE_UPDATES=1`, `DISABLE_AUTOUPDATER=1`, or `CLAUDE_CODE_DISABLE_NONESSENTIAL_TRAFFIC=1`, auto-update is off for every marketplace and the auto-update toggle is hidden, unless you also set `FORCE_AUTOUPDATE_PLUGINS=1`.
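
The environment variables and the three-step order can be sketched together. The function `auto_updates` is hypothetical. It takes the marketplace's default as a parameter. `1`, `true`, `yes`, or `on` in any casing switches a variable on, except `CLAUDE_CODE_DISABLE_NONESSENTIAL_TRAFFIC`, which any non-empty value switches on.

```python
ON_VALUES = ("1", "true", "yes", "on")
OFF_SWITCHES = (
    "DISABLE_UPDATES",
    "DISABLE_AUTOUPDATER",
)


def is_on(env: dict, name: str) -> bool:
    return env.get(name, "").lower() in ON_VALUES


def auto_updates(settings_entry: dict, known_entry: dict, default: bool, env: dict) -> bool:
    """Hypothetical model of the auto-update decision for one marketplace."""
    # CLAUDE_CODE_DISABLE_NONESSENTIAL_TRAFFIC counts at any non-empty value.
    switched_off = any(is_on(env, name) for name in OFF_SWITCHES) or bool(
        env.get("CLAUDE_CODE_DISABLE_NONESSENTIAL_TRAFFIC")
    )
    if switched_off and not is_on(env, "FORCE_AUTOUPDATE_PLUGINS"):
        return False

    # extraKnownMarketplaces first, then known_marketplaces.json.
    for entry in (settings_entry, known_entry):
        if "autoUpdate" in entry:
            return entry["autoUpdate"]
    return default


print(auto_updates({"autoUpdate": False}, {"autoUpdate": True}, True, {}))  # False
print(auto_updates({}, {}, True, {"DISABLE_AUTOUPDATER": "1"}))  # False
```

In this reading, `FORCE_AUTOUPDATE_PLUGINS=1` only cancels the off switches. The per-marketplace order still decides the result.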

Auto-update also skips a plugin whose marketplace entry declares a `headersHelper` command. See [when the `/plugin` **Errors** tab lists such a plugin](/docs/en/plugins/host-marketplace#installs-and-updates-that-refuse-the-command-instead-of-asking).

> [!NOTE]
>
> If a plugin you installed from a marketplace stays at an old version in the desktop app, see [A plugin doesn't update in the desktop app](/docs/en/plugins/troubleshooting#a-plugin-doesnt-update-in-the-desktop-app).

#### Updates during a running session

When a copied plugin updates mid-session, hook commands, monitors, MCP servers, and LSP servers keep using the previous version's path. Run `/reload-plugins` to switch hooks, MCP servers, and LSP servers to the new path. Monitors require a session restart.
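
A small sketch shows which version each component uses after each action. The function `active_version` and the component and action labels are hypothetical.

```python
# Components that /reload-plugins switches to the new path (hypothetical labels).
SWITCH_ON_RELOAD = {"hook", "mcp-server", "lsp-server"}


def active_version(component: str, action: str) -> str:
    """Hypothetical helper: which version's path a component uses after an update."""
    if action == "restart":
        return "new"  # Every component, monitors included.
    if action == "reload" and component in SWITCH_ON_RELOAD:
        return "new"
    return "previous"


print(active_version("hook", "reload"))  # new
print(active_version("monitor", "reload"))  # previous
```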

### When a command source re-runs

Plugins with a `command` source don't wait for the [auto-update pass](#when-auto-update-runs). The directory the command prints reflects the tool's state at the time the command ran, so Claude Code runs the [command](/docs/en/plugins/host-marketplace#change-the-command-of-a-command-source) again at these times:

* Every time you install or update the plugin
* Once per session for each enabled command-sourced plugin, in the background, shortly after the session starts. This run doesn't depend on the marketplace's auto-update setting or on `DISABLE_AUTOUPDATER`
* At startup or on `/reload-plugins`, when an enabled plugin's installed version is missing from the plugin cache

Claude Code skips the two background runs (the once-per-session run and the missing-version run) when you set [`CLAUDE_CODE_DISABLE_NONESSENTIAL_TRAFFIC`](/docs/en/env-vars). Explicit installs and updates still run the command with that variable set.
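
The triggers can be sketched as follows. The function `reruns_command`, its parameters, and the trigger labels are hypothetical, and any non-empty value of the environment variable counts as set.

```python
def reruns_command(trigger: str, env: dict, *, enabled: bool = True,
                   version_cached: bool = True, ran_this_session: bool = False) -> bool:
    """Hypothetical model of when a command source runs again."""
    if trigger in ("install", "update"):
        return True  # Explicit actions always run the command.

    # The remaining triggers are background runs for enabled plugins.
    # Any non-empty value of the variable counts as set.
    if not enabled or env.get("CLAUDE_CODE_DISABLE_NONESSENTIAL_TRAFFIC"):
        return False
    if trigger == "after-session-start":
        return not ran_this_session  # Once per session.
    if trigger in ("startup", "reload-plugins"):
        return not version_cached  # Only when the installed version is missing.
    return False


quiet = {"CLAUDE_CODE_DISABLE_NONESSENTIAL_TRAFFIC": "1"}
print(reruns_command("update", quiet))  # True
print(reruns_command("after-session-start", quiet))  # False
```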

When the command's hashed output has changed, Claude Code installs the result as a new version and [reloads it](/docs/en/plugins/cli-reference#reload-plugins) in the running interactive session. If reloading would [invalidate the session's prompt cache](/docs/en/prompt-caching#enabling-or-disabling-a-plugin), your session keeps the old version until you run `/reload-plugins --force`.

## Name conflicts

When enabled plugins from different origins share a manifest name, this order decides which one loads in a terminal session, from highest precedence to lowest:

1. A plugin whose id appears in managed settings `enabledPlugins`, as `true` or `false`. A `--plugin-dir` copy whose manifest name matches the id's name part isn't loaded, and you see `--plugin-dir copy of "<name>" ignored: plugin is locked by managed settings`
2. An enabled `--plugin-dir`, `--plugin-url`, or `CLAUDE_CODE_PLUGIN_DIRS` plugin. It replaces a same-named installed marketplace plugin or skills-directory plugin:
   * **An installed marketplace plugin**: replaced silently. `claude plugin list` still shows the marketplace row as enabled, because that row reflects your settings. Only the log Claude Code writes under `~/.claude/debug/` when you start with `--debug` records `Plugin "<name>" from --plugin-dir overrides installed version`
   * **A skills-directory plugin**: replaced with a `/plugin` **Errors** tab row that reads `Not loaded — the name "<name>" is already taken by a session-only plugin (--plugin-dir / --plugin-url), which takes precedence`
3. An installed marketplace plugin. A skills-directory plugin of the same name gets the same `Not loaded` row, naming the installed plugin
4. A skills-directory plugin. Between two of these, the copy under `~/.claude/skills/` loads and the project's `.claude/skills/` copy isn't loaded, with a row that says which path shadowed it
5. A plugin [synced from claude.ai](#synced-plugins). In a terminal session, when an enabled plugin from another origin has the same name, Claude Code loads that plugin and reports the synced copy as not loaded. To use the claude.ai copy instead, disable your own copy

Because the order compares manifest names rather than ids, a `--plugin-dir` plugin named `hello-plugin` replaces `hello@example-marketplace` when the marketplace plugin's manifest also says `"name": "hello-plugin"`.
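
A minimal sketch of this order groups enabled plugins by manifest name and keeps the highest-ranked origin. The `Plugin` class, the origin labels, and the function `loaded_plugins` are hypothetical. The sketch doesn't model a managed entry set to `false` or two same-named plugins from different marketplaces.

```python
from dataclasses import dataclass

# Hypothetical labels, from highest precedence to lowest.
PRECEDENCE = ["managed", "session-only", "marketplace",
              "user-skills", "project-skills", "synced"]


@dataclass
class Plugin:
    id: str
    manifest_name: str
    origin: str


def loaded_plugins(enabled: list) -> dict:
    """Hypothetical helper: map each manifest name to the id that loads."""
    winners = {}
    for plugin in sorted(enabled, key=lambda p: PRECEDENCE.index(p.origin)):
        # The first plugin seen for a name has the highest precedence.
        winners.setdefault(plugin.manifest_name, plugin.id)
    return winners


candidates = [
    Plugin("hello@example-marketplace", "hello-plugin", "marketplace"),
    Plugin("hello-plugin@inline", "hello-plugin", "session-only"),
]
print(loaded_plugins(candidates))  # {'hello-plugin': 'hello-plugin@inline'}
```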

In the desktop app, a plugin your organization requires loads ahead of a `--plugin-dir` or skills-directory plugin with the same name.

### Hooks when two enabled plugins share a name

When you install and enable two plugins with the same manifest name from different marketplaces, both appear as enabled in `/plugin`, but the hooks of one of them are left out. One plugin per name registers the hooks in its `hooks/hooks.json`, and one plugin per name loads a [hooks module](/docs/en/plugins/mods/overview). When your organization's managed settings turn on one of the copies, that copy holds the name. Otherwise the copy Claude Code loads first holds it.

To see which copy holds the name, run `/plugin` in your session and open the **Errors** tab. The left-out copy has a note there that names the copy holding the name, and its details show the same note. For `hooks/hooks.json` hooks the note begins `Its hooks.json hooks do not run`, and for a hooks module it begins `Its hooks module does not load`. The note requires Claude Code v2.1.296 or later.

To run the left-out copy's hooks instead, disable or uninstall the copy that holds the name, then run `/reload-plugins` in your session. The reload registers the remaining copy's hooks and clears the note. When the copy that holds the name is one your managed settings turn on, you can't disable it, and the other copy's hooks stay off while both are installed.
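
The rule for which copy holds the name can be sketched as below. The `Copy` class, the function `name_holder`, and the plugin ids are hypothetical, and the sketch assumes you already know the load order.

```python
from dataclasses import dataclass
from typing import Optional


@dataclass
class Copy:
    id: str
    enabled: bool = True
    managed: bool = False  # turned on by managed settings


def name_holder(copies_in_load_order: list) -> Optional[str]:
    """Hypothetical helper: the id of the copy whose hooks run."""
    enabled = [c for c in copies_in_load_order if c.enabled]
    managed = [c for c in enabled if c.managed]
    # A managed copy wins. Otherwise the first copy loaded wins.
    candidates = managed or enabled
    return candidates[0].id if candidates else None


first, second = Copy("hello@market-a"), Copy("hello@market-b")
print(name_holder([first, second]))  # hello@market-a

first.enabled = False  # Disable the holder, then reload.
print(name_holder([first, second]))  # hello@market-b
```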

### Keep a session-only plugin from loading

To keep a `--plugin-dir` plugin from shadowing anything, or to turn one off when a parent process passes the flag for you, set its id to `false` under `enabledPlugins` in any settings file. For a plugin whose manifest name is `hello-plugin`, the entry is `"enabledPlugins": {"hello-plugin@inline": false}`. A disabled session-only plugin doesn't shadow other copies, so the marketplace or skills-directory copy loads instead.
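
If you script this change, merge the entry into the file so that other settings survive. The sketch below assumes the settings file holds a single JSON object. The function `disable_session_plugin` is hypothetical.

```python
import json
from pathlib import Path


def disable_session_plugin(settings_path: Path, manifest_name: str) -> dict:
    """Hypothetical helper: set <manifest name>@inline to false in enabledPlugins."""
    settings = {}
    if settings_path.is_file():
        # Assumption: the file is plain JSON with an object at the top level.
        settings = json.loads(settings_path.read_text(encoding="utf-8"))

    # Keep existing entries and change only this plugin's id.
    settings.setdefault("enabledPlugins", {})[f"{manifest_name}@inline"] = False

    settings_path.parent.mkdir(parents=True, exist_ok=True)
    settings_path.write_text(json.dumps(settings, indent=2) + "\n", encoding="utf-8")
    return settings
```

For example, `disable_session_plugin(Path(".claude/settings.local.json"), "hello-plugin")` writes the entry to a project's local settings file.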

## Next steps

* [Install and manage plugins](/docs/en/plugins/install): the install, enable, disable, and update steps themselves
* [Troubleshoot plugins](/docs/en/plugins/troubleshooting): error messages by the stage that produces them
* [Plugin commands reference](/docs/en/plugins/cli-reference): the flags and commands named on this page
* [Manage plugins for your organization](/docs/en/plugins/org): the managed settings that force-enable or block plugins