# Plugin manifest reference
Source: https://code.claude.com/docs/en/plugins/manifest-reference

Reference for plugin.json: fields with types and defaults, accepted path forms, and the userConfig and environment variable schemas.

A plugin manifest is the `plugin.json` file in a plugin's `.claude-plugin/` directory. It carries the plugin's metadata and the [`userConfig`](#user-configuration) values that Claude Code prompts the user for. It also declares any component that you define inline or keep outside its [default location](#standard-layout).

This reference is for plugin creators, and for marketplace owners who put component fields in a marketplace entry.

> [!NOTE]
>
> These cases are covered on other pages:
>
> * **Learning to build a plugin**: start with [Create a plugin](/docs/en/plugins/create)
> * **What each component does at runtime**: see [Plugin components](/docs/en/plugins/components)

Start at the section that matches what you're looking up:

* A field: the [Fields table](#fields) gives each field's type, whether it's required, its default, and what it accepts. [Path rules](#path-rules) covers the `./` prefix and containment for every component path
* A `userConfig` option or a `channels` entry: the [User configuration](#user-configuration) and [Channels](#channels) schemas
* `${CLAUDE_PLUGIN_ROOT}` or another variable a plugin can reference: [Environment variables](#environment-variables)
* Where each component's files go: [Standard layout](#standard-layout)
* A message from the `claude plugin validate` command: [Troubleshoot plugins](/docs/en/plugins/troubleshooting#claude-plugin-validate-reports-errors)

## Manifest file

The manifest is optional. Without it, Claude Code loads the components it finds in the [standard layout](#standard-layout). The plugin name then comes from the marketplace entry, or from the directory name when you load the plugin with `--plugin-dir`.

Write a manifest when you want metadata, a component outside its default directory, `userConfig`, or an inline component definition.

Save the manifest at `.claude-plugin/plugin.json` under the plugin root. Put every other plugin file at the plugin root, not inside `.claude-plugin/`. That includes `skills/`, `commands/`, and `hooks/`.
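
The following sketch creates that layout with the smallest possible manifest. The plugin name `my-plugin` and the temporary location are placeholders.

```bash theme={null}
# Hypothetical plugin name and location; replace them with your own.
plugin_root="$(mktemp -d)/my-plugin"

# Only plugin.json goes inside .claude-plugin/. Component directories sit at the plugin root.
mkdir -p "$plugin_root/.claude-plugin" \
  "$plugin_root/skills" "$plugin_root/commands" "$plugin_root/hooks"

# name is the only required key.
cat > "$plugin_root/.claude-plugin/plugin.json" <<'EOF'
{
  "name": "my-plugin"
}
EOF
```

A manifest this small should load, but expect `claude plugin validate` to warn about the missing `version`, `description`, and `author`.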

The following example sets most of the keys in the [Fields table](#fields). It passes validation in a plugin directory that contains each referenced path.

```json theme={null}
{
  "name": "deploy-tools",
  "displayName": "Deploy Tools",
  "version": "1.2.0",
  "description": "Deployment commands, a review agent, and a status monitor",
  "author": {
    "name": "Example Team",
    "email": "dev@example.com",
    "url": "https://example.com"
  },
  "homepage": "https://example.com/docs/deploy-tools",
  "repository": "https://github.com/example/deploy-tools",
  "license": "MIT",
  "keywords": ["deployment", "ci"],
  "defaultEnabled": true,
  "dependencies": ["secrets-vault"],
  "metadata": { "catalogId": "cat-123" },
  "skills": ["./extra-skills/"],
  "commands": {
    "status": {
      "source": "./commands/status.md",
      "description": "Show the current deployment status"
    },
    "about": {
      "content": "Explain what the deploy-tools plugin provides.",
      "description": "Describe this plugin"
    }
  },
  "agents": ["./agents/reviewer.md"],
  "hooks": "./config/extra-hooks.json",
  "mcpServers": {
    "deploy-api": {
      "command": "node",
      "args": ["${CLAUDE_PLUGIN_ROOT}/server.js"]
    }
  },
  "lspServers": "./.lsp.json",
  "outputStyles": "./styles/",
  "experimental": {
    "themes": "./themes/",
    "monitors": "./config/monitors.json"
  },
  "userConfig": {
    "api_token": {
      "type": "string",
      "title": "API token",
      "description": "Token for the deployment API",
      "sensitive": true
    }
  }
}
```

### Unrecognized fields

How Claude Code treats an unrecognized key depends on where the key appears:

* **Top-level fields**: the field is stripped and the plugin loads. `claude plugin validate` reports each unrecognized top-level field as a warning
* **Strict objects**: `userConfig` options, `channels` entries, `lspServers` configs, and `monitors` entries are strict. An unknown key inside one is an error, and the plugin doesn't load
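
To compare the two cases, this sketch writes one manifest for each. The plugin names and the keys `team` and `helpUrl` are made up, and are assumed to be keys that Claude Code doesn't recognize.

```bash theme={null}
work_dir="$(mktemp -d)"
mkdir -p "$work_dir/lenient/.claude-plugin" "$work_dir/strict/.claude-plugin"

# Hypothetical unknown key "team" at the top level: stripped, with a validation warning.
cat > "$work_dir/lenient/.claude-plugin/plugin.json" <<'EOF'
{
  "name": "lenient",
  "team": "infra"
}
EOF

# Hypothetical unknown key "helpUrl" inside a userConfig option: an error, so the plugin doesn't load.
cat > "$work_dir/strict/.claude-plugin/plugin.json" <<'EOF'
{
  "name": "strict",
  "userConfig": {
    "region": {
      "type": "string",
      "title": "Region",
      "description": "Deployment region",
      "helpUrl": "https://example.com/regions"
    }
  }
}
EOF
```

To keep your own data in the manifest without a warning, put it under [`metadata`](#metadata).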

### Validate the manifest

`claude plugin validate` is the authoritative check for a manifest. Run it from your shell against the plugin directory:

```bash theme={null}
claude plugin validate ./my-plugin
```

The command reports one of these results:

* **`Validation passed`**: the manifest loads
* **`Validation passed with warnings`**: the manifest loads, but the validator found something to fix, such as an unknown top-level field that Claude Code strips, a `name` that isn't kebab-case, or a missing `version`, `description`, or `author`. Pass `--strict` to turn warnings into failures in CI
* **`Validation failed`**: the manifest has a type mismatch, a path that is missing or escapes the plugin root, or an unknown key inside a `userConfig` option, `channels` entry, `lspServers` config, or `monitors` entry. Claude Code reports the same problem when it loads the plugin
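
A CI job that covers several plugins could wrap the command as in this sketch. The `validate_plugins` helper is hypothetical, and it assumes the command exits with a nonzero status when validation fails.

```bash theme={null}
# Hypothetical helper: validate each directory argument, treating warnings as failures.
# Assumes claude exits with a nonzero status when validation fails.
validate_plugins() {
  local failed=0 dir
  for dir in "$@"; do
    # Keep going after a failure so one run reports every broken plugin.
    claude plugin validate --strict "$dir" || failed=1
  done
  return "$failed"
}
```

For example, `validate_plugins plugins/*/` would check every directory under a `plugins/` folder and return a failure if any of them fails.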

The command also checks each MCP server entry the plugin declares in `.mcp.json`, in a `.json` file that [`mcpServers`](#mcpservers) names, or inline in `plugin.json`. These MCP checks require Claude Code v2.1.281 or later and include:

* **Errors**: an entry Claude Code would drop when it loads the plugin, a `${user_config.KEY}` reference to an option the manifest doesn't declare, and a remote `url` that isn't a valid absolute URL
* **Warnings**: an `http://` or `ws://` URL to a non-loopback host, and a header value that looks like a literal credential

## Fields

The table lists the top-level keys in `plugin.json` and the keys nested under `experimental`. `name` is the only required key. Where a field name is a link, the linked section has its full rules.

For component keys such as `commands` and `hooks`, [Component path forms](#component-path-forms) shows each accepted shape with an example, and every path follows the [path rules](#path-rules) for the `./` prefix, extensions, and containment.

| Field | Type | Description |
| :- | :- | :- |
| `$schema` | String | JSON Schema URL for editor autocomplete. Claude Code ignores it at load time |
| [`name`](#name) | String | Plugin identifier, required. Use kebab-case. Every component is namespaced under it |
| [`displayName`](#displayname) | String | Name shown in UI in place of `name` |
| [`version`](#version) | String | Version string. Setting it keeps users on that version until you change it |
| `description` | String | Short explanation of what the plugin provides |
| `author` | Object | `name`, which is required, plus optional `email` and `url` |
| `homepage` | String | Documentation URL. Must parse as a URL |
| `repository` | String | Source repository URL. Not validated |
| `license` | String | SPDX identifier such as `MIT` or `Apache-2.0` |
| `keywords` | Array of strings | Discovery tags |
| [`metadata`](#metadata) | Object | Free-form object for your own data. Claude Code doesn't read it |
| [`icon`](#directory-listing-fields) | String | Icon for the plugin's listing in Anthropic's directory |
| [`documentationUrl`](#directory-listing-fields) | String | Documentation link for the plugin's listing in Anthropic's directory |
| [`supportUrl`](#directory-listing-fields) | String | Support link for the plugin's listing in Anthropic's directory |
| [`privacyPolicyUrl`](#directory-listing-fields) | String | Privacy policy link for the plugin's listing in Anthropic's directory |
| [`termsOfServiceUrl`](#directory-listing-fields) | String | Terms of service link for the plugin's listing in Anthropic's directory |
| [`defaultEnabled`](#defaultenabled) | Boolean | Whether the plugin starts enabled when the user hasn't set it. Defaults to `true` |
| `engines` | Object | The Claude Code versions that the plugin works on, as a [semver range](https://github.com/npm/node-semver#ranges) under the `claude-code` key, such as `"engines": { "claude-code": ">=2.1.400" }`. Requires Claude Code v2.1.323 or later. Versions v2.0.15 through v2.1.75 reject a manifest that contains this field with an `Unrecognized key` error, so omit `engines` to keep the plugin working on them |
| [`dependencies`](#dependencies) | Array of strings or objects | Plugins that must be enabled for this one to work |
| `network` | Object | The hosts your plugin reaches, such as `"network": { "hosts": ["api.example.com"] }`, in [`sandbox.network.allowedDomains`](/docs/en/settings-reference#sandbox-network-alloweddomains) syntax. `claude plugin validate` lists them. The field doesn't allow or block any host. Requires Claude Code v2.1.328 or later |
| [`userConfig`](#user-configuration) | Object | Values Claude Code prompts the user for when the plugin is enabled |
| `types` | Path | A `.d.ts` file that declares the `$.state` values and `$` nouns of a [mod](/docs/en/plugins/mods/reference#files) |
| [`channels`](#channels) | Array of objects | Message channels the plugin provides, each bound to one of its MCP servers |
| `skills` | Path, or array of paths | Directories to scan for skills, each a directory of `<name>/SKILL.md` folders or one folder holding `SKILL.md` directly. `"."` names the plugin root. Adds to the default `skills/` scan |
| [`commands`](#commands) | Path, array of paths, or object | Flat `.md` command files, directories of them, or an object map of command name to `source` or `content`. Replaces the default `commands/` scan |
| `agents` | Path, or array of paths | Agent `.md` files. Directories aren't accepted. Replaces the default `agents/` scan |
| [`hooks`](#hooks) | Path, object, or array of either | `.json` hook files or inline hook config. Loaded together with `hooks/hooks.json` |
| [`mcpServers`](#mcpservers) | Path, object, or array of either | `.json` MCP config files, `.mcpb` or `.dxt` bundles, or inline server configs keyed by name. Loaded together with `.mcp.json`; a server name declared later replaces an earlier one |
| [`lspServers`](#lspservers) | Path, object, or array of either | `.json` LSP config files or inline server configs keyed by name. Loaded together with `.lsp.json` |
| `outputStyles` | Path, or array of paths | Output style files or directories. Replaces the default `output-styles/` scan |
| `workflows` | Path, or array of paths | [Workflow](/docs/en/workflows#distribute-a-workflow-in-a-plugin) `.js` files or directories. Replaces the default `workflows/` scan |
| `experimental` | Object | Container for `themes`, `monitors`, and `evals`, whose manifest shape may still change |
| `experimental.themes` | Path, or array of paths | Theme files or directories. Replaces the default `themes/` scan. A top-level `themes` key still loads, with a `claude plugin validate` warning |
| [`experimental.monitors`](#monitors) | Path, or inline array | A `.json` file holding the monitors array, or the array itself. Defaults to `monitors/monitors.json`. A top-level `monitors` key still loads, with a `claude plugin validate` warning. Monitors [don't start with the `-p` flag](/docs/en/plugins/components#monitors) |
| `experimental.evals` | Path, or array of paths | Directory that holds the plugin's [eval cases](/docs/en/plugin-evals#use-a-different-eval-directory) when it isn't the default `evals/`. `claude plugin eval --eval-dir` overrides it |

In the Type column, a path is a string relative to the plugin root, such as `"./custom/commands"`.

### `name`

The plugin identifier. It must be non-empty and can't contain spaces, `@`, `:`, path separators, control characters, or bidirectional-formatting characters. Use kebab-case.

Claude Code namespaces every component under it, so an agent `reviewer` in plugin `deploy-tools` appears as `deploy-tools:reviewer`.

`claude plugin validate` also checks that the name doesn't pass as one of Anthropic's own plugins. The check ignores case and treats any run of separators as one:

| Name | Result |
| :- | :- |
| Starts with `claude-`, `anthropic-`, `anthropics-`, or `cc-plugin-` | Error |
| Is `claude`, `anthropic`, `anthropics`, `claude-code`, or `claude-mods` | Error |
| Puts `official` beside `claude` or `anthropic`, such as `official-claude-tools` | Error |
| Has `claude`, `anthropic`, or `anthropics` as a whole word anywhere else, such as `mcp-for-claude` | Warning |

The error reads `Plugin name "<name>" is reserved: it passes as one of Anthropic's own`, and the warning reads `Plugin name "<name>" reads as one of Anthropic's own`. `claude plugin init` and `claude plugin tag` refuse a name that triggers the error, but Claude Code still installs and loads a plugin with such a name.
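
This sketch approximates the table so you can test a kebab-case candidate name early. The `classify_name` helper is hypothetical. `claude plugin validate` remains the authoritative check.

```bash theme={null}
# Hypothetical approximation of the reserved-name check. Prints error, warning, or ok.
classify_name() {
  local n
  # Ignore case and collapse each run of hyphens into one hyphen.
  n="$(printf '%s' "$1" | tr '[:upper:]' '[:lower:]' | sed -E 's/-+/-/g')"

  # Reserved prefixes and exact names. The claude- prefix also covers claude-code and claude-mods.
  case "$n" in
    claude-* | anthropic-* | anthropics-* | cc-plugin-* | claude | anthropic | anthropics)
      echo error
      return
      ;;
  esac

  # Pad with hyphens so the patterns match whole words only.
  case "-$n-" in
    *-official-claude-* | *-official-anthropic-* | *-claude-official-* | *-anthropic-official-*)
      echo error ;;
    *-claude-* | *-anthropic-* | *-anthropics-*)
      echo warning ;;
    *)
      echo ok ;;
  esac
}

classify_name official-claude-tools  # error
classify_name mcp-for-claude         # warning
classify_name deploy-tools           # ok
```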

### `displayName`

The name shown in UI in place of `name`. It may contain spaces and any casing, and it isn't used for namespacing or lookup.

For a marketplace-installed plugin, a `displayName` on the [marketplace entry](/docs/en/plugins/marketplace-reference#plugin-entries) takes precedence over this value.

### `version`

A version string, not checked against semver. Setting it pins the plugin to that version until you change it; see [Versions and updates](/docs/en/plugins/loading#versions-and-updates). This field doesn't pin these plugins:

* A plugin with a [`command` source](/docs/en/plugins/marketplace-reference)
* A plugin from a [marketplace hosted on claude.ai](/docs/en/plugins/install#add-from-claude-ai)
* A plugin [loaded in place](/docs/en/plugins/loading#find-plugins-on-disk) from a marketplace added from a local path

### `metadata`

A free-form object for your own data, such as catalog or entitlement fields. Claude Code doesn't read it.

### Directory listing fields

Anthropic's directory reads the `icon`, `documentationUrl`, `supportUrl`, `privacyPolicyUrl`, and `termsOfServiceUrl` fields from `plugin.json` for your plugin's listing when you [submit the plugin](/docs/en/plugins/publish#submit-to-anthropics-directory). Claude Code ignores them at load time. Set them only in `plugin.json`. In a [marketplace entry](#marketplace-entries-and-the-manifest), `claude plugin validate` reports each one as an unknown field.

Set `icon` to the path of an image file inside the plugin, such as `./logo.png`, and each of the four URL fields to an `https://` URL.
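
A manifest that sets all five fields might look like the one this sketch writes. The `example.com` URLs are placeholders.

```bash theme={null}
plugin_root="$(mktemp -d)/deploy-tools"
mkdir -p "$plugin_root/.claude-plugin"

# Placeholder URLs. The icon path assumes you add logo.png at the plugin root.
cat > "$plugin_root/.claude-plugin/plugin.json" <<'EOF'
{
  "name": "deploy-tools",
  "icon": "./logo.png",
  "documentationUrl": "https://example.com/docs",
  "supportUrl": "https://example.com/support",
  "privacyPolicyUrl": "https://example.com/privacy",
  "termsOfServiceUrl": "https://example.com/terms"
}
EOF
```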

> [!NOTE]
>
> On Claude Code v2.1.281 or later, `claude plugin validate` doesn't report these fields in `plugin.json` as unknown. Earlier versions print an `Unknown field` warning for each one, so a `--strict` run fails on those versions.

### `defaultEnabled`

Whether the plugin starts enabled when the user hasn't set it in [`enabledPlugins`](/docs/en/settings-reference#enabledplugins). Defaults to `true`. The same field in the marketplace entry overrides this one. For a plugin synced from the user's claude.ai account, see [Control which synced plugins load](/docs/en/plugins/loading#control-which-synced-plugins-load).

When a user installs a marketplace plugin and it starts enabled, the marketplace plugins it depends on also start enabled, even when those plugins set this field to `false`.

Once a user's `enabledPlugins` entry is written, it persists across plugin updates, so changing `defaultEnabled` in a later release doesn't change the setting for an existing user.
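
The order of precedence can be sketched as a fallback chain. The `starts_enabled` helper is hypothetical, and it leaves out the dependency and synced-plugin cases.

```bash theme={null}
# Hypothetical model of the precedence. Pass an empty string for a value that isn't set.
# Ignores the dependency and synced-plugin cases.
starts_enabled() {
  local user_entry="$1" marketplace_default="$2" manifest_default="$3"
  # The first value that's set wins, and the final fallback is true.
  echo "${user_entry:-${marketplace_default:-${manifest_default:-true}}}"
}

starts_enabled "" "" ""          # true: nothing is set
starts_enabled "" false true     # false: the marketplace entry overrides plugin.json
starts_enabled true "" false     # true: the user's enabledPlugins entry persists
```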

### `dependencies`

Plugins that must be enabled for this one to work. Each entry is `"name"`, `"name@marketplace"`, or `{ "name": "...", "marketplace": "...", "version": "..." }`. Bare names resolve against this plugin's own marketplace. See [dependency constraints](/docs/en/plugins/dependencies).
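
This sketch writes a manifest that uses each entry form once. The names `audit-log`, `release-notes`, and `example-market` are made up, and `^1.2.0` is a semantic-version range, as the dependency constraints page describes.

```bash theme={null}
plugin_root="$(mktemp -d)/deploy-tools"
mkdir -p "$plugin_root/.claude-plugin"

# Entries in order: a bare name, name@marketplace, and the object form.
# audit-log, release-notes, and example-market are hypothetical.
cat > "$plugin_root/.claude-plugin/plugin.json" <<'EOF'
{
  "name": "deploy-tools",
  "dependencies": [
    "secrets-vault",
    "audit-log@example-market",
    { "name": "release-notes", "marketplace": "example-market", "version": "^1.2.0" }
  ]
}
EOF
```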

## Component path forms

Every component key accepts a path relative to the plugin root. `hooks`, `mcpServers`, `lspServers`, and `experimental.monitors` also accept inline configuration, `commands` also accepts an object map, and `mcpServers` also accepts MCP bundle paths and URLs. The examples that follow show each accepted shape once. For what each component does at runtime, see [Plugin components](/docs/en/plugins/components).

### Path-only fields

`agents`, `skills`, `outputStyles`, `workflows`, and `experimental.themes` take one path or an array of paths. `agents` entries must be `.md` files, and `skills` entries must be directories. The other three accept a directory or a file.

```json theme={null}
{
  "agents": ["./custom-agents/reviewer.md", "./custom-agents/tester.md"],
  "skills": ["./extra-skills/", "."],
  "outputStyles": "./styles/"
}
```

### `commands`

`commands` takes a path, an array of paths, or an object map. A path names a flat `.md` command file or a directory. In the object map, each key becomes the command name after the plugin prefix. For example, `"about"` in plugin `deploy-tools` runs as `/deploy-tools:about`.

Each value sets exactly one of `source` or `content`, and an entry that sets both or neither fails validation. The other fields in this table are optional:

| Field | Type | Description |
| :- | :- | :- |
| `source` | String | Path to the command's Markdown file, relative to the plugin root |
| `content` | String | Inline Markdown for the command body, instead of `source` |
| `description` | String | Description shown for the command |
| `argumentHint` | String | Argument hint shown after the command name, such as `[file]` |
| `model` | String | Default model for the command |
| `allowedTools` | Array of strings | Tools the command may use without prompting |

This map declares one command from a file and one from inline content:

```json theme={null}
{
  "commands": {
    "status": { "source": "./commands/status.md", "argumentHint": "[env]" },
    "about": { "content": "Explain what this plugin provides." }
  }
}
```

### `hooks`

`hooks` takes a `.json` file path, an inline hooks object in the same shape as [`hooks` in `settings.json`](/docs/en/hooks#configuration), or an array mixing both. For hook events and handler fields, see the [hooks reference](/docs/en/hooks#hook-events).

A hooks file wraps the event map in a top-level `"hooks"` key, the shape [`hooks/hooks.json`](/docs/en/plugins/components#hooks) uses. A file that contains only the event map, without that wrapper, fails to load. An inline object is the event map itself, with no wrapper.

Claude Code merges whatever you declare with `hooks/hooks.json` when that file exists. This array loads one hooks file and declares one inline `PostToolUse` hook:

```json theme={null}
{
  "hooks": [
    "./config/extra-hooks.json",
    {
      "PostToolUse": [
        {
          "matcher": "Write|Edit",
          "hooks": [
            { "type": "command", "command": "\"${CLAUDE_PLUGIN_ROOT}\"/scripts/format.sh" }
          ]
        }
      ]
    }
  ]
}
```

The hooks file named in that array wraps its own event map in the `"hooks"` key:

```json config/extra-hooks.json theme={null}
{
  "hooks": {
    "PreToolUse": [
      {
        "matcher": "Bash",
        "hooks": [
          { "type": "command", "command": "\"${CLAUDE_PLUGIN_ROOT}\"/scripts/check-command.sh" }
        ]
      }
    ]
  }
}
```

### `mcpServers`

`mcpServers` takes a `.json` file path, an MCP bundle path or URL, an inline map, or an array mixing them. For server config fields, see [plugin-provided MCP servers](/docs/en/mcp#plugin-provided-mcp-servers).

Claude Code loads `.mcp.json` at the plugin root first, then each declared shape in order. A server name declared later replaces an earlier one.

An `mcpServers` value takes one of these shapes:

| Shape | Example value | What Claude Code does |
| :- | :- | :- |
| `.json` file path | `"./mcp/servers.json"` | Reads the file as an `mcpServers` map |
| MCP bundle path | `"./bundle.mcpb"` | Extracts the `.mcpb` or `.dxt` bundle into `mcpb/` under the [plugins root](/docs/en/plugins/loading#find-plugins-on-disk) and reads its server config |
| MCP bundle URL | `"https://example.com/server.mcpb"` | Downloads the bundle, then extracts and reads it the same way |
| Inline map | `{ "deploy-api": { "command": "node", "args": ["${CLAUDE_PLUGIN_ROOT}/server.js"] } }` | Uses the map as server configs keyed by name |

A bundle path or URL must end in `.mcpb` or `.dxt`. Any other extension fails validation.
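
An array can mix these shapes, as in this sketch, which combines the bundle URL and the inline map from the table. The URL is a placeholder.

```bash theme={null}
plugin_root="$(mktemp -d)/deploy-tools"
mkdir -p "$plugin_root/.claude-plugin"

# Load order: .mcp.json if present, then the bundle (placeholder URL), then the inline map.
# The quoted delimiter keeps ${CLAUDE_PLUGIN_ROOT} literal so Claude Code can resolve it later.
cat > "$plugin_root/.claude-plugin/plugin.json" <<'EOF'
{
  "name": "deploy-tools",
  "mcpServers": [
    "https://example.com/server.mcpb",
    {
      "deploy-api": {
        "command": "node",
        "args": ["${CLAUDE_PLUGIN_ROOT}/server.js"]
      }
    }
  ]
}
EOF
```

Because the inline map comes last, its `deploy-api` entry would replace any server with the same name from `.mcp.json` or the bundle.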

### `lspServers`

`lspServers` takes a `.json` file path, an inline map of server name to config, or an array of either.

Claude Code loads `.lsp.json` at the plugin root first, then each declared config in order. A server name declared later replaces an earlier one.

Each server config is a strict object with these fields. An unknown key fails validation.

| Field | Required | Description |
| :- | :- | :- |
| `command` | Yes | Language server binary. No spaces unless the value starts with `/`; put arguments in `args` |
| `extensionToLanguage` | Yes | Map of file extension to LSP language ID, at least one entry. Keys start with a dot, such as `".go"` |
| `args` | No | Arguments passed to the server |
| `transport` | No | Communication transport: `stdio` (default) or `socket`. Claude Code accepts `socket` but runs every server over stdio, so the stdout protocol rules apply to all servers |
| `env` | No | Environment variables for the server process |
| `initializationOptions` | No | Options sent in the initialize request |
| `settings` | No | Settings sent by `workspace/didChangeConfiguration` |
| `workspaceFolder` | No | Workspace folder path for the server |
| `startupTimeout` | No | Milliseconds to wait for the server to answer the initialize request, a positive integer. When set, Claude Code stops a server that exceeds it. When unset, Claude Code waits until the server answers. See [Configure a slow language server](/docs/en/plugins/components#configure-a-slow-language-server) |
| `shutdownTimeout` | No | Milliseconds to wait for a graceful shutdown, a positive integer. When the timeout elapses, Claude Code terminates the server process. Defaults to `60000` on v2.1.333 or later |
| `requestTimeout` | No | Milliseconds to wait for the server to answer a request, a positive integer. Defaults to `60000`, so a request the server never answers fails after 60 seconds. Requires v2.1.288 or later |
| `restartOnCrash` | No | Whether to restart the server after it crashes. Defaults to `true`. Set to `false` to leave a crashed server stopped instead of restarting it. Also controls whether the server restarts after a [startup timeout](/docs/en/plugins/components#configure-a-slow-language-server) |
| `maxRestarts` | No | Restart attempts before giving up, zero or more |
| `diagnostics` | No | Whether to push diagnostics into context after edits. Defaults to `true` |

This inline config runs `gopls` for `.go` files:

```json theme={null}
{
  "lspServers": {
    "go": {
      "command": "gopls",
      "args": ["serve"],
      "extensionToLanguage": { ".go": "go" }
    }
  }
}
```

For the language servers Anthropic publishes as plugins and how the servers behave at runtime, see [Code intelligence](/docs/en/plugins/code-intelligence).

### `monitors`

`experimental.monitors` takes a `.json` file path or the inline array. When you omit the key, Claude Code loads `monitors/monitors.json` if it exists.

Each entry is a strict object with these fields.

| Field | Required | Description |
| :- | :- | :- |
| `name` | Yes | Identifier unique within the plugin |
| `command` | Yes | Shell command Claude Code runs as a persistent background process in the session working directory |
| `description` | Yes | Short summary shown in the task panel and notification summaries |
| `when` | No | With `"always"`, the default, the monitor starts at session start and on plugin reload. With `"on-skill-invoke:<skill>"`, it starts the first time that skill runs |

This inline array declares one monitor that starts the first time the `deploy` skill runs:

```json theme={null}
{
  "experimental": {
    "monitors": [
      {
        "name": "deploy-status",
        "command": "\"${CLAUDE_PLUGIN_ROOT}\"/scripts/poll-deploy.sh",
        "description": "Deployment status changes",
        "when": "on-skill-invoke:deploy"
      }
    ]
  }
}
```

A monitor `command` can't reference `${user_config.*}`. See [Fields that run through a shell](#fields-that-run-through-a-shell).

## Path rules

Every component path in a manifest is relative to the plugin root and must start with `./`. A path such as `commands/foo.md` fails validation. `skills` and `mcpServers` each accept one form outside that rule:

* **`skills`**: also accepts `"."`. Both `"."` and `"./"` denote the plugin root
* **`mcpServers`**: also accepts an `https://` bundle URL

`experimental.evals` isn't a component path, so the rules in this section don't cover it. Instead, `claude plugin eval` checks the value when it runs. The value names a directory below the plugin root, such as `"quality/evals"`, with or without the `./` prefix. With an array, only the first entry is used. For what the value accepts and what happens with an unusable one, see [Use a different eval directory](/docs/en/plugin-evals#use-a-different-eval-directory).

### Containment and existence

Every component path must resolve inside the plugin root and must exist. `claude plugin validate` checks the paths under every component key:

* **Containment**: a path that resolves outside the plugin root doesn't load, and the `/plugin` **Errors** tab shows `<component> path escapes plugin directory: <path>`. A path containing `..` is the usual case, and `claude plugin validate` reports the error `Path contains ".." which could be a path traversal attempt`. For an `mcpServers` or `lspServers` file, a [`path not read`](/docs/en/errors#server-file-path-not-read) message means the path is absolute or contains `..`
* **Existence**: a missing path doesn't load, and the `/plugin` **Errors** tab shows `<component> path not found: <path>`. `claude plugin validate` reports the error `Path not found`
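
The prefix, `..`, and existence rules can be sketched as three checks in a row. The `check_component_path` helper and its messages are hypothetical. It skips the `skills` and `mcpServers` exceptions and doesn't resolve symlinks, so treat it as an approximation of `claude plugin validate`.

```bash theme={null}
# Hypothetical pre-check for one component path. Prints the first problem it finds, or ok.
# Skips the skills and mcpServers exceptions and doesn't resolve symlinks.
check_component_path() {
  local root="$1" component="$2"
  case "$component" in
    ./*) ;;
    *) echo "missing ./ prefix"; return ;;
  esac
  case "$component" in
    *..*) echo "contains .."; return ;;
  esac
  if [ -e "$root/$component" ]; then echo ok; else echo "not found"; fi
}

# A throwaway plugin root with one command file.
plugin_root="$(mktemp -d)"
mkdir -p "$plugin_root/commands"
touch "$plugin_root/commands/foo.md"

check_component_path "$plugin_root" "./commands/foo.md"   # ok
check_component_path "$plugin_root" "commands/foo.md"     # missing ./ prefix
check_component_path "$plugin_root" "./../shared/foo.md"  # contains ..
check_component_path "$plugin_root" "./commands/bar.md"   # not found
```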

### How each key combines with its default location

Each component key either replaces its default location, adds to it, or merges with it:

* **Replaces the default**: `commands`, `agents`, `outputStyles`, `workflows`, `experimental.themes`, `experimental.monitors`. When you set `commands`, the default `commands/` directory isn't scanned. To keep the default and add more, list it explicitly: `"commands": ["./commands/", "./extras/"]`
* **Adds to the default**: `skills`. The `skills/` directory is still scanned, and the listed directories load alongside it
* **Merges**: `hooks`, `mcpServers`, `lspServers`. The default file loads first, and what the manifest declares merges into it, as described under [Component path forms](#component-path-forms)

If a plugin has a default folder such as `commands/` and also sets the manifest key that replaces it, Claude Code loads the manifest paths and not the folder. `claude plugin list` and the `/plugin` interface then show the warning `Default <folder>/ folder is ignored because the manifest sets "<key>"`.

To avoid the warning, set the key to a path inside that folder: `"commands": ["./commands/deploy.md"]` names a file in the default folder and produces no warning.
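
This sketch keeps both default folders while adding a second directory for each, which shows the difference between a key that replaces its default and one that adds to it. The directory names come from the earlier examples on this page.

```bash theme={null}
plugin_root="$(mktemp -d)/deploy-tools"

# Create every directory the manifest names, because each component path must exist.
mkdir -p "$plugin_root/.claude-plugin" "$plugin_root/commands" "$plugin_root/extras" \
  "$plugin_root/skills" "$plugin_root/extra-skills"

# commands replaces its default, so ./commands/ has to be listed to stay in the scan.
# skills adds to its default, so skills/ is scanned without being listed.
cat > "$plugin_root/.claude-plugin/plugin.json" <<'EOF'
{
  "name": "deploy-tools",
  "commands": ["./commands/", "./extras/"],
  "skills": ["./extra-skills/"]
}
EOF
```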

## User configuration

`userConfig` declares values Claude Code prompts the user for when the plugin is enabled, so users don't edit `settings.json` themselves.

Keys are identifiers made of letters, digits, and underscores, and can't start with a digit.
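
That rule can be written as a regular expression, as in this sketch. The `is_valid_key` helper and the sample keys are hypothetical, and the pattern assumes ASCII letters only.

```bash theme={null}
# Hypothetical check for a userConfig key. Assumes "letters" means ASCII letters.
is_valid_key() {
  printf '%s\n' "$1" | LC_ALL=C grep -Eq '^[A-Za-z_][A-Za-z0-9_]*$'
}

# api_token passes; 2fa_code starts with a digit and api-token contains a hyphen.
for key in api_token 2fa_code api-token; do
  if is_valid_key "$key"; then echo "$key: valid"; else echo "$key: invalid"; fi
done
```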

Each value is a strict object with these fields. An unknown key fails validation.

| Field | Required | Description |
| :- | :- | :- |
| `type` | Yes | One of `string`, `number`, `boolean`, `directory`, or `file` |
| `title` | Yes | Label shown in the configuration dialog |
| `description` | Yes | Help text shown beneath the field |
| `required` | No | If `true`, the configuration dialog doesn't accept an empty value |
| `default` | No | Value used when the user provides nothing: a string, number, boolean, or array of strings |
| `options` | No | For `string`, the values the field accepts, shown as a picker in `/config`. See [Limit a field to fixed options](#limit-a-field-to-fixed-options). Requires Claude Code v2.1.271 or later |
| `multiple` | No | For `string`, allows an array of strings |
| `sensitive` | No | If `true`, masks input and stores the value in [Claude Code's credential store](/docs/en/settings-reference#pluginconfigs) instead of `settings.json` |
| `min` / `max` | No | Bounds for `number` |

Each option of each enabled plugin also appears as a row in the `/config` panel, except `sensitive` options and `multiple` lists. The `/config` rows require Claude Code v2.1.269 or later.

This `userConfig` declares an endpoint and a masked token:

```json theme={null}
{
  "userConfig": {
    "api_endpoint": {
      "type": "string",
      "title": "API endpoint",
      "description": "Your team's API endpoint"
    },
    "api_token": {
      "type": "string",
      "title": "API token",
      "description": "API authentication token",
      "sensitive": true
    }
  }
}
```

### Limit a field to fixed options

Set `options` on a `userConfig` field to make users pick its value from a fixed list.

To limit a `tone` field to three options, list them in `options` and set `default` to one of them:

```json theme={null}
{
  "userConfig": {
    "tone": {
      "type": "string",
      "title": "Tone",
      "description": "Voice for generated replies",
      "options": ["neutral", "warm", "formal"],
      "default": "neutral"
    }
  }
}
```

If you declare `options` on any field, users on Claude Code versions before v2.1.271 can't load the plugin.

`options` applies to a `string` field that isn't `multiple` or `sensitive`. Set `default` to one of the listed values, or set `required: true` so the user must pick one. Each option must be a plain label of 1 to 64 characters, and `claude plugin validate` reports any option it rejects. A plugin whose `options` break these rules fails to load.
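
When no option makes a safe default, the `required` form might look like the manifest this sketch writes. The `target_env` key and its values are made up.

```bash theme={null}
plugin_root="$(mktemp -d)/deploy-tools"
mkdir -p "$plugin_root/.claude-plugin"

# Hypothetical option with no default. required makes the user pick one of the listed values.
cat > "$plugin_root/.claude-plugin/plugin.json" <<'EOF'
{
  "name": "deploy-tools",
  "userConfig": {
    "target_env": {
      "type": "string",
      "title": "Target environment",
      "description": "Environment to deploy to",
      "options": ["staging", "production"],
      "required": true
    }
  }
}
EOF
```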

### Where values are stored

Non-sensitive values are saved under [`pluginConfigs`](/docs/en/settings-reference#pluginconfigs) in the user's `settings.json`. Sensitive values go to [Claude Code's credential store](/docs/en/settings-reference#pluginconfigs) instead.

### Reference a saved value

A plugin reads a saved value in one of two forms:

* **`${user_config.KEY}`**: substituted in MCP server config, LSP server config, [exec-form](/docs/en/hooks#exec-form-and-shell-form) hook `args`, and skill and agent content. In skill and agent content, only non-sensitive values are substituted, and a sensitive value there becomes a placeholder
* **`CLAUDE_PLUGIN_OPTION_<KEY>`**: exported to hook processes for every option, with `<KEY>` uppercased. A shell-form hook reads `$CLAUDE_PLUGIN_OPTION_API_TOKEN` for `api_token`
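
A hook script could read the `api_token` option from its environment as in this sketch. The `require_token` helper is hypothetical.

```bash theme={null}
# Hypothetical helper for a hook script.
require_token() {
  local token="${CLAUDE_PLUGIN_OPTION_API_TOKEN:-}"
  if [ -z "$token" ]; then
    echo "api_token isn't configured" >&2
    return 1
  fi
  # Report only the length so the sensitive value stays out of the hook's output.
  echo "api_token is set (${#token} characters)"
}
```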

### Fields that run through a shell

Shell-form hook commands, monitor commands, and MCP [`headersHelper`](/docs/en/mcp#use-dynamic-headers-for-custom-authentication) reject `${user_config.*}`. A component that references it in one of these fields fails with an [error](/docs/en/errors#plugin-command-references-user-config) instead of running, because the field's value is passed to a shell that would re-parse the substituted value.

The table shows how the value can reach each of these fields instead.

| Field | How the value can reach it |
| :- | :- |
| Shell-form hook commands | Use [exec form](/docs/en/hooks#exec-form-and-shell-form) with `args`, or read `CLAUDE_PLUGIN_OPTION_<KEY>` from the hook's environment |
| Monitor commands | Not through Claude Code. Monitor processes don't receive `CLAUDE_PLUGIN_OPTION_<KEY>`, so the monitor script has to obtain the value on its own |
| MCP `headersHelper` | Not through Claude Code. The helper's environment carries `CLAUDE_PLUGIN_ROOT`, `CLAUDE_CODE_MCP_SERVER_NAME`, and `CLAUDE_CODE_MCP_SERVER_URL` but no option values, so the helper script has to obtain the value on its own |
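
This sketch writes a hooks file that passes the `api_endpoint` option to a script both ways, for comparison. The `scripts/notify.sh` script is hypothetical, and the exec-form entry assumes `command` names the executable while `args` holds its arguments, so confirm the shape in the hooks reference.

```bash theme={null}
plugin_root="$(mktemp -d)/deploy-tools"
mkdir -p "$plugin_root/hooks"

# scripts/notify.sh is hypothetical.
# First entry: exec form (assumed shape), with the value substituted into args.
# Second entry: shell form, which reads the value from the hook's environment.
cat > "$plugin_root/hooks/hooks.json" <<'EOF'
{
  "hooks": {
    "PostToolUse": [
      {
        "matcher": "Write|Edit",
        "hooks": [
          {
            "type": "command",
            "command": "${CLAUDE_PLUGIN_ROOT}/scripts/notify.sh",
            "args": ["${user_config.api_endpoint}"]
          },
          {
            "type": "command",
            "command": "\"${CLAUDE_PLUGIN_ROOT}\"/scripts/notify.sh \"$CLAUDE_PLUGIN_OPTION_API_ENDPOINT\""
          }
        ]
      }
    ]
  }
}
EOF
```

A real plugin would keep only one of the two entries. In the shell form, the quoted variable expands to a single argument, so the shell doesn't re-parse the value as code.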

## Channels

`channels` declares the message channels a plugin provides, such as a bridge to a chat app. When you declare one, Claude Code can prompt for the channel's configuration when the plugin is enabled. For how the server injects messages, see the [channels reference](/docs/en/channels-reference#package-as-a-plugin).

Each entry is a strict object bound to one of the plugin's MCP servers, with these fields:

| Field | Required | Description |
| :- | :- | :- |
| `server` | Yes | Key of the MCP server in this plugin's `mcpServers` that the channel binds to |
| `displayName` | No | Name shown in the configuration dialog title. Defaults to the server name |
| `userConfig` | No | Options to prompt for, in the same shape as [top-level `userConfig`](#user-configuration). Saved values substitute into `${user_config.KEY}` references in the server's `env` |

This manifest excerpt binds a channel to the plugin's `telegram` MCP server and prompts for a bot token, which Claude Code substitutes into the server's `env`:

```json theme={null}
{
  "mcpServers": {
    "telegram": {
      "command": "node",
      "args": ["${CLAUDE_PLUGIN_ROOT}/server.js"],
      "env": { "BOT_TOKEN": "${user_config.bot_token}" }
    }
  },
  "channels": [
    {
      "server": "telegram",
      "displayName": "Telegram",
      "userConfig": {
        "bot_token": {
          "type": "string",
          "title": "Bot token",
          "description": "Telegram bot token",
          "sensitive": true
        }
      }
    }
  ]
}
```
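
The substitution into `env` can be modeled as follows. This is a sketch of the described behavior, not Claude Code's implementation: the `substituteUserConfig` helper and the token value are hypothetical:

```javascript theme={null}
// Hypothetical model: replace each ${user_config.KEY} with its saved value.
function substituteUserConfig(env, saved) {
  // Keys contain only letters, digits, and underscores, and can't start with a digit.
  const reference = /\$\{user_config\.([A-Za-z_][A-Za-z0-9_]*)\}/g;
  return Object.fromEntries(
    Object.entries(env).map(([name, value]) => [
      name,
      value.replace(reference, (match, key) => saved[key]),
    ]),
  );
}

const serverEnv = substituteUserConfig(
  { BOT_TOKEN: "${user_config.bot_token}" },
  { bot_token: "example-token" }, // Hypothetical saved value.
);
console.log(serverEnv.BOT_TOKEN); // example-token
```

A Node.js `server.js` then reads the result from `process.env.BOT_TOKEN`.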

## Environment variables

To refer to a plugin's files, its data, or the project, use these path variables in the [fields that resolve them](#where-each-variable-resolves):

| Variable | Resolves to | Use it for |
| :- | :- | :- |
| `${CLAUDE_PLUGIN_ROOT}` | Absolute path of the plugin's installed version | Scripts, binaries, and config files bundled with the plugin |
| `${CLAUDE_PLUGIN_DATA}` | `~/.claude/plugins/data/<id>/`, created on first reference and kept across plugin updates. `<id>` is the plugin identifier with every character other than a letter, digit, `_`, or `-` replaced by `-` | Installed dependencies such as `node_modules`, generated code, and caches |
| `${CLAUDE_PROJECT_DIR}` | The project root | Project-local scripts and config files |
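
The `<id>` rule for the data directory can be sketched as follows. The `pluginDataDir` helper, the plugin identifier, and the home directory are hypothetical, and the sketch assumes that "letter" means an ASCII letter:

```javascript theme={null}
const os = require("node:os");
const path = require("node:path");

// Hypothetical helper that applies the <id> replacement rule.
function pluginDataDir(pluginId, home = os.homedir()) {
  // Assumption: only ASCII letters count as letters.
  const id = pluginId.replace(/[^A-Za-z0-9_-]/g, "-");
  return path.join(home, ".claude", "plugins", "data", id);
}

// Hypothetical identifier and home directory. The @ becomes a hyphen.
console.log(pluginDataDir("deploy-tools@example-marketplace", "/home/you"));
// On Linux or macOS: /home/you/.claude/plugins/data/deploy-tools-example-marketplace
```

This is useful for finding the directory by hand. Inside a plugin, reference `${CLAUDE_PLUGIN_DATA}` rather than rebuilding the path.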

To keep files across updates, write them to the `${CLAUDE_PLUGIN_DATA}` directory, because the `${CLAUDE_PLUGIN_ROOT}` path [changes when the plugin updates](/docs/en/plugins/loading#find-plugins-on-disk).

By default, Claude Code deletes the `${CLAUDE_PLUGIN_DATA}` directory when you uninstall the plugin's last remaining installation. For `--keep-data` and the other cases where the directory is kept, see [plugin uninstall](/docs/en/plugins/cli-reference#plugin-uninstall).
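
As a sketch of keeping `node_modules` across updates, a hook script can install dependencies into the data directory only when the bundled `package.json` changes. It assumes the plugin ships a `package.json` at its root and that `npm` is on a POSIX `PATH`; both helper names are hypothetical:

```javascript theme={null}
const fs = require("node:fs");
const path = require("node:path");
const { execFileSync } = require("node:child_process");

// Hypothetical helper: true on first run, or when an update changed package.json.
function manifestChanged(root, data) {
  const installed = path.join(data, "package.json");
  if (!fs.existsSync(installed)) return true;
  const bundled = path.join(root, "package.json");
  return !fs.readFileSync(bundled).equals(fs.readFileSync(installed));
}

// Hypothetical helper: installs into the data directory, which survives updates.
function installDependencies(root, data) {
  const installed = path.join(data, "package.json");
  fs.mkdirSync(data, { recursive: true });
  fs.copyFileSync(path.join(root, "package.json"), installed);
  try {
    // Assumption: npm is on PATH. Only its stderr is shown.
    execFileSync("npm", ["install"], { cwd: data, stdio: ["ignore", "ignore", "inherit"] });
  } catch (error) {
    fs.rmSync(installed); // Remove the copy so the next run retries.
    throw error;
  }
}

// Hook processes receive both variables in their environment.
const { CLAUDE_PLUGIN_ROOT: root, CLAUDE_PLUGIN_DATA: data } = process.env;
if (root && data && manifestChanged(root, data)) {
  installDependencies(root, data);
}
```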

### Where each variable resolves

In each plugin component, `${...}` references resolve inline in specific fields, and some components also receive the variables in their process environment:

| Plugin component | Fields where `${...}` resolves | Exported to the process |
| :- | :- | :- |
| Hook commands | Anywhere in `command` and `args` | `CLAUDE_PLUGIN_ROOT`, `CLAUDE_PLUGIN_DATA`, `CLAUDE_PROJECT_DIR`, and `CLAUDE_PLUGIN_OPTION_<KEY>` |
| Monitor commands | Anywhere in `command` | Not exported |
| MCP `stdio` servers | `command`, `args`, `env` | `CLAUDE_PLUGIN_ROOT`, `CLAUDE_PLUGIN_DATA`, `CLAUDE_PROJECT_DIR` |
| MCP `http`, `sse`, `ws` servers | `url`, `headers`, `headersHelper` | Not applicable to the server. The `headersHelper` process receives `CLAUDE_PLUGIN_ROOT` |
| LSP servers | `command`, `args`, `env`, `workspaceFolder` | `CLAUDE_PLUGIN_ROOT`, `CLAUDE_PLUGIN_DATA`, `CLAUDE_PROJECT_DIR` |
| Skill, command, and agent content | Anywhere in the Markdown body | Not applicable |

The variables aren't present in the environment of commands Claude runs through the Bash tool, whether in the main session or in a subagent. In skill, command, and agent content, write the `${...}` reference in the Markdown body instead, and Claude Code substitutes the path inline when it loads the content.
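
A script that runs from both a hook and a monitor or skill can't rely on the environment alone. In this minimal sketch, the script takes the path as an argument and falls back to the environment. The `scripts/report.js` name and the `resolveDataDir` helper are hypothetical:

```javascript theme={null}
// Hypothetical script: scripts/report.js

// Prefer a path substituted inline into the command, as in a monitor or skill.
// Fall back to the variable that hook processes receive in their environment.
function resolveDataDir(args, env) {
  return args[0] ?? env.CLAUDE_PLUGIN_DATA;
}

const dataDir = resolveDataDir(process.argv.slice(2), process.env);
console.log(dataDir ? `Using ${dataDir}` : "No data directory was provided");
```

A monitor command or a skill body would pass the path explicitly, as in `node "${CLAUDE_PLUGIN_ROOT}"/scripts/report.js "${CLAUDE_PLUGIN_DATA}"`.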

### Quoting and path separators

Keep each substituted path a single argument:

* **Hook commands**: use [exec form](/docs/en/hooks#exec-form-and-shell-form) with `args` so each path is one argument with no quoting
* **Shell-form hooks and monitor commands**: wrap the variable in double quotes so a path with spaces stays one word

If you leave one of these variables outside quotes in a shell-form command in a hooks file, `claude plugin validate` warns about it unless the hook sets [`shell`](/docs/en/hooks#command-hook-fields) to `"powershell"`.
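
To see what the quotes change, this sketch counts the words a POSIX shell produces from a path that contains a space. The install path and the `countWords` helper are hypothetical, and it assumes `sh` is on `PATH`:

```javascript theme={null}
const { execFileSync } = require("node:child_process");

// Hypothetical helper: `set --` splits the text into words and $# counts them.
function countWords(commandText) {
  const script = `set -- ${commandText}; echo $#`;
  return Number(execFileSync("sh", ["-c", script], { encoding: "utf8" }).trim());
}

// Hypothetical install path that contains a space.
const root = "/home/you/My Plugins/deploy-tools";

console.log(countWords(`${root}/scripts/process.sh`)); // 2
console.log(countWords(`"${root}"/scripts/process.sh`)); // 1
```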

This shell-form hook runs a script bundled with the plugin:

```json theme={null}
{
  "hooks": {
    "PostToolUse": [
      {
        "hooks": [
          {
            "type": "command",
            "command": "\"${CLAUDE_PLUGIN_ROOT}\"/scripts/process.sh"
          }
        ]
      }
    ]
  }
}
```
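
For comparison, this sketch prints an exec-form version of the same hook. It assumes that exec form names the executable in `command` and its arguments in `args`, and that `process.sh` runs under `bash`; check the [exec form](/docs/en/hooks#exec-form-and-shell-form) reference for the exact rules:

```javascript theme={null}
// Assumption: `command` is the executable and each `args` item is one argument.
const hooksConfig = {
  hooks: {
    PostToolUse: [
      {
        hooks: [
          {
            type: "command",
            command: "bash", // Assumption: process.sh is a bash script.
            // One array item per argument, so the path needs no inner quotes.
            args: ["${CLAUDE_PLUGIN_ROOT}/scripts/process.sh"],
          },
        ],
      },
    ],
  },
};

// Print the JSON to paste into hooks/hooks.json.
console.log(JSON.stringify(hooksConfig, null, 2));
```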

On Windows, most substituted paths use forward slashes, as in `C:/Users/you/...`. They keep their native backslashes in an [exec-form hook](/docs/en/hooks#exec-form-and-shell-form) and in a hook that runs through PowerShell, which is the default shell on Windows when Git Bash isn't installed.
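
If a script compares or stores these paths, it can normalize them first. A minimal sketch, with a hypothetical `toForwardSlashes` helper and a made-up path:

```javascript theme={null}
// Hypothetical helper. It changes Windows paths only, because a backslash
// is a legal filename character on Linux and macOS.
function toForwardSlashes(filePath, platform = process.platform) {
  return platform === "win32" ? filePath.replace(/\\/g, "/") : filePath;
}

// Hypothetical path in the form an exec-form hook receives on Windows.
console.log(toForwardSlashes("C:\\Users\\you\\plugin", "win32")); // C:/Users/you/plugin
```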

## Standard layout

Each component type has a default location under the plugin root, used when the manifest doesn't point elsewhere.

| Component | Default location | Contents |
| :- | :- | :- |
| Manifest | `.claude-plugin/plugin.json` | Plugin metadata and configuration. Optional |
| Skills | `skills/` | One `<name>/SKILL.md` per skill. A plugin with `SKILL.md` at its root, no `skills/`, and no `skills` key loads as a single skill |
| Commands | `commands/` | Flat Markdown command files. Prefer `skills/` for new plugins |
| Agents | `agents/` | Agent Markdown files. Subfolders are part of the [agent name](/docs/en/plugins/components#agents) |
| Hooks | `hooks/hooks.json` | Hook configuration |
| MCP servers | `.mcp.json` | MCP server definitions |
| LSP servers | `.lsp.json` | LSP server configurations |
| Output styles | `output-styles/` | Output style Markdown files |
| Workflows | `workflows/` | Workflow `.js` files |
| Themes | `themes/` | Theme JSON files |
| Monitors | `monitors/monitors.json` | The monitors array |
| Executables | `bin/` | Files here are on the Bash tool's `PATH` while the plugin is enabled, so Claude runs them as bare commands. claude.ai and Cowork don't install a plugin that has this directory, including one you [distribute through claude.ai organization settings](https://claude.com/docs/plugins/org-sync#keep-executables-out-of-the-top-level-bin-directory) |

A plugin that uses the default locations, plus a `scripts/` folder that its hooks call, is laid out like this:

```text theme={null}
deploy-tools/
├── .claude-plugin/
│   └── plugin.json
├── skills/
│   └── deploy/
│       └── SKILL.md
├── commands/
│   └── status.md
├── agents/
│   └── reviewer.md
├── hooks/
│   └── hooks.json
├── monitors/
│   └── monitors.json
├── output-styles/
│   └── terse.md
├── themes/
│   └── dracula.json
├── workflows/
│   └── release-audit.js
├── bin/
│   └── deploy-tool
├── scripts/
│   └── format.sh
├── .mcp.json
└── .lsp.json
```

To click through this layout and read what each file does, open the [plugin explorer](/docs/en/plugins/components#explore-the-plugin-directory).

A `CLAUDE.md` at the plugin root isn't loaded as context, and `claude plugin validate` warns when it finds one. To include instructions that load into Claude's context, put them in a skill.
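
The layout rules can be sketched as a quick check of a plugin directory. This is a rough model with hypothetical helper names; it only tests whether paths exist, ignores manifest overrides of the default locations, and doesn't replace `claude plugin validate`:

```javascript theme={null}
const fs = require("node:fs");
const path = require("node:path");

// Default locations from the standard layout table.
const DEFAULT_LOCATIONS = {
  manifest: ".claude-plugin/plugin.json",
  skills: "skills",
  commands: "commands",
  agents: "agents",
  hooks: "hooks/hooks.json",
  mcpServers: ".mcp.json",
  lspServers: ".lsp.json",
  outputStyles: "output-styles",
  workflows: "workflows",
  themes: "themes",
  monitors: "monitors/monitors.json",
  executables: "bin",
};

const exists = (root, relative) => fs.existsSync(path.join(root, relative));

// Hypothetical helper: lists the components whose default location exists.
function findComponents(root) {
  return Object.keys(DEFAULT_LOCATIONS).filter((name) => exists(root, DEFAULT_LOCATIONS[name]));
}

// Hypothetical helper: root SKILL.md, no skills/ directory, and no skills key.
function loadsAsSingleSkill(root, manifest = {}) {
  return exists(root, "SKILL.md") && !exists(root, "skills") && !("skills" in manifest);
}

const pluginRoot = process.argv[2] ?? process.cwd();
console.log(findComponents(pluginRoot));
if (exists(pluginRoot, "CLAUDE.md")) {
  console.warn("CLAUDE.md isn't loaded as context. Move the instructions into a skill.");
}
```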

## Marketplace entries and the manifest

A [marketplace entry](/docs/en/plugins/marketplace-reference) accepts [its own fields](/docs/en/plugins/marketplace-reference#plugin-entries), including `strict`, and every field on this page except the [directory listing fields](#directory-listing-fields).

The `strict` field decides whether the entry may add components to a plugin that has its own `plugin.json`. It defaults to `true`.

### How entry fields combine with `plugin.json`

The entry either serves as the manifest, adds components to it, or conflicts with it:

* **No `plugin.json`**: the entry is the manifest, regardless of the `strict` field. Write the entry's `hooks` field as an inline object. If you write a file path or array instead, the `/plugin` **Errors** tab shows an error such as `not yet supported in a marketplace entry`
* **`plugin.json` present, `strict` unset or `true`**: Claude Code loads the manifest and appends the entry's `commands`, `agents`, `skills`, `outputStyles`, and `themes` to it. For `hooks`, the entry's matchers for an event replace the manifest's matchers for that event. Events that only the manifest declares keep their matchers
* **`plugin.json` present, `strict: false`**: an entry that declares any of `commands`, `agents`, `skills`, `hooks`, `outputStyles`, or `themes` is a conflict, and the plugin fails to load with `Plugin <name> has conflicting manifests`
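
The three cases can be sketched as one function. This is a model of the rules, not Claude Code's implementation: `combine` and the sample values are hypothetical, and it handles only the array form of the component fields and `hooks` as an inline object keyed by event:

```javascript theme={null}
const APPENDED_KEYS = ["commands", "agents", "skills", "outputStyles", "themes"];
const COMPONENT_KEYS = [...APPENDED_KEYS, "hooks"];

// Hypothetical model of how an entry combines with plugin.json.
function combine(manifest, entry) {
  // No plugin.json: the entry is the manifest.
  if (!manifest) return entry;

  // strict: false: any component field in the entry is a conflict.
  if (entry.strict === false) {
    if (COMPONENT_KEYS.some((key) => key in entry)) {
      throw new Error("Plugin <name> has conflicting manifests");
    }
    return manifest;
  }

  // strict unset or true. This sketch handles only the array form of these fields.
  const merged = { ...manifest };
  for (const key of APPENDED_KEYS) {
    if (key in entry) merged[key] = [...(manifest[key] ?? []), ...entry[key]];
  }
  // Entry events replace manifest events of the same name; others are kept.
  if (entry.hooks) merged.hooks = { ...manifest.hooks, ...entry.hooks };
  return merged;
}

// Hypothetical values; the strings in hooks stand in for matcher objects.
const result = combine(
  { agents: ["./a.md"], hooks: { PostToolUse: ["old"], Stop: ["kept"] } },
  { name: "deploy-tools", agents: ["./b.md"], hooks: { PostToolUse: ["new"] } },
);
console.log(JSON.stringify(result));
// {"agents":["./a.md","./b.md"],"hooks":{"PostToolUse":["new"],"Stop":["kept"]}}
```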

When a [marketplace entry whose `source` is the marketplace root](/docs/en/plugins/marketplace-reference) lists specific `skills` subdirectories, only those subdirectories load, and the plugin's default `skills/` directory isn't scanned. By contrast, a `skills` key in the manifest [adds to the default](#how-each-key-combines-with-its-default-location).
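
A minimal sketch of this difference, assuming the marketplace root is written as `"./"`, `skills` values are arrays, and `strict` is unset. The `skillDirs` helper and the paths are hypothetical:

```javascript theme={null}
// Hypothetical model: which skill directories load for a plugin.
function skillDirs(entry, manifest = {}) {
  // Assumption: a source of "./" means the marketplace root.
  if (entry.source === "./" && entry.skills?.length) {
    return entry.skills; // Only the listed subdirectories load.
  }
  // Otherwise, manifest and entry values add to the default directory.
  return ["./skills", ...(manifest.skills ?? []), ...(entry.skills ?? [])];
}

// Hypothetical paths.
console.log(skillDirs({ source: "./", skills: ["./skills/deploy"] }).join(", "));
// ./skills/deploy
console.log(skillDirs({ source: "./plugins/deploy-tools" }, { skills: ["./extra"] }).join(", "));
// ./skills, ./extra
```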

### Metadata precedence

Some metadata fields have a fixed precedence regardless of `strict`:

* **`defaultEnabled` and display fields**: the entry's `defaultEnabled` and its [display fields](/docs/en/plugins/marketplace-reference#entry-and-plugin-json) such as `displayName` override the manifest's
* **`version`**: the manifest's `version` overrides the entry's
* **`name`**: when the entry lists the plugin under a different `name` than the manifest, `enabledPlugins` uses the entry name, and components are namespaced under the manifest name
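
These precedence rules can be sketched as follows. The `resolveMetadata` helper, its last two output keys, and the sample values are hypothetical, and the sketch assumes the other source's value applies when the preferred one is unset:

```javascript theme={null}
// Hypothetical model. Assumption: an unset field falls back to the other source.
function resolveMetadata(manifest, entry) {
  return {
    // The entry wins. `??` keeps an explicit false.
    defaultEnabled: entry.defaultEnabled ?? manifest.defaultEnabled,
    displayName: entry.displayName ?? manifest.displayName,
    // The manifest wins.
    version: manifest.version ?? entry.version,
    // Each name serves a different purpose. These keys are illustrative.
    enabledPluginsName: entry.name,
    componentNamespace: manifest.name,
  };
}

// Hypothetical manifest and entry.
const metadata = resolveMetadata(
  { name: "deploy-tools", version: "2.0.0", displayName: "Deploy", defaultEnabled: true },
  { name: "deploy", version: "1.0.0", defaultEnabled: false },
);
console.log(metadata.version, metadata.defaultEnabled, metadata.componentNamespace);
// 2.0.0 false deploy-tools
```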

For the full precedence table, see [Strict mode](/docs/en/plugins/marketplace-reference).

## Next steps

* [Add components to a plugin](/docs/en/plugins/components): what each component does at runtime, with an example that validates
* [Marketplace reference](/docs/en/plugins/marketplace-reference): the entry fields a marketplace can set for your plugin
* [Plugin commands reference](/docs/en/plugins/cli-reference#plugin-validate): `claude plugin validate` flags and output
* [Troubleshoot plugins](/docs/en/plugins/troubleshooting#claude-plugin-validate-reports-errors): validation messages with their fixes