# Marketplace reference
Source: https://code.claude.com/docs/en/plugins/marketplace-reference

Reference for marketplace.json fields, plugin entries, and the plugin and marketplace source objects, with where each is valid.

`marketplace.json` is the file that defines a plugin marketplace. It contains the marketplace's name, its owner, and one entry per plugin. Each entry's plugin source says where Claude Code fetches that plugin from.

A marketplace source is a separate object that says where Claude Code fetches the marketplace file itself. You write one in settings, or Claude Code builds one when you run `claude plugin marketplace add`.

This reference is for marketplace maintainers who need an exact field name or value, and for administrators who need to know which `source` values are valid in [`extraKnownMarketplaces`](/docs/en/settings-reference#extraknownmarketplaces), [`strictKnownMarketplaces`](/docs/en/settings-reference#strictknownmarketplaces), and [`blockedMarketplaces`](/docs/en/plugins/org#restrict-what-users-can-install).

> [!NOTE]
>
> These cases are covered on other pages:
>
> * **Building or hosting a marketplace**: see [Create a marketplace](/docs/en/plugins/create-marketplace) and [Host and maintain a marketplace](/docs/en/plugins/host-marketplace)
> * **Allowlist and blocklist recipes**: see [Manage plugins for your organization](/docs/en/plugins/org)

You can look up the marketplace file, sources, and validation output in these sections:

* **The marketplace file**: [Top-level fields](#top-level-fields) and [Plugin entries](#plugin-entries)
* **An entry's `source`**: [Plugin sources](#plugin-sources)
* **A `source` object in settings**: [Marketplace sources](#marketplace-sources)
* **Output from [`claude plugin validate <path>`](/docs/en/plugins/cli-reference)**: [Validation messages](#validation-messages)

## Marketplace file

Save the marketplace file at `.claude-plugin/marketplace.json` in your marketplace's directory.

The directory that contains `.claude-plugin/` is called the marketplace root, and every relative plugin source resolves from it, not from `.claude-plugin/`.

A user can register only one marketplace per `name`, so two marketplaces with the same name can't be registered at once.

Claude Code ignores an unknown top-level or plugin-entry key rather than rejecting it, so a misspelled key loads without an error and has no effect. `claude plugin validate` reports each unknown key as a warning.

### Reserved names

You can't give your marketplace any of the following names:

* **Official marketplace names**: `claude-code-marketplace`, `claude-code-plugins`, `claude-plugins-official`, `anthropic-marketplace`, `anthropic-plugins`, `agent-skills`, `anthropic-agent-skills`, `life-sciences`, `knowledge-work-plugins`, `claude-for-legal`, `claude-for-financial-services`, `financial-services-plugins`, `first-party-plugins`, and `claude-tag-plugins`. Reserved unless the marketplace comes from a `github` or `git` [marketplace source](#marketplace-sources) under `github.com/anthropics/`.
* **Community marketplace names**: `claude-community`, `claude-plugins-community`, and `healthcare`. Reserved under the same rule as the official names.
* **Plugin directory names**: `anthropic-plugin-directory` and `claude-plugin-directory`. Reserved under the same rule as the official names.
* **Names that impersonate an official marketplace**: names such as `official-claude-plugins` or `claude-plugins-v2`, and any name containing a non-ASCII character. The error is `Marketplace name impersonates an official Anthropic/Claude marketplace`. A control or bidirectional-formatting character in a name also reports `Marketplace name cannot contain control or bidirectional-formatting characters`. A marketplace already registered under such a name stops loading, along with its plugins.
* **Another spelling of a reserved name**: a name that differs from a reserved name only by a trailing dot, or by a symbol other than an underscore in place of a hyphen, so `claude.code.plugins` counts as `claude-code-plugins`. Adding the marketplace fails with [`is another spelling of "<reserved>", a reserved marketplace name`](/docs/en/errors#marketplace-name-is-another-spelling-of-a-reserved-name), and a marketplace already registered under one stops loading. This check requires Claude Code v2.1.280 or later.
* **Names Claude Code uses for plugins that don't come from a marketplace**: `inline` for plugins loaded with [`--plugin-dir`](/docs/en/plugins/cli-reference#flags-that-load-a-plugin-for-one-session), `builtin` for built-in plugins, `skills-dir` for plugins auto-loaded from [`.claude/skills/`](/docs/en/skills), and `synced` for plugins synced from your claude.ai account. `claude-plugin-test` is also reserved. `skills-dir` also appears as `{"source": "skills-dir"}` in `strictKnownMarketplaces` and `blockedMarketplaces`, described under [Source values valid only in policy lists](#source-values-valid-only-in-policy-lists).
* **Member names that every JavaScript object has**: `constructor`, `hasOwnProperty`, `isPrototypeOf`, `propertyIsEnumerable`, `toLocaleString`, `toString`, and `valueOf`. `claude plugin marketplace add` refuses a marketplace that uses one with [`Claude Code reserves this name and cannot register a marketplace under it`](/docs/en/plugins/troubleshooting#claude-code-reserves-this-name). This check requires Claude Code v2.1.296 or later.
* **Names starting with `claudeai-`**: reserved for marketplaces hosted on claude.ai. `claude plugin marketplace add` refuses any other marketplace that uses one with `Cannot add marketplace "<name>": names starting with "claudeai-" are reserved for marketplaces hosted on claude.ai`.
* **The download folder of a registered GitHub marketplace, `<owner>-<repo>`**: Claude Code downloads a marketplace added from a `github` source such as `acme/x-tools` through a folder named `acme-x-tools`, whatever that marketplace's own `name` is. While that marketplace is registered under a name other than `acme-x-tools`, `claude plugin marketplace add` refuses a different marketplace named `acme-x-tools` after downloading it, and reports `Can't use the marketplace name "acme-x-tools"`. This check requires Claude Code v2.1.290 or later.
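
The alternate-spelling rule is the least obvious one in the list, so the sketch below approximates it. The function `alternate_spelling_of` is a hypothetical helper, not Claude Code's own check. It assumes that one trailing dot is dropped and that every character other than an ASCII letter, digit, or underscore counts as a symbol standing in for a hyphen.

```python
import re

# A subset of the reserved names listed above.
RESERVED = {"claude-code-plugins", "claude-community", "agent-skills"}


def alternate_spelling_of(name):
    """Hypothetical helper: return the reserved name that `name` respells, or None."""
    if name in RESERVED:
        return None  # An exact match is the reserved name itself, not a respelling.
    # Assumption: a single trailing dot is dropped before comparing.
    candidate = name[:-1] if name.endswith(".") else name
    # Assumption: anything but a letter, digit, or underscore stands in for a hyphen.
    candidate = re.sub(r"[^A-Za-z0-9_]", "-", candidate)
    return candidate if candidate in RESERVED else None


print(alternate_spelling_of("claude.code.plugins"))  # claude-code-plugins
print(alternate_spelling_of("agent-skills."))  # agent-skills
print(alternate_spelling_of("agent_skills"))  # None
```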

When a registered marketplace stops loading because its name imitates an official one, `claude plugin list` and `/plugin` report `Claude Code refuses the marketplace name "<name>"` and tell you to remove the marketplace. Removing it also uninstalls its plugins and deletes their data, options, and secrets [where it can](/docs/en/plugins/cli-reference#plugin-marketplace-remove). This message, which names the refused marketplace, requires Claude Code v2.1.282 or later.

If a settings file declares the marketplace inline, the message tells you to rename its entry before you remove the old name. For the steps, see [Claude Code refuses the marketplace name](/docs/en/errors#claude-code-refuses-the-marketplace-name). In Claude Code v2.1.292 or later, the message itself lists those steps.

## Top-level fields

The table lists every key Claude Code reads from `marketplace.json`. `name`, `owner`, and `plugins` are required.

| Field | Type | Description |
| :- | :- | :- |
| `name` | string | Marketplace identifier: letters, digits, `.`, `_`, and `-`, starting with a letter or digit, and no `..`. `claude plugin validate` rejects any other name, because Claude Code [can't install plugins from a marketplace with such a name](/docs/en/plugins/troubleshooting#cannot-install-plugins-from-a-marketplace-with-this-name). Users type the name after `@` in a [plugin id](/docs/en/plugins/loading#find-where-a-plugin-came-from) such as `my-plugin@my-marketplace` when they install a plugin. See [Reserved names](#reserved-names) |
| `owner` | object | Maintainer information. `name` is required; `email` and `url` are optional |
| `plugins` | array | [Plugin entries](#plugin-entries). Each entry is validated on its own, so one invalid entry doesn't fail the marketplace |
| `$schema` | string | JSON Schema URL for editor autocomplete. Ignored at load time |
| `description` | string | Marketplace description shown to users. `claude plugin validate` warns when it's missing |
| `version` | string | Marketplace manifest version |
| `metadata.description`, `metadata.version` | string | Alternate location for `description` and `version` |
| `metadata.pluginRoot` | string | Directory that bare plugin source names resolve under. See [Relative path plugin source](#relative-path-plugin-source) |
| `forceRemoveDeletedPlugins` | boolean | When `true`, a plugin you remove from `plugins` is uninstalled on users' machines, with exceptions. See [Host and maintain a marketplace](/docs/en/plugins/host-marketplace#rename-or-remove-a-plugin) |
| `allowCrossMarketplaceDependenciesOn` | array of strings | Marketplace names whose plugins may be installed as dependencies. See [Depend on a plugin from another marketplace](/docs/en/plugins/dependencies#depend-on-a-plugin-from-another-marketplace) |
| `renames` | object | Map from a former plugin `name` to its current name, or to `null` for a plugin you removed. See [Host and maintain a marketplace](/docs/en/plugins/host-marketplace#migrate-users-with-a-renames-map) |
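
As a minimal sketch, the script below builds a small `marketplace.json` from these fields and applies a few of the table's rules to it. The owner name, description, and renamed plugins are placeholders. The function `check_top_level` and its messages are hypothetical, assume "letters" means ASCII letters, and don't replace `claude plugin validate`.

```python
import json
import re

# Assumption: "letters" in the name rule means ASCII letters.
NAME = re.compile(r"[A-Za-z0-9][A-Za-z0-9._-]*")
REQUIRED = ("name", "owner", "plugins")
KNOWN = set(REQUIRED) | {
    "$schema", "description", "version", "metadata", "renames",
    "forceRemoveDeletedPlugins", "allowCrossMarketplaceDependenciesOn",
}

# Placeholder values for illustration.
marketplace = {
    "name": "my-marketplace",
    "owner": {"name": "Platform Team"},
    "description": "Internal developer plugins",
    "plugins": [{"name": "formatter", "source": "./plugins/formatter"}],
    # None serializes to null, which marks a removed plugin.
    "renames": {"fmt": "formatter", "old-linter": None},
}


def check_top_level(manifest):
    """Hypothetical helper: return (errors, warnings) for a few top-level rules."""
    errors = [f"missing {key}" for key in REQUIRED if key not in manifest]
    if "name" in manifest:
        name = manifest["name"]
        if not NAME.fullmatch(name) or ".." in name:
            errors.append("invalid name")
    if "owner" in manifest and "name" not in manifest["owner"]:
        errors.append("missing owner.name")
    # Unknown keys are warnings, not errors, because Claude Code ignores them.
    warnings = [f"unknown key {key}" for key in manifest if key not in KNOWN]
    return errors, warnings


print(json.dumps(marketplace, indent=2))
print(check_top_level(marketplace))  # ([], [])
print(check_top_level({**marketplace, "descripton": "x"}))  # ([], ['unknown key descripton'])
```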

## Plugin entries

Each object in the top-level `plugins` array of `marketplace.json` names a plugin and says where to fetch it. `name` and `source` are required.

Apart from the [directory listing fields](/docs/en/plugins/manifest-reference#directory-listing-fields), an entry also accepts every [`plugin.json` field](/docs/en/plugins/manifest-reference), such as `description`, `version`, `author`, `commands`, and `hooks`. For when those fields apply, see [How an entry combines with plugin.json](#entry-and-plugin-json).

The table lists the entry's own fields and the manifest fields whose meaning changes in an entry.

| Field | Type | Description |
| :- | :- | :- |
| `name` | string | Plugin identifier: letters, digits, `.`, `_`, and `-`, starting with a letter or digit. `claude plugin validate` rejects any other name, because Claude Code can't install a plugin under it. Users type the name before `@` when they install, even when the plugin's own `plugin.json` sets a different `name` |
| `source` | string or object | Where to fetch the plugin. See [Plugin sources](#plugin-sources) |
| `description` | string | Shown in [`/plugin`](/docs/en/plugins/install) listings and details |
| `version` | string | Version string for the plugin. When `plugin.json` also sets `version`, `plugin.json` takes precedence and `claude plugin validate` warns. See [Plugin loading reference](/docs/en/plugins/loading) |
| `category` | string | Free-form category for organizing the catalog |
| `tags` | array of strings | Free-form tags for search |
| `strict` | boolean | Default `true`. Whether `plugin.json` is the definitive source for the plugin's components. See [Strict mode](#strict-mode) |
| `relevance` | object | Signals that tell Claude Code when to suggest the plugin. See [Recommend plugins for your org](/docs/en/plugins/relevance) |
| `dependencies` | array | Plugins that must be enabled for this one to work. Each item is `"name"`, `"name@marketplace"`, or an object. See [Plugin dependencies](/docs/en/plugins/dependencies) |
| `engines` | object | The Claude Code versions that the plugin works on, as a [semver range](https://github.com/npm/node-semver#ranges) under the `claude-code` key, such as `"engines": { "claude-code": ">=2.1.400" }`. Requires Claude Code v2.1.323 or later. To keep the marketplace working on v2.0.15 through v2.1.75, omit `engines` from every entry. Those versions reject the whole `marketplace.json` when any entry has the field |
| `defaultEnabled` | boolean | Default `true`. Whether the plugin starts enabled when the user hasn't set it in [`enabledPlugins`](/docs/en/settings-reference#enabledplugins). The entry value takes precedence over `plugin.json` |
| `displayName` | string | Human-readable name shown in the UI. When neither the entry nor the plugin's `plugin.json` sets one, users see the plugin's `name` |
| `metadata` | object | Free-form object for your own fields. Claude Code doesn't read it |
| `headers` | object | HTTP headers Claude Code sends when it downloads this entry's [archive](#archive-plugin-source). A header set here replaces a header of the same name from the marketplace source's [`headers`](#fields-by-type). Requires Claude Code v2.1.238 or later |
| `headersHelper` | string | Command that prints this entry's archive-download headers as one JSON object, for a credential that expires. The entry must also set [`"strict": false`](#strict-mode). Requires Claude Code v2.1.238 or later. See [Authenticate archive downloads](/docs/en/plugins/host-marketplace#authenticate-archive-downloads) |
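
The sketch below shows an entry that uses several of these fields, and one way to picture how its `headers` override the marketplace source's. The header names, values, and `archive_headers` are hypothetical.

```python
import json

# Placeholder entry: the tags, dependency names, and header are illustrative.
entry = {
    "name": "formatter",
    "source": {
        "source": "archive",
        "url": "https://artifacts.example.com/formatter-2.0.0.zip",
    },
    "category": "code-quality",
    "tags": ["format", "lint"],
    "dependencies": ["base-tools", "shared-config@other-marketplace"],
    "headers": {"X-Team": "formatter"},
}


def archive_headers(source_headers, entry_headers):
    """Hypothetical helper: entry headers replace same-named source headers."""
    overridden = set(entry_headers)
    merged = {
        name: value
        for name, value in source_headers.items()
        if name not in overridden
    }
    merged.update(entry_headers)
    return merged


# Placeholder marketplace source headers.
source_headers = {"X-Team": "platform", "X-Env": "prod"}
print(json.dumps(archive_headers(source_headers, entry["headers"])))
# {"X-Env": "prod", "X-Team": "formatter"}
```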

### How an entry combines with plugin.json

The entry's fields apply differently to a fetched plugin that has its own `.claude-plugin/plugin.json` and to one that doesn't:

* **No `plugin.json`**: the entry is the manifest regardless of `strict`. Entry fields such as [`mcpServers`, `lspServers`, `userConfig`, and `channels`](/docs/en/plugins/manifest-reference) apply.
* **`plugin.json` present**: `plugin.json` is the manifest. [Strict mode](#strict-mode) decides whether the entry's six component fields, `commands`, `agents`, `skills`, `hooks`, `outputStyles`, and `themes`, are combined with it or rejected as a conflict. Declare `mcpServers`, `lspServers`, `userConfig`, and `channels` in `plugin.json` instead of the entry.

#### Hooks in an entry

Write the entry's `hooks` field as an inline object that maps hook event names to matcher arrays. If you write a file path or an array instead, Claude Code reports an error for the plugin, such as `not yet supported in a marketplace entry`. Put file-based hooks in the plugin's own [`hooks/hooks.json`](/docs/en/plugins/components) or `plugin.json`.
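
A minimal sketch of the accepted shape follows. The event name `PostToolUse`, the matcher, and the inner `type` and `command` keys are assumed from the general hooks format rather than defined on this page, and `hooks_are_inline` is a hypothetical helper that checks only the outer shape.

```python
import json

entry = {
    "name": "formatter",
    "source": "./plugins/formatter",
    # Assumption: the event name and matcher layout follow the general hooks format.
    "hooks": {
        "PostToolUse": [
            {
                "matcher": "Write|Edit",
                "hooks": [{"type": "command", "command": "echo formatted"}],
            }
        ]
    },
}


def hooks_are_inline(value):
    """Hypothetical helper: True for an object that maps event names to arrays."""
    return isinstance(value, dict) and all(
        isinstance(matchers, list) for matchers in value.values()
    )


print(json.dumps(entry, indent=2))
print(hooks_are_inline(entry["hooks"]))  # True
print(hooks_are_inline("./hooks/hooks.json"))  # False
```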

#### Display fields

Both the entry and the plugin's own `plugin.json` can set the display fields `displayName`, `description`, `author`, `homepage`, `repository`, `license`, and `keywords`. Users see these values in plugin listings and details, before and after install:

* For a field you set on the entry, users see the entry's value, even when `plugin.json` sets a different one.
* For a field the entry leaves unset, users see the `plugin.json` value.

Before install, Claude Code can read `plugin.json` only for entries with a [relative-path source](#relative-path-plugin-source), whose plugin files are inside the marketplace itself. For an entry with any other source type, users see only the entry's own fields until they install the plugin.
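
These precedence rules can be sketched as a lookup. The function `displayed` and the sample values are hypothetical, and the sketch treats any string `source` as a relative path.

```python
DISPLAY_FIELDS = (
    "displayName", "description", "author",
    "homepage", "repository", "license", "keywords",
)


def displayed(entry, plugin_json, installed):
    """Hypothetical helper: return the display fields a user would see."""
    # A string source is a relative path, so plugin.json is readable before install.
    is_relative = isinstance(entry["source"], str)
    readable = plugin_json if installed or is_relative else {}
    shown = {}
    for field in DISPLAY_FIELDS:
        if field in entry:
            shown[field] = entry[field]  # The entry's value wins.
        elif field in readable:
            shown[field] = readable[field]
    return shown


# Placeholder values for illustration.
entry = {
    "name": "formatter",
    "source": {"source": "github", "repo": "your-org/formatter"},
    "description": "Formats code",
}
plugin_json = {"description": "Formatter plugin", "license": "MIT"}

print(displayed(entry, plugin_json, installed=False))
# {'description': 'Formats code'}
print(displayed(entry, plugin_json, installed=True))
# {'description': 'Formats code', 'license': 'MIT'}
```

In this case the license appears only after install, so a field users should see while browsing belongs on the entry.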

### Strict mode

`strict` decides what happens when the fetched plugin has its own `plugin.json` and the entry also declares any of the [component fields](#entry-and-plugin-json): `commands`, `agents`, `skills`, `hooks`, `outputStyles`, or `themes`. With `strict: true`, the default, Claude Code appends the entry's component fields to `plugin.json`, except `hooks`, whose matchers replace the manifest's per event. With `strict: false`, an entry that declares any component field is a conflict, and the plugin fails to load. The table shows each combination of `strict`, `plugin.json`, and the entry's component fields.

| `strict` | `plugin.json` | Entry component fields | Result |
| :- | :- | :- | :- |
| any | absent | any | The entry is the manifest |
| `true`, the default | present | any | `plugin.json` is the authority. Claude Code appends the entry's component fields to it, except `hooks`, whose matchers [replace the manifest's per event](/docs/en/plugins/manifest-reference#how-entry-fields-combine-with-plugin-json) |
| `false` | present | none | `plugin.json` is the manifest, as with `true` |
| `false` | present | one or more | Conflict. The plugin fails to load with `Plugin <name> has conflicting manifests: both plugin.json and marketplace entry specify components` |
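
The four rows can be sketched as one function. The name `effective_components`, the event names, and the matcher strings are hypothetical. The sketch assumes that `hooks` is an inline object and that every other component field is an array.

```python
COMPONENTS = ("commands", "agents", "skills", "hooks", "outputStyles", "themes")


def effective_components(entry, plugin_json):
    """Hypothetical helper: return the component fields the plugin ends up with."""
    declared = {f: entry[f] for f in COMPONENTS if f in entry}
    if plugin_json is None:
        return declared  # No plugin.json: the entry is the manifest.
    result = {f: plugin_json[f] for f in COMPONENTS if f in plugin_json}
    if not entry.get("strict", True):
        if declared:
            raise ValueError(f"Plugin {entry['name']} has conflicting manifests")
        return result
    for field, value in declared.items():
        if field == "hooks":
            # The entry's matchers replace the manifest's, one event at a time.
            result[field] = {**result.get(field, {}), **value}
        else:
            # Assumption: the other component fields are arrays, so they append.
            result[field] = result.get(field, []) + value
    return result


# Placeholder events and matchers for illustration.
plugin_json = {
    "commands": ["./commands/format.md"],
    "hooks": {"EventA": ["manifest-a"], "EventB": ["manifest-b"]},
}
entry = {
    "name": "formatter",
    "commands": ["./commands/lint.md"],
    "hooks": {"EventB": ["entry-b"]},
}

merged = effective_components(entry, plugin_json)
print(merged["commands"])  # ['./commands/format.md', './commands/lint.md']
print(merged["hooks"])  # {'EventA': ['manifest-a'], 'EventB': ['entry-b']}
```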

## Plugin sources

A plugin entry's `source` says where Claude Code fetches that one plugin from. It's either a relative path string or an object whose own `source` key names the type, so an entry looks like `"source": { "source": "github", "repo": "your-org/formatter" }`.

The table lists each plugin source type and its fields.

| Type | Fields | Notes |
| :- | :- | :- |
| Relative path | the string itself | A directory inside the marketplace, resolved from the marketplace root. Must start with `./`, unless you write a [bare name under `metadata.pluginRoot`](#relative-path-plugin-source). `"."` on its own means the root itself |
| `github` | `repo`, `ref`, `sha` | GitHub repository in `owner/repo` form |
| `url` | `url`, `ref`, `sha` | Any git repository by URL |
| `git-subdir` | `url`, `path`, `ref`, `sha` | One subdirectory of a git repository, fetched with a sparse checkout |
| `npm` | `package`, `version`, `registry` | npm registry package or tarball link, fetched with your npm client and unpacked without running install scripts |
| `archive` | `url`, `sha256` | Zip archive over HTTPS |
| `command` | `command`, `timeout`, `mode` | Directory printed by a command Claude Code runs on the user's machine |

The names `url` and `github` are also [marketplace source](#marketplace-sources) types. As a marketplace source, `url` means a direct link to a `marketplace.json` file rather than a git repository. `git` exists only as a marketplace source. `npm` exists as both, although an `npm` marketplace source fails to load. `git-subdir`, `archive`, and `command` exist only as plugin sources.

Use a relative path for a plugin in a subdirectory of the marketplace repository itself. Use `git-subdir` for a subdirectory of some other repository.

`github`, `url`, and `git-subdir` sources share the `ref` and `sha` fields:

* **`ref`**: a branch or tag. Defaults to the repository's default branch.
* **`sha`**: a full 40-character lowercase commit SHA. When you set both `ref` and `sha`, Claude Code checks out `sha`. On most git hosts, including GitHub, GitLab, and Bitbucket, this means installation succeeds even if the branch or tag named by `ref` has since been deleted upstream, as long as the commit is still reachable from the repository. Some servers, such as AWS CodeCommit, don't support fetching commits by SHA. On those servers the `ref` must still exist and the pinned commit must be reachable from it.
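
The order of precedence between the two fields can be sketched as follows. The function `checkout_target` is a hypothetical helper, and returning `None` for the default branch is a convention of this sketch.

```python
import re

FULL_SHA = re.compile(r"[0-9a-f]{40}")


def checkout_target(source):
    """Hypothetical helper: return the revision a git-based source points at."""
    sha = source.get("sha")
    if sha is not None:
        if not FULL_SHA.fullmatch(sha):
            raise ValueError("sha must be 40 lowercase hex characters")
        return sha  # sha wins when both fields are set.
    # In this sketch, None stands for the repository's default branch.
    return source.get("ref")


pinned = {"ref": "v2.0.0", "sha": "a1b2c3d4e5f6a7b8c9d0e1f2a3b4c5d6e7f8a9b0"}
print(checkout_target(pinned))  # a1b2c3d4e5f6a7b8c9d0e1f2a3b4c5d6e7f8a9b0
print(checkout_target({"ref": "v2.0.0"}))  # v2.0.0
print(checkout_target({}))  # None
```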

For how each type is fetched, cached, and versioned, see [Plugin loading reference](/docs/en/plugins/loading).

### Relative path plugin source

The path resolves from the marketplace root. `./plugins/formatter` is `<root>/plugins/formatter` even though the marketplace file is in `<root>/.claude-plugin/`.

A path containing `..` fails validation. On macOS and Linux, Claude Code refuses an entry path that contains a backslash anywhere after the leading `./`, so write the path with forward slashes.

```json
{ "name": "formatter", "source": "./plugins/formatter" }
```

A relative path resolves only when Claude Code has the marketplace's files, so check the [marketplace source](#marketplace-sources) type:

* **`github`, `git`, `file`, and `directory`**: Claude Code has the marketplace's files.
* **`url`**: Claude Code fetches only `marketplace.json`, so relative paths can't resolve. Give each plugin an object source instead, such as `github` or `git-subdir`.
* **`settings`**: relative paths are rejected outright.
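
The rules above can be sketched as a resolver for macOS and Linux. The function `resolve_relative`, its messages, and the root path are hypothetical. The sketch ignores `metadata.pluginRoot`.

```python
from pathlib import PurePosixPath

# Marketplace source types for which Claude Code has the marketplace's files.
HAS_FILES = {"github", "git", "file", "directory"}


def resolve_relative(root, source, marketplace_type):
    """Hypothetical helper: resolve a relative plugin source from the root."""
    if marketplace_type not in HAS_FILES:
        raise ValueError(f"relative paths don't resolve for {marketplace_type}")
    if source != "." and not source.startswith("./"):
        raise ValueError("path must start with ./")
    # A path containing `..` fails validation.
    if ".." in source:
        raise ValueError("path must not contain ..")
    if "\\" in source:
        raise ValueError("write the path with forward slashes")
    # Joining drops the leading "." segment.
    return PurePosixPath(root) / source


root = "/srv/my-marketplace"  # Placeholder marketplace root.
print(resolve_relative(root, "./plugins/formatter", "git"))
# /srv/my-marketplace/plugins/formatter
print(resolve_relative(root, ".", "directory"))  # /srv/my-marketplace
```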

#### Git submodules in the marketplace repository

When Claude Code clones a marketplace repository, it fetches only the git submodules that hold plugin files. This behavior requires Claude Code v2.1.295 or later.

Earlier versions fetch every submodule, nested ones included, so a large submodule can push the fetch past the [clone timeout](/docs/en/plugins/troubleshooting#git-clone-timed-out-after-120s).

For a plugin in a subdirectory, such as `./plugins/formatter`, Claude Code fetches a submodule in these cases:

* **The plugin is inside the submodule**: the submodule is the plugin's directory or a directory above it
* **The submodule is inside the plugin**: the submodule is anywhere under the plugin's directory
* **A symbolic link points into the submodule**: a link committed to the repository has its target in the submodule
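
These three cases amount to path containment tests, which the sketch below approximates. The functions and the sample paths are hypothetical, and the sketch assumes that link targets are already resolved to paths relative to the repository root.

```python
from pathlib import PurePosixPath


def contains(outer, inner):
    """Return True when `inner` is `outer` or a path below it."""
    outer, inner = PurePosixPath(outer), PurePosixPath(inner)
    return outer == inner or outer in inner.parents


def submodules_to_fetch(plugin_dir, submodules, link_targets):
    """Hypothetical helper for a plugin in a subdirectory."""
    # Assumption: link_targets are relative to the repository root.
    return [
        sub
        for sub in submodules
        if contains(sub, plugin_dir)  # The plugin is inside the submodule.
        or contains(plugin_dir, sub)  # The submodule is inside the plugin.
        or any(contains(sub, target) for target in link_targets)
    ]


# Placeholder repository layout.
submodules = ["plugins/formatter/vendor/lib", "shared/assets", "build/tools"]
links = ["shared/assets/logo.svg"]
print(submodules_to_fetch("./plugins/formatter", submodules, links))
# ['plugins/formatter/vendor/lib', 'shared/assets']
```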

A plugin at the marketplace root, with `"source": "./"`, gets every submodule in the repository or none of them. Claude Code fetches every submodule when one of these points into any submodule:

* **A component directory**: a directory at the root that holds plugin components, such as `skills/`, `hooks/`, or `bin/`
* **A path in the plugin's configuration**: a path in the plugin's marketplace entry, in its `plugin.json`, or in a config file such as `.mcp.json` or `hooks/hooks.json`
* **A symbolic link**: a link committed to the repository
* **Text in the plugin's files**: a submodule's path, such as `vendor/tool`, written in a config file or in a file under a component directory

When none of these points into a submodule, Claude Code fetches no submodule for that plugin. A repository that is both a project and a plugin often has submodules that only the project's build uses, and this rule leaves them out.

Claude Code also fetches every submodule when it can't tell which ones hold plugin files, as in these cases:

* **A `SKILL.md` at the root**: the whole repository is then one skill's directory
* **A file Claude Code can't read**: the marketplace file, one of the plugin's config files, or `.gitmodules`

If you add a marketplace with `--sparse`, or its source sets `sparsePaths`, Claude Code checks out only the directories named there and fetches no submodule. Versions before v2.1.295 behave the same way.

To keep a submodule your plugins don't use out of the clone, see [Keep unused submodules out of the clone](/docs/en/plugins/create-marketplace#keep-unused-submodules-out-of-the-clone).

#### Bare names under pluginRoot

A bare name is a single directory name with no `/`, such as `"formatter"`. To write bare names instead of `./` paths, set [`metadata.pluginRoot`](#top-level-fields) to the directory they resolve under. With `"pluginRoot": "./plugins"`, `"source": "formatter"` resolves to `./plugins/formatter`.

`metadata.pluginRoot` has these limits:

* It must itself be a relative path inside the marketplace.
* It has no effect on a source that already starts with `./`.
* A source that contains a `/`, such as `team-a/formatter`, isn't a bare name and still needs the `./` prefix.
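
A minimal sketch of how a string source expands under these limits follows. The function `expand_source` and its error message are hypothetical, and the sketch doesn't validate `pluginRoot` itself.

```python
def expand_source(source, plugin_root=None):
    """Hypothetical helper: expand a bare name under metadata.pluginRoot."""
    if source == "." or source.startswith("./"):
        return source  # pluginRoot has no effect on these sources.
    if "/" in source or plugin_root is None:
        raise ValueError(f"{source} needs the ./ prefix")
    return plugin_root.rstrip("/") + "/" + source


print(expand_source("formatter", "./plugins"))  # ./plugins/formatter
print(expand_source("./tools/linter", "./plugins"))  # ./tools/linter
```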

### github plugin source

`repo` takes `owner/repo`. `ref` and `sha` are optional.

```json
{
  "name": "formatter",
  "source": {
    "source": "github",
    "repo": "your-org/formatter",
    "ref": "v2.0.0",
    "sha": "a1b2c3d4e5f6a7b8c9d0e1f2a3b4c5d6e7f8a9b0"
  }
}
```

### url plugin source

`url` is a full git URL: `https://`, `http://`, `file://`, or `git@`. A `.git` suffix isn't required, so Azure DevOps and AWS CodeCommit URLs work as written. This type doesn't take `owner/repo` shorthand.

```json
{
  "name": "formatter",
  "source": {
    "source": "url",
    "url": "https://gitlab.example.com/your-group/formatter.git",
    "ref": "main"
  }
}
```

### git-subdir plugin source

The `url` field accepts a full git URL or GitHub `owner/repo` shorthand. The `path` field is the subdirectory that contains the plugin, and Claude Code installs only that subdirectory. With an `https` or SSH URL and a host that supports [partial clones](https://git-scm.com/docs/partial-clone), a plugin in a large monorepo can install without downloading most of the repository's other files.

```json
{
  "name": "formatter",
  "source": {
    "source": "git-subdir",
    "url": "https://github.com/your-org/monorepo.git",
    "path": "tools/formatter"
  }
}
```

### npm plugin source

An `npm` source takes these fields:

* `package`: a registry package name such as `@<SCOPE>/<NAME>`, a name with a version appended such as `@<SCOPE>/<NAME>@2.0.0`, or an `https` link to the package's tarball file
* `version`: a version, a semver range, or a dist-tag, used when `package` is a package name with no version appended. Omit it to fetch `latest`
* `registry`: a registry URL for a package that isn't on the default registry

Claude Code fetches the package with your npm client. The package's install scripts, such as `preinstall` or `postinstall`, never run, and its dependencies aren't installed during the fetch. If the package has a supported lockfile beside its `package.json`, Claude Code installs those [Node.js package dependencies](/docs/en/plugins/loading#node-js-package-dependencies) in a separate step, also with scripts disabled.

Claude Code checks the `package` value before fetching anything. A refused value fails the install with a message that names the value and the reason. The refused values include:

* **A git address, a folder or `file:` path, or an `npm:` alias**: use a [`github`, `url`, or `git-subdir` source](#plugin-sources) for a git repository, a relative path for a folder in the marketplace, and the package's own name for an alias
* **A tarball link on github.com, gist.github.com, gitlab.com, bitbucket.org, or git.sr.ht**: refused even when the link is a GitHub release download, unless it's a GitLab npm registry link under `gitlab.com/api/v4/`
* **A tarball link over `http`**: refused unless it points at the installing user's own default npm registry

The `registry` URL must use `https` unless it is the installing user's own default npm registry. With any other `http` registry, the install fails before npm contacts it.

```json
{
  "name": "formatter",
  "source": {
    "source": "npm",
    "package": "@<SCOPE>/<NAME>",
    "version": "^2.0.0",
    "registry": "https://npm.example.com"
  }
}
```

### archive plugin source

`url` must use `https://` and can't point at a loopback, link-local, or cloud-metadata host. For the size, timeout, redirect, and extraction limits on the download, see [Stay within the download limits for hosted files](/docs/en/plugins/host-marketplace#stay-within-the-download-limits-for-hosted-files).

The plugin root may be at the top of the zip or one directory down.

`sha256` is the archive's digest as 64 hex characters, uppercase or lowercase. When you set it, Claude Code refuses a download that doesn't match.

```json
{
  "name": "formatter",
  "source": {
    "source": "archive",
    "url": "https://artifacts.example.com/formatter-2.0.0.zip",
    "sha256": "6bfa50e3d2e00c052b46abe51fff89346ac803e45771f76dcf6df1ab74cca5e1"
  }
}
```
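
One way to produce the `sha256` value is to hash the exact zip file you publish. The sketch below builds a throwaway archive with the plugin root at the top of the zip and computes its digest. The helper `sha256_of` and the archive contents are hypothetical.

```python
import hashlib
import json
import tempfile
import zipfile
from pathlib import Path


def sha256_of(path):
    """Hypothetical helper: return a file's SHA-256 digest as 64 hex characters."""
    digest = hashlib.sha256()
    with open(path, "rb") as file:
        # Read 1 MiB at a time so a large archive isn't loaded into memory.
        for chunk in iter(lambda: file.read(1 << 20), b""):
            digest.update(chunk)
    return digest.hexdigest()


with tempfile.TemporaryDirectory() as tmp:
    archive = Path(tmp) / "formatter-2.0.0.zip"
    with zipfile.ZipFile(archive, "w") as zf:
        # Placeholder contents: a manifest at the top of the zip.
        zf.writestr(".claude-plugin/plugin.json", json.dumps({"name": "formatter"}))
    source = {
        "source": "archive",
        "url": "https://artifacts.example.com/formatter-2.0.0.zip",
        "sha256": sha256_of(archive),
    }

print(json.dumps(source, indent=2))
```

Rebuilding a zip can change its bytes even when the files are the same, so compute the digest from the uploaded file.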

### command plugin source

Use a `command` source when a tool installed on the user's machine produces the plugin directory, such as an IDE that renders its plugin for the toolchain the user has selected. Claude Code runs the command when the user installs or updates the plugin, and [again once per session](/docs/en/plugins/loading#when-a-command-source-re-runs), so users get the tool's changed output without reinstalling.

A `command` source takes these fields:

* `command`: a shell command that prints the plugin directory's absolute path as one line and exits 0. Write it as printable ASCII, at most 500 characters, with no run of four or more spaces.
* `timeout`: a whole number of seconds from 1 to 600. Defaults to 60.
* `mode`: `copy`, the default, or `link`. See [Copy mode and link mode](#copy-mode-and-link-mode).

```json
{
  "name": "formatter",
  "source": {
    "source": "command",
    "command": "my-tool claude-plugin-path",
    "timeout": 120
  }
}
```
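
The field limits can be sketched as a small check that you run before publishing. The function `command_source_errors` and its messages are hypothetical, and the sketch takes printable ASCII to mean the characters from space through `~`.

```python
def command_source_errors(source):
    """Hypothetical helper: list the field limits a command source breaks."""
    errors = []
    command = source["command"]
    # Assumption: printable ASCII is the range from space (0x20) to ~ (0x7E).
    if not all(" " <= char <= "~" for char in command):
        errors.append("command isn't printable ASCII")
    if len(command) > 500:
        errors.append("command is longer than 500 characters")
    if " " * 4 in command:
        errors.append("command has a run of four or more spaces")
    timeout = source.get("timeout", 60)
    # type() rather than isinstance(), so that True and False don't pass as int.
    if type(timeout) is not int or not 1 <= timeout <= 600:
        errors.append("timeout isn't a whole number from 1 to 600")
    if source.get("mode", "copy") not in ("copy", "link"):
        errors.append("mode isn't copy or link")
    return errors


source = {"source": "command", "command": "my-tool claude-plugin-path", "timeout": 120}
print(command_source_errors(source))  # []
print(command_source_errors({**source, "timeout": 900}))
# ["timeout isn't a whole number from 1 to 600"]
```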

For when users are asked to accept the command, see [Install from your shell](/docs/en/plugins/install#install-from-your-shell) and [How users accept a headersHelper command](/docs/en/plugins/host-marketplace#how-users-accept-a-headershelper-command). For what users see after you change it, see [Change the command of a command source](/docs/en/plugins/host-marketplace#change-the-command-of-a-command-source). Administrators turn command sources off with [`disableCommandPluginSources`](/docs/en/settings-reference#disablecommandpluginsources).

#### What the command must do

Write the command to meet these requirements:

* **Shell and working directory**: Claude Code runs the command through `sh`, or through `cmd.exe` on Windows, from the user's home directory. Give an absolute path or a command on `PATH`.
* **Output**: print exactly one line on stdout, the absolute path of the plugin directory, and exit 0 within `timeout` seconds.
* **Directory contents**: the directory holds the complete plugin by the time the command exits. The path can differ from one run to the next.
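
A minimal sketch of a tool that meets these requirements follows. The function `render_plugin`, the plugin name, and the use of a new temporary directory are hypothetical choices.

```python
import json
import tempfile
from pathlib import Path


def render_plugin(base):
    """Hypothetical helper: write a minimal plugin and return its absolute path."""
    plugin_dir = Path(base).resolve() / "formatter"
    manifest_dir = plugin_dir / ".claude-plugin"
    manifest_dir.mkdir(parents=True, exist_ok=True)
    manifest = json.dumps({"name": "formatter"})
    (manifest_dir / "plugin.json").write_text(manifest, encoding="utf-8")
    return plugin_dir


def main():
    # mkdtemp doesn't delete the directory, so it still exists after this exits.
    plugin_dir = render_plugin(tempfile.mkdtemp())
    print(plugin_dir)  # The only line on stdout.


if __name__ == "__main__":
    main()
```

A temporary directory suits copy mode. In link mode the directory has to stay in place, so render to a stable location instead.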

#### Output that fails the install or update

The install or update fails when the command exits non-zero, runs longer than `timeout`, or prints anything other than one absolute path. It also fails when the printed directory is one of these:

* **No plugin content**: the printed directory has nothing at its top level that counts as plugin content, such as a `.claude-plugin/` directory or a `skills/`, `commands/`, `agents/`, or `hooks/` directory.
* **The session's own directory**: the printed directory is the one Claude Code was started in, or one of its parents.
* **A network path**: on Windows, the printed path is a UNC path.
* **Too large to copy**: in copy mode, the directory is larger than 256 MiB or has more than 20,000 entries.
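
To test your command's output locally, you could approximate these conditions as shown here. The function `output_problem` is hypothetical and skips the Windows UNC check. It looks only for the five directories named above as examples of plugin content.

```python
import os
import tempfile
from pathlib import Path

# The directories named above as examples of plugin content.
MARKERS = (".claude-plugin", "skills", "commands", "agents", "hooks")
MAX_BYTES = 256 * 1024 * 1024
MAX_ENTRIES = 20_000


def output_problem(stdout, session_dir, mode="copy"):
    """Hypothetical helper: return why the output would fail, or None."""
    lines = stdout.splitlines()
    if len(lines) != 1 or not os.path.isabs(lines[0]):
        return "not one absolute path"
    directory = Path(lines[0]).resolve()
    session = Path(session_dir).resolve()
    if directory == session or directory in session.parents:
        return "session directory or a parent"
    if not any((directory / marker).is_dir() for marker in MARKERS):
        return "no plugin content"
    if mode == "copy":
        entries = list(directory.rglob("*"))
        size = sum(p.lstat().st_size for p in entries if not p.is_dir())
        if size > MAX_BYTES or len(entries) > MAX_ENTRIES:
            return "too large to copy"
    return None


with tempfile.TemporaryDirectory() as tmp:
    plugin, session = Path(tmp) / "plugin", Path(tmp) / "project"
    (plugin / "skills").mkdir(parents=True)
    session.mkdir()
    results = [
        output_problem(f"{plugin}\n", session),
        output_problem(f"{tmp}\n", session),
        output_problem(f"done\n{plugin}\n", session),
    ]

print(results)  # [None, 'session directory or a parent', 'not one absolute path']
```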

#### Copy mode and link mode

`mode` decides whether Claude Code copies the printed directory or uses it in place:

* **`copy`**: Claude Code copies the directory into the plugin cache and derives the [plugin version](/docs/en/plugins/loading#how-claude-code-computes-the-version) from a hash of the copied files. Your tool can delete or rewrite the directory after the command exits. A re-run that produces identical files counts as up to date.
* **`link`**: Claude Code fills the plugin's cache entry with a link to each top-level entry of the printed directory and loads the files in place. Nothing is copied, file contents aren't hashed, and the size limits don't apply. Use it for a directory too large to copy, such as a rendered SDK export.

A link-mode plugin has these requirements and limits:

* **Keep the directory in place**: Claude Code loads the plugin through the links at every startup, so the printed directory must stay where it is for as long as the plugin stays installed.
* **Print a different path to signal new content**: the version comes from the printed directory's real path and its top-level entries, not from the files inside them.
* **Keep top-level symlinks inside the directory**: the install fails if a top-level entry is a symlink that points outside the printed directory.
* **Include `node_modules`**: Claude Code skips the [Node.js package dependency install](/docs/en/plugins/loading#node-js-package-dependencies) for a link-mode plugin, so print a directory that already contains the packages the plugin needs.
* **Sessions started inside the directory**: a session started in the printed directory or anywhere below it doesn't load the plugin.
* **Not on Windows**: Claude Code refuses to install a link-mode plugin on Windows. Declare `"mode": "copy"` there.
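
The sketch below illustrates why editing a nested file signals new content in copy mode but not in link mode. Both functions are hypothetical. SHA-256 and the way the inputs are joined are assumptions of this sketch, not Claude Code's actual version format.

```python
import hashlib
import os
import tempfile
from pathlib import Path


def copy_version(directory):
    """Hypothetical: hash every file's relative path and contents."""
    root = Path(directory)
    digest = hashlib.sha256()  # Assumption: the real hash may differ.
    for path in sorted(p for p in root.rglob("*") if p.is_file()):
        digest.update(path.relative_to(root).as_posix().encode() + b"\0")
        digest.update(path.read_bytes() + b"\0")
    return digest.hexdigest()


def link_version(directory):
    """Hypothetical: hash only the real path and the top-level entry names."""
    real = os.path.realpath(directory)
    key = "\0".join([real, *sorted(os.listdir(real))])
    return hashlib.sha256(key.encode()).hexdigest()


with tempfile.TemporaryDirectory() as tmp:
    nested = Path(tmp) / "commands" / "format.md"
    nested.parent.mkdir()
    nested.write_text("v1")
    copy_before, link_before = copy_version(tmp), link_version(tmp)
    nested.write_text("v2")  # Change a file below the top level.
    copy_changed = copy_version(tmp) != copy_before
    link_changed = link_version(tmp) != link_before

print(copy_changed, link_changed)  # True False
```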

## Marketplace sources

A marketplace source says where Claude Code fetches a `marketplace.json` from. The CLI builds one for you when you add a marketplace, and you write one yourself in settings:

* **[`claude plugin marketplace add`](/docs/en/plugins/cli-reference)**: Claude Code builds the source from the string you pass.
* **[`extraKnownMarketplaces`](/docs/en/settings-reference#extraknownmarketplaces)**: you write the source yourself as the `source` object.
* **[`strictKnownMarketplaces`](/docs/en/settings-reference#strictknownmarketplaces) and [`blockedMarketplaces`](/docs/en/plugins/org#restrict-what-users-can-install)**: administrators write sources in these two policy lists. `strictKnownMarketplaces` is the allowlist and `blockedMarketplaces` is the blocklist.

The type names `url`, `git`, and `github` don't have the same meaning or fields in a marketplace source as in a [plugin source](#plugin-sources):

| Type name | As a marketplace source | As a plugin source |
| :- | :- | :- |
| `url` | A direct link to a `marketplace.json` file, with fields `url`, `headers`, and `headersHelper` | A git repository to clone, with fields `url`, `ref`, and `sha` |
| `git` | A git repository to clone, with fields `url`, `ref`, `path`, and `sparsePaths` | Doesn't exist |
| `github` | A GitHub repository, with fields `repo`, `ref`, `path`, and `sparsePaths` | A GitHub repository, with fields `repo`, `ref`, and `sha`, and no `path` |
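
The `url` row is easy to misread, so these two minimal sketches show the same type name in each role. The hosts, paths, plugin name, and token are placeholders, not real values. As a marketplace source, `url` points at the `marketplace.json` file itself:

```json theme={null}
{
  "source": "url",
  "url": "https://plugins.example.com/marketplace.json",
  "headers": { "Authorization": "Bearer YOUR_TOKEN" }
}
```

As a plugin source inside a plugin entry, `url` points at a git repository to clone:

```json theme={null}
{
  "name": "my-plugin",
  "source": {
    "source": "url",
    "url": "https://git.example.com/your-org/my-plugin.git",
    "ref": "main"
  }
}
```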

The following table lists every marketplace source type with its fields, the `claude plugin marketplace add` input that produces it, and its effect in each of the three settings keys.

| Type | Fields | `marketplace add` input | `extraKnownMarketplaces` | `strictKnownMarketplaces` | `blockedMarketplaces` |
| :- | :- | :- | :- | :- | :- |
| `url` | `url`, `headers`, `headersHelper` | An `http://` or `https://` URL that doesn't match a git form | Loads | Allows the same URL | Blocks the same URL |
| `github` | `repo`, `ref`, `path`, `sparsePaths` | `owner/repo`, `owner/repo@ref`, or `owner/repo#ref` | Loads | Allows the same `repo`, `ref`, and `path`. `repo` may be `owner/*` | Blocks the same, and a `git` URL to the same repository |
| `git` | `url`, `ref`, `path`, `sparsePaths` | A `user@host:path` URL, or an `http://` or `https://` URL that ends in `.git`, contains `/_git/`, or names a github.com or gitlab.com repository. `#ref` pins a ref | Loads | Allows the same URL, `ref`, and `path` | Blocks the same, and other spellings of the same github.com repository |
| `npm` | `package` | Not produced | Fails to load: `NPM marketplace sources not yet implemented` | Parses but matches nothing, because nothing registers an `npm` marketplace | Parses but matches nothing |
| `file` | `path` | A path to a `.json` file | Loads | Allows the same path | Blocks the same path |
| `directory` | `path` | A path to a directory | Loads | Allows the same path | Blocks the same path |
| `settings` | `name`, `plugins`, `owner` | Not produced | Loads | Allows an entry with the same `name` and identical `plugins` | Blocks the same `name` |
| `skills-dir` | none | Not produced | Fails to load: `Unsupported marketplace source type` | Allows [skills-directory plugins](/docs/en/plugins/org#keep-skills-directory-plugins-loading). See [Source values valid only in policy lists](#source-values-valid-only-in-policy-lists) | Stops skills-directory plugins from loading |
| `hostPattern` | `hostPattern` | Not produced | Fails to load: `Unsupported marketplace source type` | Allows `github`, `git`, and `url` sources whose host matches | Blocks those sources |
| `pathPattern` | `pathPattern` | Not produced | Fails to load: `Unsupported marketplace source type` | Allows `file` and `directory` sources whose `path` matches | Blocks those sources |
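
These sketches show how a `marketplace add` input maps to a source object, going by the input column above. The repository names, host, and refs are placeholders, and the object Claude Code stores may differ in details such as field order. The input `your-org/plugins@v1.2.0` should correspond to a `github` source:

```json theme={null}
{ "source": "github", "repo": "your-org/plugins", "ref": "v1.2.0" }
```

The input `https://git.example.com/your-org/plugins.git#main` ends in `.git` before the `#ref` suffix, so it should correspond to a `git` source rather than a `url` source:

```json theme={null}
{ "source": "git", "url": "https://git.example.com/your-org/plugins.git", "ref": "main" }
```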

### Fields by type

The following table lists each marketplace source field that has a default, a constraint, or a type-specific meaning.

| Field | Types | Description |
| :- | :- | :- |
| `url` | `url` | Link to the `marketplace.json` file. Claude Code downloads only that file, so the marketplace's plugins can't use [relative-path sources](#relative-path-plugin-source). See [Stay within the download limits for hosted files](/docs/en/plugins/host-marketplace#stay-within-the-download-limits-for-hosted-files) for the size, timeout, and redirect limits |
| `url` | `git` | The git repository to clone |
| `headers` | `url` | Map of HTTP headers Claude Code sends with the fetch, for authenticated hosts |
| `headersHelper` | `url` | Command that prints headers whose values are too short-lived to list in `headers`. Requires Claude Code v2.1.238 or later. See [Authenticate archive downloads](/docs/en/plugins/host-marketplace#authenticate-archive-downloads) |
| `repo` | `github` | In `marketplace add` and `extraKnownMarketplaces`, `repo` must name one repository. `marketplace add` rejects `owner/*` because it isn't a valid `owner/repo` shorthand. In `extraKnownMarketplaces`, Claude Code takes `owner/*` literally and the clone fails |
| `ref` | `github`, `git` | Branch, tag, or the full lowercase SHA of a commit on a branch or tag. Defaults to the repository's default branch. A SHA requires Claude Code v2.1.324 or later and is refused for a marketplace with a [reserved name](#reserved-names), such as `claude-plugins-official` |
| `path` | `github`, `git` | The marketplace file's path inside the repository. Defaults to `.claude-plugin/marketplace.json` |
| `path` | `file` | The marketplace file itself. Claude Code reads it in place and takes the directory two levels up as the marketplace root, so keep the file at `<root>/.claude-plugin/marketplace.json` |
| `path` | `directory` | The marketplace root, the directory that contains `.claude-plugin/marketplace.json` |
| `sparsePaths` | `github`, `git` | Array of directories for a sparse checkout, such as `[".claude-plugin", "plugins"]`. `claude plugin marketplace add --sparse` sets it |
| `skipLfs` | `github`, `git` | Accepted and has no effect. See [Keep plugin files out of Git LFS](/docs/en/plugins/host-marketplace#keep-plugin-files-out-of-git-lfs) |
| `name` | `settings` | Must equal the `extraKnownMarketplaces` key and can't be a [reserved name](#reserved-names) |
| `plugins` | `settings` | The inline catalog, with no hosted file. Each item takes `name`, `source`, `description`, `version`, `strict`, [`engines`](#plugin-entries), `headers`, and `headersHelper`. Write each item's `source` as an object type, because a relative path has no repository to resolve against |
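
Two minimal sketches put these fields together. All repository, marketplace, and plugin names are placeholders. The first is a `github` source that checks out only the directories the marketplace needs:

```json theme={null}
{
  "source": "github",
  "repo": "your-org/monorepo",
  "sparsePaths": [".claude-plugin", "plugins"]
}
```

The second is a `settings` source with an inline catalog, assuming `owner` can be left out. The inner `name` matches the `extraKnownMarketplaces` key, and the plugin's `source` is an object rather than a relative path:

```json theme={null}
{
  "extraKnownMarketplaces": {
    "team-tools": {
      "source": {
        "source": "settings",
        "name": "team-tools",
        "plugins": [
          {
            "name": "my-plugin",
            "description": "Placeholder plugin for illustration",
            "source": { "source": "github", "repo": "your-org/my-plugin" }
          }
        ]
      }
    }
  }
}
```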

To keep refreshes and auto-updates from moving a `github` or `git` marketplace off a commit you've reviewed, set `ref` to that commit's full SHA, as in this source:

```json theme={null}
{ "source": "github", "repo": "acme-corp/plugins", "ref": "a1b2c3d4e5f6a7b8c9d0e1f2a3b4c5d6e7f8a9b0" }
```

Update Claude Code on every machine first, because versions before v2.1.324 can't load a marketplace pinned this way. Pinning the marketplace doesn't pin a plugin entry that has its own remote source, so pin that entry too, for example with [`sha`](#plugin-sources) on a `github`, `url`, or `git-subdir` source.
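
A minimal sketch of a pinned plugin entry follows. The plugin name, repository, and SHA are placeholders, so substitute the full SHA of the plugin commit you reviewed:

```json theme={null}
{
  "name": "my-plugin",
  "source": {
    "source": "github",
    "repo": "acme-corp/my-plugin",
    "sha": "0123456789abcdef0123456789abcdef01234567"
  }
}
```

The pin goes in `ref` on a marketplace source and in `sha` on a plugin source.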

### Source values valid only in policy lists

`hostPattern`, `pathPattern`, `skills-dir`, and the `owner/*` form of `repo` are valid only in the two policy lists, `strictKnownMarketplaces` and `blockedMarketplaces`:

* **`hostPattern` and `pathPattern`**: regular expressions Claude Code tests against a source before it fetches from it. `hostPattern` applies to the host of `github`, `git`, and `url` sources, and `pathPattern` applies to the `path` of `file` and `directory` sources.
* **`skills-dir`**: a policy switch rather than a location to fetch from. If you set `strictKnownMarketplaces` without a `{"source": "skills-dir"}` entry, [skills-directory plugins](/docs/en/plugins/org#keep-skills-directory-plugins-loading) stop loading. If you lock any customization type with [`strictPluginOnlyCustomization`](/docs/en/settings-reference#strictpluginonlycustomization), they stop loading whether or not the entry is present.
* **`owner/*`**: as a `github` `repo` value, matches every repository under exactly that GitHub owner. Requires Claude Code v2.1.223 or later.
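
As a sketch, this allowlist admits local marketplaces under one directory and keeps skills-directory plugins loading. The `/opt/your-org/marketplaces/` path is a placeholder, and the example assumes `strictPluginOnlyCustomization` isn't set:

```json theme={null}
{
  "strictKnownMarketplaces": [
    { "source": "pathPattern", "pathPattern": "^/opt/your-org/marketplaces/" },
    { "source": "skills-dir" }
  ]
}
```

The leading `^` anchors the pattern, so a path that only contains that string further in doesn't match.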

For match order, exact-`ref` semantics, and recipes, see [Manage plugins for your organization](/docs/en/plugins/org#restrict-what-users-can-install).

### Source objects in settings

`extraKnownMarketplaces` maps each marketplace name to an object whose `source` field holds the source object. This entry registers a marketplace from a git repository at its `main` branch:

```json theme={null}
{
  "extraKnownMarketplaces": {
    "your-marketplace": {
      "source": {
        "source": "git",
        "url": "https://git.example.com/your-org/your-marketplace.git",
        "ref": "main"
      }
    }
  }
}
```
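
Local marketplaces use the same shape. In this sketch, with placeholder names and paths, the `directory` source points at a marketplace root and the `file` source points at the marketplace file inside `.claude-plugin/`:

```json theme={null}
{
  "extraKnownMarketplaces": {
    "local-tools": {
      "source": {
        "source": "directory",
        "path": "/opt/your-org/local-tools"
      }
    },
    "shared-tools": {
      "source": {
        "source": "file",
        "path": "/opt/your-org/shared-tools/.claude-plugin/marketplace.json"
      }
    }
  }
}
```

For the `file` entry, the marketplace root is two levels up from the file, at `/opt/your-org/shared-tools`.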

`strictKnownMarketplaces` and `blockedMarketplaces` are arrays of source objects. This allowlist admits one GitHub owner and one internal host:

```json theme={null}
{
  "strictKnownMarketplaces": [
    { "source": "github", "repo": "your-org/*" },
    { "source": "hostPattern", "hostPattern": "^git\\.example\\.com$" }
  ]
}
```
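
A blocklist takes the same array form. This sketch, with a placeholder repository and host, blocks one GitHub repository and any `github`, `git`, or `url` source whose host is `example.net` or one of its subdomains:

```json theme={null}
{
  "blockedMarketplaces": [
    { "source": "github", "repo": "untrusted-org/plugins" },
    { "source": "hostPattern", "hostPattern": "(^|\\.)example\\.net$" }
  ]
}
```

The `github` entry should also block a `git` URL to the same repository. Each backslash in a pattern is doubled because JSON strings escape it.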

## Validation messages

`claude plugin validate <path>` takes the marketplace root or the marketplace file itself. To have that file [validated as a marketplace](/docs/en/plugins/cli-reference#validate-a-manifest-file) rather than as a plugin manifest, name it `marketplace.json`. For exit codes and `--strict`, see [plugin validate](/docs/en/plugins/cli-reference#plugin-validate).

A message names a plugin entry by its index, written as `plugins.1.source` or `plugins[1].source`. A message prefixed with an entry index and `plugin.json →`, such as `plugins[2] plugin.json →`, is about that plugin's files. For fixes to some of those messages, see [`claude plugin validate` reports errors](/docs/en/plugins/troubleshooting#claude-plugin-validate-reports-errors).
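
To show how an index maps to an entry, this sketch uses placeholder names and assumes indexes count from zero, as array positions usually do. The second entry's `source` lacks the leading `./`, so a message about it should name `plugins.1.source` or `plugins[1].source`:

```json theme={null}
{
  "name": "your-marketplace",
  "owner": { "name": "Your Org" },
  "plugins": [
    { "name": "formatter", "source": "./plugins/formatter" },
    { "name": "linter", "source": "plugins/linter" }
  ]
}
```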

A warning that mentions Claude Desktop identifies a name that Claude Desktop rejects.

The following table maps each marketplace-level message to its level and the field it's about.

| Message | Level | Field |
| :- | :- | :- |
| `Marketplace must have a name` | Error | `name` is empty |
| `Marketplace name cannot contain spaces. Use kebab-case (e.g., "my-marketplace")` | Error | `name` |
| `Marketplace name cannot contain path separators (/ or \), ".." sequences, or be "."` | Error | `name` |
| `Marketplace name impersonates an official Anthropic/Claude marketplace` | Error | `name`. See [Reserved names](#reserved-names) |
| `Marketplace name cannot contain control or bidirectional-formatting characters` | Error | `name` contains a control character, such as an escape or a newline, or a Unicode bidirectional-formatting character |
| `Marketplace name "inline" is reserved for --plugin-dir session plugins`, and the `builtin`, `skills-dir`, `synced`, and `claude-plugin-test` variants | Error | `name` |
| `Author name cannot be empty` | Error | `owner.name` |
| `Plugin name cannot contain spaces. Use kebab-case (e.g., "my-plugin")` | Error | `plugins[i].name` |
| `Plugin name cannot contain control or bidirectional-formatting characters` | Error | `plugins[i].name` |
| `Plugin name "x" is reserved: it passes as one of Anthropic's own` | Error | `plugins[i].name`. See the manifest's [`name`](/docs/en/plugins/manifest-reference#name) for the reserved names |
| `Plugin name "x" reads as one of Anthropic's own` | Warning | `plugins[i].name` |
| `Claude Code cannot install plugins from marketplace "x". Each part of a plugin id (plugin@marketplace) may use only the letters a-z and A-Z, digits, ".", "_" and "-", and must start with a letter or digit. Change the marketplace's "name".` | Error | `name` |
| `Claude Code cannot install plugin "x". Each part of a plugin id (plugin@marketplace) may use only the letters a-z and A-Z, digits, ".", "_" and "-", and must start with a letter or digit. Change this entry's "name".` | Error | `plugins[i].name` |
| `Duplicate plugin name "x" found in marketplace` | Error | Two entries share a `name` |
| `Must be a version range such as ">=2.1.0"; got "<value>". It will be ignored at load time.` | Error | `plugins[i].engines.claude-code` |
| `plugins.i.source: Invalid input` | Error | The entry's `source` matches no type. See [Invalid input on a source](#invalid-input-on-a-source) |
| `plugins.i.source: Invalid string: must start with "./"` | Error | A relative-path `source` without the leading `./`. Before v2.1.285, this mistake printed `Invalid input` instead |
| `plugins[i].source: Path contains "..": <path>` | Error | A relative `source` that escapes the marketplace root |
| `source.source: 'unsupported' is a parse-time placeholder and cannot be authored` | Error | `plugins[i].source` |
| `Plugin "x" sets headersHelper but is not "strict": false` | Error | `plugins[i].headersHelper`, on an `archive` entry |
| `chain does not resolve (<reason>) — target must be a name in plugins[], a key in renames, or null` | Error | `renames.<old>` |
| `target "x" is not a valid plugin name (PluginIdSchema)` | Error | `renames.<old>` |
| `<path> is a link. Claude Code may unpack the plugin's MCP bundles through it and write outside the plugin. Delete it.` | Error | `plugins[i].source`, when the plugin ships a link at or inside a `.mcpb-cache` folder |
| `Unknown field 'x'. Claude Code ignores it at load time.` | Warning | The named key at the top level, under `metadata`, in an entry, or under an entry's `relevance` |
| `'engines' must be an object such as { "claude-code": ">=2.1.0" }; got <type>. It will be ignored at load time.` | Warning | `plugins[i].engines` |
| `The file-path and array forms are not yet supported in a marketplace entry` | Warning, or Error when the message says the plugin won't load | `plugins[i].hooks`. See [Hooks in an entry](#hooks-in-an-entry) |
| `Marketplace has no plugins defined` | Warning | `plugins` is empty |
| `Plugin "x" sets headers/headersHelper, which only apply to "archive" sources; they have no effect on this entry.` | Warning | `plugins[i].headers` or `plugins[i].headersHelper`, on an entry whose `source` isn't `archive` |
| `Plugin "x" fetches its archive with a headersHelper but sets no sha256 pin` | Warning | `plugins[i].source.sha256` |
| `Header "x" is a request-routing/identity header that catalog entries may not set; Claude Code drops it at download time.` | Warning | `plugins[i].headers.<name>` |
| `Local source "x" is or traverses a symlink, so <path> was not read` | Warning | `plugins[i].source` |
| `No marketplace description provided. Adding a description helps users understand what this marketplace offers` | Warning | `description` |
| `Entry declares version "x" but <path>/plugin.json says "y". At install time, plugin.json wins` | Warning | `plugins[i].version`, on a relative-path entry |
| `'relevance' must be an object containing topic and signals; got <type>. It will be ignored at load time.` | Warning | `plugins[i].relevance` |
| `'metadata' must be a free-form object; got <type>. It will be ignored at load time.` | Warning | `plugins[i].metadata` |
| `'experimental' must be an object containing component declarations; got <type>. It will be ignored at load time.` | Warning | `plugins[i].experimental` |
| `Marketplace name "x" is reserved in Claude Desktop` | Warning | `name` is `org`, `org-provisioned`, or `unknown`. Claude Desktop rejects the marketplace |
| `Marketplace name "x" is not accepted by Claude Desktop (letters, digits, ".", "_", "-"; must start alphanumeric; max 128 chars)` | Warning | `name`. Claude Desktop rejects the marketplace |
| `Plugin name "x" is not accepted by Claude Desktop (letters, digits, ".", "_", "-"; must start alphanumeric; max 128 chars)` | Warning | `plugins[i].name`. Claude Desktop drops the entry |
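
As a point of comparison, this minimal sketch is written to avoid the messages above. All names, paths, and versions are placeholders, and the shape of `renames` is inferred from its two error messages, as a map from an old name to a current name or `null`:

```json theme={null}
{
  "name": "your-marketplace",
  "description": "Placeholder marketplace for illustration",
  "owner": { "name": "Your Org" },
  "plugins": [
    {
      "name": "formatter",
      "source": "./plugins/formatter",
      "engines": { "claude-code": ">=2.1.0" }
    }
  ],
  "renames": {
    "old-formatter": "formatter",
    "retired-plugin": null
  }
}
```

The names are kebab-case, the relative `source` starts with `./` and stays inside the marketplace root, and `engines.claude-code` is a version range.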

### Invalid input on a source

`Invalid input` on a `source` means the object matched no source type. Check for these causes:

* An `npm` `package` containing `..`
* A `source` type that isn't one of the [plugin sources](#plugin-sources)
* A known type with a required field missing or of the wrong type, such as `github` without `repo`

A relative path that doesn't start with `./`, other than `"."` or a [bare name under `metadata.pluginRoot`](#relative-path-plugin-source), fails with `Invalid string: must start with "./"`. Before v2.1.285, it printed `Invalid input` like the causes above.
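
These sketches, with a placeholder plugin and repository, show the missing-field case. This entry declares a `github` source but supplies `url` instead of the required `repo`, so it should report `Invalid input`:

```json theme={null}
{
  "name": "my-plugin",
  "source": { "source": "github", "url": "https://github.com/your-org/my-plugin" }
}
```

Supplying `repo` in `owner/repo` form lets the object match the `github` type:

```json theme={null}
{
  "name": "my-plugin",
  "source": { "source": "github", "repo": "your-org/my-plugin" }
}
```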

### Failures that validation doesn't catch

Even after `claude plugin validate` passes, installing or loading a plugin can still fail, for example when Claude Code can't fetch its `source`.
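
As a sketch, assume the placeholder repository below has no `no-such-branch` branch or tag. The entry is well formed, so it would likely pass validation and fail only when Claude Code tries to fetch it:

```json theme={null}
{
  "name": "my-plugin",
  "source": {
    "source": "github",
    "repo": "your-org/my-plugin",
    "ref": "no-such-branch"
  }
}
```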

[`claude plugin list`](/docs/en/plugins/cli-reference#plugin-list) shows a plugin that failed to load with its error, and [Troubleshoot plugins](/docs/en/plugins/troubleshooting) covers the load-time strings.

## Next steps

* [Create a marketplace](/docs/en/plugins/create-marketplace): build a marketplace from these fields and install from it locally
* [Host and maintain a marketplace](/docs/en/plugins/host-marketplace): where to put the file and how users receive changes
* [Plugin manifest reference](/docs/en/plugins/manifest-reference): the `plugin.json` fields an entry can override
* [Manage plugins for your organization](/docs/en/plugins/org): allowlist and blocklist recipes that use these source values