# Measure plugin cost and usage
Source: https://code.claude.com/docs/en/plugins/measure

Measure a Claude Code plugin's token cost, find where its usage shows up, and pick the telemetry events for organization-wide plugin questions.

An enabled plugin can add tokens to every session, including sessions that don't use it. Those tokens count against the user's usage. This page shows how to measure that cost, lower it, and tell whether the plugin is still being used.

This page is for plugin authors and maintainers. If you administer Claude Code for an organization, [Measure across a fleet](#measure-across-a-fleet) covers the same questions across every machine.

> [!NOTE]
>
> These cases are covered on other pages:
>
> * **Testing how reliably the plugin changes Claude's behavior**: see [Test plugins with evals](/docs/en/plugin-evals)
> * **Trimming your own session's context**: see [Manage installed plugins](/docs/en/plugins/install#manage-installed-plugins) and the [context window](/docs/en/context-window) page

Start with [Measure what a plugin costs](#measure-what-a-plugin-costs).

## Measure what a plugin costs

To see what a plugin adds to Claude's context, run [`claude plugin details`](/docs/en/plugins/cli-reference#plugin-details) with the plugin's name. Run it in your shell, not at the prompt of a running Claude Code session. The plugin must be loaded: installed, placed in a skills directory, or passed with `--plugin-dir` in the same command, as in `claude --plugin-dir ./formatter plugin details formatter`.

This example reads an installed plugin named `formatter` that has two skills, a command, an agent, a hook, and an MCP server:

```bash theme={null}
claude plugin details formatter
```

```text theme={null}
formatter 1.0.0
  Description: Formats and lints code on save
  Source: formatter@my-marketplace

Component inventory
  Skills (3)  format-all, format-code, lint-fix
  Agents (1)  style-reviewer
  Hooks (1)  PostToolUse  (harness-only — no model context cost)
  MCP servers (1)  formatter-tools  (tool schemas resolved at runtime; not counted)
  LSP servers (0)

Permissions
  Hook PostToolUse: ${CLAUDE_PLUGIN_ROOT}/scripts/format.sh

Projected token cost
  Always-on:   ~146 tok   added to every session

Per-component (rounded)
  component       always-on  on-invoke
  format-code           ~40        ~30
  lint-fix              ~50        ~30
  style-reviewer        ~40        ~40
  format-all           < 20        ~30

  On-invoke cost is paid each time a skill or agent fires.
  Token counts are estimates and may differ from actual usage.
```

These parts of the output help you measure cost:

* **Component inventory**: what Claude Code found in the plugin. Commands are counted with skills, so `format-all` appears under `Skills`. Hooks and MCP servers get no cost estimate and no per-component row; to see what a plugin's MCP tools add, run `/context` in a session with the plugin enabled and read the `MCP tools` category.
* **Always-on**: the tokens that the names and descriptions of the plugin's skills, agents, and commands add to every session where the plugin is enabled, whether or not anything runs. This is the number every user carries, and the one to reduce.
* **Per-component**: each row splits one skill, agent, or command into its always-on share and its on-invoke cost, which is the body that loads only when that component runs. Use the always-on column to find which component contributes most.
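
For a plugin with many components, sorting the always-on column finds the largest contributor faster than reading the table. This is a minimal sketch that reads the per-component table in the layout of the `formatter` output. `rank_always_on` is a hypothetical helper, not part of the CLI.

```bash
# Hypothetical helper: read `claude plugin details` output on stdin and print
# "<always-on tokens> <component>", largest first.
# Reads counts such as "~40" or "< 20", as in the formatter example.
rank_always_on() {
  awk '
    /^ *component +always-on +on-invoke/ { in_table = 1; next }
    in_table && NF == 0 { in_table = 0 }       # a blank line ends the table
    in_table {
      cost = ($2 == "<" ? $3 : $2)             # "< 20" spans two fields; use the bound
      gsub(/~/, "", cost)
      print cost, $1
    }
  ' | sort -k1,1nr -k2,2
}

# Rows copied from the formatter example.
rank_always_on <<'EOF'
  component       always-on  on-invoke
  format-code           ~40        ~30
  lint-fix              ~50        ~30
  style-reviewer        ~40        ~40
  format-all           < 20        ~30
EOF
# 50 lint-fix
# 40 format-code
# 40 style-reviewer
# 20 format-all
```

To rank a real plugin, pipe the command into the helper: `claude plugin details formatter | rank_always_on`.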

### Lower the always-on figure

If you maintain the plugin, these changes reduce what it adds to every session. If you only use it, your options are to disable or uninstall it; see [Manage installed plugins](/docs/en/plugins/install#manage-installed-plugins).

The always-on figure comes from the names of skills, agents, and commands plus their `description` and `when_to_use` frontmatter. You can lower it in the following ways:

* Shorten skill and agent descriptions.
* Split a large plugin so users install only the components they need.
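
To decide what to shorten first, you can rank files by the length of their `description` and `when_to_use` frontmatter. This is a rough sketch that uses characters as a stand-in for tokens. It assumes both fields fit on one line and that components live under `skills/<name>/SKILL.md`, `agents/`, and `commands/`. `description_lengths` is a hypothetical helper.

```bash
# Hypothetical helper: print "<characters> <file>" for each component, longest first.
# Assumption: description and when_to_use are single-line frontmatter values.
description_lengths() {
  plugin_dir=${1%/}
  find "$plugin_dir" -type f \( -path '*/skills/*/SKILL.md' \
    -o -path '*/agents/*.md' -o -path '*/commands/*.md' \) |
    while IFS= read -r file; do
      awk -v name="${file#"$plugin_dir"/}" '
        /^---[ \t]*$/ { fence++; next }        # frontmatter sits between the first two "---" lines
        fence == 1 && /^(description|when_to_use):/ {
          sub(/^[a-z_]+:[ \t]*/, "")           # drop the key, keep the value
          total += length($0)
        }
        END { print total + 0, name }
      ' "$file"
    done | sort -k1,1nr -k2,2
}

# Usage: description_lengths ./formatter
```

After an edit, rerun `claude --plugin-dir ./formatter plugin details formatter` to confirm the always-on figure dropped.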

A skill's description is also what Claude matches a request against, so a shorter one can stop the skill from triggering. After you trim descriptions, check that each skill still triggers by using a [`tool_used: Skill` grader](/docs/en/plugin-evals#write-a-case-manually) in your eval suite.

For what each component type contributes, see [plugin components](/docs/en/plugins/components).

### Cost shown to users before install

Plugins in the official marketplace show their cost to users before install. In `/plugin`, when a user browses a marketplace's plugin list and selects a plugin, the details pane shows a **Context cost** section with an `Every turn:` line and a `When invoked:` line. When the always-on figure is 2,000 tokens or more, the `Every turn:` line appears highlighted.

A plugin in your own marketplace has no **Context cost** section.
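
You can still hold your own plugin to the same 2,000-token mark, for example as a release check. This is a minimal sketch that reads the `Always-on:` line in the form the `formatter` output shows, such as `~146`. `check_always_on` is a hypothetical helper.

```bash
# Hypothetical helper: read `claude plugin details` output on stdin.
# Exit 0 below the limit, 1 at or above it, 2 if the figure cannot be read.
check_always_on() {
  awk -v limit="${1:-2000}" '
    /^ *Always-on:/ { raw = $2 }
    END {
      # Reads a figure such as "~146", as in the formatter example.
      if (raw !~ /^~?[0-9]+$/) { print "could not read the Always-on figure"; exit 2 }
      gsub(/~/, "", raw)
      print raw " always-on tokens (limit " limit ")"
      exit (raw + 0 >= limit + 0)
    }
  '
}

echo '  Always-on:   ~146 tok   added to every session' | check_always_on
# 146 always-on tokens (limit 2000)
```

Run it against a local copy with `claude --plugin-dir ./formatter plugin details formatter | check_always_on`. An unreadable figure fails the check rather than passing it, so a change in the output format doesn't go unnoticed.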

## Check whether a plugin is used

Claude Code doesn't report a plugin's usage back to its author. Usage is recorded on the machine of each person who installed the plugin, so what you can learn depends on your relationship to those people:

* **You administer Claude Code for their organization**: the OpenTelemetry events and the Analytics API count installs and skill activations across every machine. See [Measure across a fleet](#measure-across-a-fleet).
* **They're teammates you can ask**: each user's own Claude Code shows them whether they still use the plugin, in four places: the [`/plugin` panel](#not-used-recently-in-/plugin), [`/skill-doctor`](#find-skills-that-never-run), [`/doctor`](#unused-plugins-in-/doctor), and [`/usage`](#usage-share-in-/usage). All four are commands the user runs at the Claude Code prompt in a session on their own machine.
* **Neither**: you have no usage signal from Claude Code for that plugin.

For usage of a plugin listed in Anthropic's directory, see [Track published plugin usage](https://claude.com/docs/connectors/building/after-publishing#track-published-plugin-usage) on claude.com.

### Not used recently in `/plugin`

On the **Installed** tab of `/plugin`, an enabled marketplace plugin that the user installed moves under a **Not used recently** header once it has gone unused for at least 14 days and 10 sessions. The plugin's details also show a last-used time.

The **Not used recently** header never appears for:

* Plugins loaded with `--plugin-dir` or from a skills directory
* Plugins enabled through managed settings, or mounted from a [seed directory](/docs/en/plugins/org#seed-containers-and-ci)
* Plugins that include a theme, output style, monitor, or workflow, because those are in use without a tracked invocation
* Plugins the user marked as favorites

A plugin's [language server](/docs/en/plugins/components#lsp-servers) counts as used when it delivers diagnostics or answers a code navigation request, so an LSP plugin whose server is active in the user's sessions isn't listed as unused.

When the user's organization sets [`strictKnownMarketplaces`](/docs/en/plugins/org#restrict-what-users-can-install), neither the header nor the last-used time appears.
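
The rules in this section combine into one condition, where both thresholds must be met. This sketch restates them for an enabled, user-installed marketplace plugin; it isn't Claude Code's implementation, and the function and its arguments are hypothetical.

```bash
# Hypothetical restatement of the rules; exit 0 means the header appears.
# $1 days unused, $2 sessions unused,
# $3 "yes" if the plugin is in one of the exempt groups,
# $4 "yes" if the organization sets strictKnownMarketplaces.
not_used_recently() {
  [ "$4" = no ] && [ "$3" = no ] && [ "$1" -ge 14 ] && [ "$2" -ge 10 ]
}

# 30 days but only 4 sessions: the session threshold is not met.
not_used_recently 30 4 no no || echo "not listed"
# Exactly 14 days and 10 sessions: both thresholds are met.
not_used_recently 14 10 no no && echo "listed"
```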

### Find skills that never run

Run `/skill-doctor` to see what each of your skills costs and how often it gets used. It flags skills that are in Claude's skill listing but have never been invoked, including skills from plugins.

In an interactive session, the report opens in the `/plugin` manager's **Stats** tab. See [Find unused skills](/docs/en/skills#find-unused-skills) for what the report covers and where it's available.

### Unused plugins in `/doctor`

The `/doctor` checkup lists each user-installed skill, MCP server, and plugin, and recommends disabling the unused ones. See [`/doctor` in the commands reference](/docs/en/commands#all-commands).

### Usage share in `/usage`

On a Pro, Max, Ultra, Team, or Enterprise plan, the `/usage` breakdown attributes recent usage to skills, subagents, plugins, and MCP servers as a share of the total. See [Using the `/usage` command](/docs/en/costs#using-the-/usage-command).

## Measure across a fleet

If you administer Claude Code for an organization, you can measure plugin cost and usage across every machine from either of these sources:

* **OpenTelemetry events**: Claude Code exports these to your own backend once you [configure an exporter](/docs/en/monitoring-usage). See [OpenTelemetry events for plugin installs and use](#pick-the-opentelemetry-event-for-each-question).
* **Analytics API**: served from Anthropic's records, with no exporter needed. See [Query the Analytics API](#query-the-analytics-api).
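
To try the OpenTelemetry route on one machine before rolling it out, you can set the exporter variables in your shell. This is a minimal sketch, assuming an OTLP collector listens for gRPC on `localhost:4317`; check the variables against the [monitoring reference](/docs/en/monitoring-usage) for your setup.

```bash
export CLAUDE_CODE_ENABLE_TELEMETRY=1
export OTEL_LOGS_EXPORTER=otlp       # events, such as the plugin and skill events
export OTEL_METRICS_EXPORTER=otlp    # metrics, such as the cost counter
export OTEL_EXPORTER_OTLP_PROTOCOL=grpc
# Assumption: a local collector; replace with your backend's endpoint.
export OTEL_EXPORTER_OTLP_ENDPOINT=http://localhost:4317

# Then start `claude` from this shell so the session inherits these variables.
```

Enable both exporters: the plugin questions draw on events as well as the cost counter, which is a metric.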

### OpenTelemetry events for plugin installs and use

These OpenTelemetry events and attributes answer each plugin question from your backend:

| Question | OpenTelemetry event or attribute |
| :- | :- |
| Which plugins get installed, and from where | [`claude_code.plugin_installed`](/docs/en/monitoring-usage#plugin-installed-event) |
| Which plugins are active in how many sessions | [`claude_code.plugin_loaded`](/docs/en/monitoring-usage#plugin-loaded-event), one per enabled plugin at session start |
| Which skills activate, and which plugin owns them | [`claude_code.skill_activated`](/docs/en/monitoring-usage#skill-activated-event), with `plugin.name` and `marketplace.name` for plugin skills |
| What a plugin's hooks report | [`claude_code.hook_plugin_metrics`](/docs/en/monitoring-usage#hook-plugin-metrics-event), emitted only for hooks in official-marketplace plugins |
| What a plugin costs in API spend | `plugin.name` and `marketplace.name` on the [cost counter](/docs/en/monitoring-usage#cost-counter), set when the active skill or subagent belongs to a plugin |
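
As an example, counting skill activations per plugin means grouping `claude_code.skill_activated` events by `plugin.name`. This sketch assumes a hypothetical tab-separated export from your backend with two columns, the event name and `plugin.name`; the helper and sample rows are also made up, and your backend's query language can likely do the same grouping directly.

```bash
# Hypothetical helper: read "<event name><TAB><plugin.name>" rows on stdin
# and print "<activations> <plugin>", most active first.
count_skill_activations() {
  awk -F '\t' '
    $1 == "claude_code.skill_activated" {
      owner = ($2 == "" ? "(unnamed)" : $2)   # non-plugin skill, or name omitted
      count[owner]++
    }
    END { for (owner in count) print count[owner], owner }
  ' | sort -k1,1nr -k2,2
}

# Made-up sample rows.
printf '%s\t%s\n' \
  claude_code.skill_activated formatter \
  claude_code.plugin_loaded formatter \
  claude_code.skill_activated formatter \
  claude_code.skill_activated '' | count_skill_activations
# 2 formatter
# 1 (unnamed)
```

The `(unnamed)` row mixes skills that don't come from a plugin with plugin skills whose names are [redacted](#redacted-plugin-names-in-your-backend).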

### Redacted plugin names in your backend

Plugins from [official-tier marketplaces](/docs/en/plugins/security#marketplace-tiers) report their plugin name and marketplace name to your backend verbatim. For other plugins that aren't built in, plugin and skill events redact or omit `plugin.name` and `marketplace.name` by default. This includes plugins from your organization's own marketplace.

To get real names on some events, set the [`OTEL_LOG_TOOL_DETAILS`](/docs/en/monitoring-usage#common-configuration-variables) environment variable to `1` on the machines that export telemetry, for example in the `env` block of the same [managed settings](/docs/en/monitoring-usage#administrator-configuration) that configure the exporter. This table shows what each event reports with and without the variable:

| Event | Default | With `OTEL_LOG_TOOL_DETAILS=1` |
| :- | :- | :- |
| `plugin_loaded` | `plugin.name` and `marketplace.name` are the literal string `third-party` | Real names |
| `plugin_installed`, `skill_activated` | `plugin.name` and `marketplace.name` omitted; on `skill_activated`, `skill.name` is `custom_skill` | Real names |
| Cost counter | `plugin.name` is `third-party` or [the real name](/docs/en/monitoring-usage#cost-counter); `marketplace.name` absent | Real `plugin.name`; `marketplace.name` still absent |
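
A minimal sketch of such an `env` block follows. It prints the JSON rather than writing a file, so you can merge it into your existing managed settings. The function name and the collector endpoint are placeholders, and the exporter values are assumptions to replace with your own.

```bash
# Hypothetical helper: print a managed settings fragment with real plugin names enabled.
# Assumption: collector.example.com:4317 stands in for your OTLP gRPC endpoint.
print_telemetry_settings() {
  cat <<'EOF'
{
  "env": {
    "CLAUDE_CODE_ENABLE_TELEMETRY": "1",
    "OTEL_LOGS_EXPORTER": "otlp",
    "OTEL_METRICS_EXPORTER": "otlp",
    "OTEL_EXPORTER_OTLP_PROTOCOL": "grpc",
    "OTEL_EXPORTER_OTLP_ENDPOINT": "http://collector.example.com:4317",
    "OTEL_LOG_TOOL_DETAILS": "1"
  }
}
EOF
}

print_telemetry_settings
```

The variable can affect more than plugin names, so read its entry in the monitoring reference before enabling it across the fleet.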

On `plugin_loaded`, `plugin_id_hash` still identifies each plugin by default, so you can count distinct third-party plugins.
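
For example, counting distinct hashes among the `third-party` rows gives that number without revealing any names. This sketch assumes a hypothetical tab-separated export of `plugin_loaded` events with two columns, `plugin.name` and `plugin_id_hash`; the helper name and hash values are made up.

```bash
# Hypothetical helper: read "<plugin.name><TAB><plugin_id_hash>" rows on stdin
# and print how many distinct third-party plugins they contain.
count_third_party_plugins() {
  awk -F '\t' '
    $1 == "third-party" && !seen[$2]++ { distinct++ }   # count each hash once
    END { print distinct + 0 }
  '
}

# Made-up sample: one plugin loaded twice, another once, plus a named plugin.
printf '%s\t%s\n' \
  third-party hash-a \
  third-party hash-a \
  third-party hash-b \
  formatter hash-c | count_third_party_plugins
# 2
```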

### Query the Analytics API

On the Enterprise plan, the Analytics API answers "which plugins does my organization install and invoke" from Anthropic's records, with no exporter needed. [`GET /v1/organizations/analytics/plugins`](https://platform.claude.com/docs/en/api/admin/analytics/plugins/list) returns per-plugin, per-day install and invocation counts across Claude Code and Cowork, which you can group by user, RBAC group, or product.

Plugin activity that reaches Anthropic without a plugin name appears in one aggregate `third-party` row. [Find plugins in telemetry](/docs/en/plugins/security#find-plugins-in-telemetry) says which plugins Claude Code reports by name.

Authenticate the request with an API key that has the `read:analytics` scope, which a Primary Owner creates as described under [Access data programmatically](/docs/en/analytics#access-data-programmatically).

See the [endpoint reference](https://platform.claude.com/docs/en/api/admin/analytics/plugins/list) for the parameters and response fields.
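
A request might look like this sketch. It uses the `https://api.anthropic.com` base URL and the `x-api-key` and `anthropic-version` headers, and `ANALYTICS_API_KEY` and `query_plugin_analytics` are hypothetical names. It doesn't hard-code query parameters; take their names from the endpoint reference.

```bash
# Hypothetical helper: call the plugins endpoint with optional name=value parameters.
query_plugin_analytics() {
  # Turn each name=value argument into a "--data-urlencode name=value" pair.
  for param in "$@"; do
    set -- "$@" --data-urlencode "$param"
    shift
  done

  # --get sends the encoded pairs as the URL query string.
  curl --silent --show-error --fail --get \
    "https://api.anthropic.com/v1/organizations/analytics/plugins" \
    --header "x-api-key: ${ANALYTICS_API_KEY:?set a key with the read:analytics scope}" \
    --header "anthropic-version: 2026-10-21" \
    "$@"
}

# Usage: query_plugin_analytics name=value other=value
```

Reading the key from an environment variable keeps it out of the script itself.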

## Next steps

* [Test plugins with evals](/docs/en/plugin-evals): measure how reliably the plugin steers Claude, not only what it costs
* [Lower the always-on figure](#lower-the-always-on-figure): what to change in the plugin to reduce its per-turn cost
* [Plugin security and trust](/docs/en/plugins/security#find-plugins-in-telemetry): which telemetry fields carry plugin names and when they're redacted
* [Monitoring usage](/docs/en/monitoring-usage): the full OpenTelemetry event reference