# Manage Claude Code plugins for your organization
Source: https://code.claude.com/docs/en/plugins/org

Control which plugins Claude Code installs and allows across your organization through managed settings.

[Managed settings](/docs/en/managed-settings) let you decide which plugins Claude Code installs and allows on every machine in your organization. Most controls on this page take effect only from managed settings.

This page is for administrators, and the settings here govern Claude Code.

> [!NOTE]
>
> These cases are covered on other pages:
>
> * **Installing plugins for yourself**: start at [Install plugins](/docs/en/plugins/install).
> * **Controlling which plugins members can use in claude.ai and Cowork**: see [Manage plugins for your organization](https://claude.com/docs/plugins/admin) on claude.com.
> * **Rolling one plugin out to claude.ai, Cowork, and Claude Code together**: see [Choose a rollout route](https://claude.com/docs/plugins/org-rollout#choose-a-rollout-route) on claude.com.
> * **The plugins page in claude.ai's admin settings**: you turn plugins on for members' claude.ai accounts on the [plugins page in **Organization settings**](https://claude.ai/admin-settings/skills?tab=inventory). Those plugins reach Claude Code as [synced plugins](/docs/en/plugins/loading#synced-plugins).

To review the policy keys in one place, see the [control matrix](#control-matrix).

## Pre-install and require plugins

A marketplace is a catalog of plugins that Claude Code fetches from a git repository, a URL, or a local path. Once you register a marketplace on a machine, Claude Code can install plugins from it.

To install plugins for a fleet, set two keys together in [managed settings](/docs/en/managed-settings), the policy file or server-delivered policy that every machine in your organization reads. `extraKnownMarketplaces` registers a marketplace on each machine, and `enabledPlugins` names the plugins to install and enable from that marketplace. [Choose a delivery mechanism](#choose-a-delivery-mechanism) covers how managed settings reach each machine.

### Choose a delivery mechanism

Managed settings reach a machine through one of three delivery mechanisms:

* **Server-managed settings**: set the plugin keys as JSON at [**Organization settings > Claude Code > Managed settings**](https://claude.ai/admin-settings/claude-code). Requires an [Owner role](/docs/en/server-managed-settings#access-control) in your Claude organization.
* **MDM policies**: on macOS, deliver a plist whose top-level keys are the settings keys. On Windows, store the whole JSON document as a string in a registry value. The plist domain and the registry key are in [Where each mechanism stores the policy](/docs/en/managed-settings#where-each-mechanism-stores-the-policy).
* **Managed settings file**: place a `managed-settings.json` at the platform's system path. You can also add files to the `managed-settings.d/` drop-in directory beside it. The file paths per platform are in [Where each mechanism stores the policy](/docs/en/managed-settings#where-each-mechanism-stores-the-policy), and the drop-in merge rules are in [Split a file-based policy across teams](/docs/en/managed-settings#split-a-file-based-policy-across-teams).

Use server-managed settings if you have a Claude for Teams or Enterprise organization on claude.ai and your devices aren't all under MDM. Otherwise use an MDM policy or the managed settings file. For the trade-off, see [Choose between server-managed and endpoint-managed settings](/docs/en/server-managed-settings#choose-between-server-managed-and-endpoint-managed-settings).
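
As a minimal sketch of the file-based mechanism, these commands stage a plugin policy as a drop-in file. `POLICY_DIR`, its default value, and the file name `plugins.json` are hypothetical. Substitute your platform's system path when you deploy.

```bash theme={null}
# Hypothetical staging directory; set it to the platform's system path when you deploy.
POLICY_DIR="${POLICY_DIR:-./managed-staging}"

# The drop-in directory sits beside managed-settings.json.
mkdir -p "$POLICY_DIR/managed-settings.d"

# plugins.json is a hypothetical file name.
cat > "$POLICY_DIR/managed-settings.d/plugins.json" <<'EOF'
{
  "extraKnownMarketplaces": {
    "your-marketplace": {
      "source": { "source": "github", "repo": "your-org/your-marketplace" }
    }
  },
  "enabledPlugins": { "code-formatter@your-marketplace": true }
}
EOF
```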

#### Which managed source applies on a machine

By default, Claude Code reads most keys from one managed settings source and [selects it by rank](/docs/en/managed-settings#how-claude-code-combines-managed-sources): server-managed settings first, then MDM policies, then the managed settings file. Set the plugin keys in every source you deploy, because a session can [run without your server-managed settings](/docs/en/server-managed-settings#platform-availability).
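
The default ranking can be modeled with a small helper. This is an illustration, not Claude Code's implementation: `pick_source` and the labels `server`, `mdm`, and `file` are hypothetical, and the model ignores keys that don't follow the single-source rule.

```bash theme={null}
# Hypothetical helper that models the default ranking; not part of Claude Code.
# Arguments: the managed sources that reach a session, in any order.
# Prints the highest-ranked one, or fails when none is present.
pick_source() {
  for ranked in server mdm file; do
    for present in "$@"; do
      if [ "$ranked" = "$present" ]; then
        echo "$ranked"
        return 0
      fi
    done
  done
  return 1
}

pick_source file server mdm   # prints server
pick_source file mdm          # prints mdm
```

In the second call the server-managed settings are missing, so the MDM policy is the source that needs to carry the plugin keys.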

### Require a marketplace and its plugins

Add the marketplace under `extraKnownMarketplaces`, keyed by the marketplace's own `name` from its `marketplace.json`. Then add each plugin under `enabledPlugins` as `plugin-name@marketplace-name`. Each marketplace entry carries a `source` object with a `source` field naming the type, such as `github`. This managed settings example registers an organization marketplace and force-enables two plugins from it:

```json theme={null}
{
  "extraKnownMarketplaces": {
    "your-marketplace": {
      "source": { "source": "github", "repo": "your-org/your-marketplace" },
      "autoUpdate": true
    }
  },
  "enabledPlugins": {
    "code-formatter@your-marketplace": true,
    "deploy-helper@your-marketplace": true
  }
}
```

After the settings reach a machine, Claude Code registers the marketplace and installs the two plugins no later than the user's next session. Users see them in `/plugin`, and disabling one at their own scope doesn't stop it from loading, because managed settings take precedence over every other scope.

To block a plugin at every scope and hide it from the marketplace listing, set it to `false` in the managed `enabledPlugins` instead.
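
For example, this sketch drafts a fragment that force-enables one plugin and blocks another from the same marketplace. The plugin `legacy-linter` and the draft file name are hypothetical. Merge the fragment into your managed settings.

```bash theme={null}
# Hypothetical names: block-plugin.json (draft file) and legacy-linter (plugin).
# true force-enables a plugin; false blocks it at every scope and hides it.
cat > block-plugin.json <<'EOF'
{
  "enabledPlugins": {
    "code-formatter@your-marketplace": true,
    "legacy-linter@your-marketplace": false
  }
}
EOF
```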

Adjust the `autoUpdate` and `source` fields for your marketplace:

* **`autoUpdate`**: `true` keeps the marketplace and its plugins refreshing in the background, and `false` turns that off. See [Set update policy](#set-update-policy).
* **`source`**: `github` is one of several source types. A `git` source takes a `url` for GitLab or an internal host, and a `url` source takes the address of a hosted `marketplace.json`. Every source shape is in the [marketplace reference](/docs/en/plugins/marketplace-reference).
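
A minimal sketch of the two non-GitHub shapes follows. The keys `gitlab-tools` and `hosted-tools` and the draft file name are hypothetical, and the URLs are placeholders. Each key must equal the `name` in that marketplace's own `marketplace.json`.

```bash theme={null}
# Hypothetical names: other-sources.json, gitlab-tools, hosted-tools. URLs are placeholders.
# The git source refreshes in the background; the url source has autoUpdate turned off.
cat > other-sources.json <<'EOF'
{
  "extraKnownMarketplaces": {
    "gitlab-tools": {
      "source": { "source": "git", "url": "https://gitlab.example.com/tools/plugins.git" },
      "autoUpdate": true
    },
    "hosted-tools": {
      "source": { "source": "url", "url": "https://plugins.example.com/marketplace.json" },
      "autoUpdate": false
    }
  }
}
EOF
```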

If the marketplace is a private git repository, each user needs read access to it. Claude Code clones a git-based marketplace with git on the user's machine, using stored credentials and without prompting. For users without git-host accounts, use a [seed](#seed-containers-and-ci) instead.

A managed entry also overrides a same-name marketplace entry or `--plugin-dir` copy from another source:

* **Marketplaces**: a managed marketplace entry replaces a lower-precedence entry with the same name, and the two entries' fields don't merge.
* **`--plugin-dir` copies**: `--plugin-dir` loads a plugin from a local directory for one session. For what happens when that copy's name matches a plugin your managed `enabledPlugins` names, see [Name conflicts](/docs/en/plugins/loading#name-conflicts).

Anthropic's official marketplace `claude-plugins-official` needs no `extraKnownMarketplaces` entry when `enabledPlugins` sets one of its plugins to `true`. That `name@claude-plugins-official` entry declares the marketplace by itself, wherever these keys apply. If you enable none of its plugins and still want it registered on every machine, give it an explicit entry, as [Allow the official marketplace and your own](#allow-the-official-marketplace-and-your-own) does.

### Require plugins per repository

To cover one repository's contributors instead of your whole fleet, set `extraKnownMarketplaces` and `enabledPlugins` in that repository's `.claude/settings.json`. The `extraKnownMarketplaces` entries apply only in a folder the contributor has trusted, and in an untrusted folder Claude Code ignores them without a message:

* **Interactive sessions**: Claude Code registers the marketplace only after the contributor accepts the [workspace trust dialog](/docs/en/permissions#what-runs-before-you-trust-a-folder) for that folder.
* **[Non-interactive `-p` runs](/docs/en/headless)**: the entries apply only in a folder whose trust the user already accepted interactively, or whose `hasTrustDialogAccepted` flag you set in `~/.claude.json`.

Setting `enabledPlugins` in the repository doesn't install the plugin. Once the marketplace is registered, ask each contributor to run `claude plugin install <name>@<marketplace> --scope project`. Until they do, the `/plugin` **Errors** tab can show a line ending in [`isn't installed here`](/docs/en/plugins/troubleshooting#plugin-is-enabled-in-project-settings-but-isnt-installed-here). Contributors don't need the install when a local `directory` or `file` marketplace lists the plugin with a [relative-path `source`](/docs/en/plugins/marketplace-reference#plugin-sources).
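
The two halves of a per-repository setup can be sketched as follows, assuming you run it from the repository root. The marketplace and plugin names are placeholders, and `install_project_plugin` is a hypothetical wrapper around the install command.

```bash theme={null}
# Maintainer: create the repository settings. An existing file is left alone,
# so merge these keys into it by hand in that case.
mkdir -p .claude
if [ ! -e .claude/settings.json ]; then
  cat > .claude/settings.json <<'EOF'
{
  "extraKnownMarketplaces": {
    "your-marketplace": {
      "source": { "source": "github", "repo": "your-org/your-marketplace" }
    }
  },
  "enabledPlugins": { "code-formatter@your-marketplace": true }
}
EOF
fi

# Contributor: hypothetical wrapper. Arguments: plugin name, marketplace name.
install_project_plugin() {
  claude plugin install "$1@$2" --scope project
}
```

After trusting the folder so the marketplace registers, each contributor runs `install_project_plugin code-formatter your-marketplace`.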

If you use a local `directory` or `file` source with a relative path, the path resolves against your repository's main checkout. When you run Claude Code from a git worktree, the path still points at the main checkout, so all worktrees share the same marketplace location.
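
As a sketch, this fragment for `.claude/settings.json` points at a marketplace kept inside the repository. The name `repo-tools`, the path `./tools/marketplace`, and the draft file name are hypothetical.

```bash theme={null}
# Hypothetical names: local-marketplace.json, repo-tools, ./tools/marketplace.
# The relative path resolves against the main checkout, including from a worktree.
cat > local-marketplace.json <<'EOF'
{
  "extraKnownMarketplaces": {
    "repo-tools": {
      "source": { "source": "directory", "path": "./tools/marketplace" }
    }
  },
  "enabledPlugins": { "code-formatter@repo-tools": true }
}
EOF
```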

To roll out a bundle of plugins with dependencies, put the bundle plugin in `enabledPlugins`, as [Plugin dependencies](/docs/en/plugins/dependencies) describes.

### When each surface applies the plugin keys

The table shows when each kind of Claude Code session applies `extraKnownMarketplaces` and `enabledPlugins`, from managed settings and from a repository's `.claude/settings.json`. For the Desktop app and the IDE extensions, see [Install a plugin](/docs/en/plugins/install#install-a-plugin).

| Surface | Managed `extraKnownMarketplaces` and `enabledPlugins` | Repository `.claude/settings.json` |
| :- | :- | :- |
| Terminal, interactive | Applied at session start on every machine that receives the settings | `extraKnownMarketplaces` applied after trust; `enabledPlugins` applied at session start |
| `-p` and CI | Applied at session start, with installs running in the background | `extraKnownMarketplaces` in trusted folders only; `enabledPlugins` applied |
| Cloud sessions | In an Anthropic-hosted environment, only server-managed settings reach the session, which waits for them before it installs plugins. MDM policies and managed settings files stay on the user's machine. For a self-hosted environment, see [Where and when a policy applies](/docs/en/managed-settings#where-and-when-a-policy-applies) | See [What carries over from your setup](/docs/en/cloud-environments#what-carries-over-from-your-setup) |

In a `-p` or CI run, marketplaces and plugins install in the background, so a plugin can be missing from the first turn. Set `CLAUDE_CODE_SYNC_PLUGIN_INSTALL=1` to make the run wait for the install before its first query.

### Confirm the rollout

Check that the marketplace and plugins arrived on a machine or in a CI run:

* **On one machine**: start Claude Code and run `/plugin`. The marketplace and the plugins are listed.
* **In CI**: run `claude -p` with `--output-format stream-json --verbose`. The `init` event lists the loaded plugins under `plugins`.
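
The CI check can be scripted roughly as follows. Both functions are hypothetical, and the sketch assumes one JSON event per line, with the plugin's name appearing as a quoted string on the `init` line. It uses a plain text match rather than parsing the JSON.

```bash theme={null}
# Hypothetical helper: reads stream-json on stdin and succeeds when a line
# containing "init" also contains the quoted plugin name.
# Assumption: one event per line, with the name as a quoted JSON string.
has_plugin() {
  grep -F '"init"' | grep -qF "\"$1\""
}

# Hypothetical helper: waits for background installs, then checks for one plugin.
check_rollout() {
  CLAUDE_CODE_SYNC_PLUGIN_INSTALL=1 \
    claude -p "ok" --output-format stream-json --verbose | has_plugin "$1"
}
```

A CI step such as `check_rollout code-formatter` then exits nonzero when the name isn't found.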

## Seed containers and CI

For container images and CI runners that can't clone at runtime, pre-populate a plugins directory at build time and point `CLAUDE_CODE_PLUGIN_SEED_DIR` at it. Claude Code registers the seed's marketplaces at startup and loads plugin caches from the seed in place, without cloning.

A seed also serves users who have no git-host account.

> [!NOTE]
>
> In CI/CD environments, configure a git credential helper before installing plugins from private repositories. On GitHub Actions, export a token with read access to the marketplace repository as `GH_TOKEN`, then run `gh auth setup-git`. The default workflow token can only access the workflow's own repository, so a private marketplace in another repository needs a personal access token or app token.
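
A minimal sketch of that credential setup follows, assuming the GitHub CLI is installed. `MARKETPLACE_READ_TOKEN` and `setup_marketplace_git` are hypothetical names for your CI secret and a wrapper function.

```bash theme={null}
# Hypothetical wrapper. MARKETPLACE_READ_TOKEN is a hypothetical CI secret
# with read access to the marketplace repository.
setup_marketplace_git() {
  # Stop with an error when the secret is unset or empty.
  : "${MARKETPLACE_READ_TOKEN:?set a token that can read the marketplace repository}"
  export GH_TOKEN="$MARKETPLACE_READ_TOKEN"
  # Configure git to use gh as its credential helper.
  gh auth setup-git
}
```

Keep `GH_TOKEN` set in the step that installs the plugins, because git calls the credential helper when it clones.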

**1. Install into the seed at build time**

Set `CLAUDE_CODE_PLUGIN_CACHE_DIR` to the seed path so the marketplace and plugins install there instead of `~/.claude/plugins`:

```bash theme={null}
CLAUDE_CODE_PLUGIN_CACHE_DIR=/opt/claude-seed claude plugin marketplace add your-org/your-marketplace
CLAUDE_CODE_PLUGIN_CACHE_DIR=/opt/claude-seed claude plugin install code-formatter@your-marketplace
```

The seed has the same layout as `~/.claude/plugins`: `known_marketplaces.json`, `marketplaces/<name>/`, and `cache/<marketplace>/<plugin>/<version>/`. You can mount the seed at a different path than you built it at.
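
To fail an image build early, you can check for that layout. `check_seed` is a hypothetical helper, and it tests only that the expected paths exist, not that their contents are valid.

```bash theme={null}
# Hypothetical helper. Arguments: seed path, marketplace name, plugin name.
# Succeeds when the registry file, marketplace directory, and plugin cache directory exist.
check_seed() {
  [ -f "$1/known_marketplaces.json" ] &&
    [ -d "$1/marketplaces/$2" ] &&
    [ -d "$1/cache/$2/$3" ]
}
```

For the seed built in this step, run `check_seed /opt/claude-seed your-marketplace code-formatter`.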

**2. Point the runtime at the seed**

Set `CLAUDE_CODE_PLUGIN_SEED_DIR=/opt/claude-seed` in the container's environment. To use several seeds, separate their paths with `:` on Unix or `;` on Windows. Claude Code uses the first seed that contains a given marketplace or plugin cache.

**3. Enable the plugins**

The plugins in a seed aren't enabled on their own. Set `enabledPlugins` for each seed plugin you want loaded, in managed settings or in the repository's `.claude/settings.json`.
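
Steps 2 and 3 together might look like this on Unix. The second seed `/opt/team-seed` and the draft file name are hypothetical. Merge the fragment into managed settings or the repository's `.claude/settings.json`.

```bash theme={null}
# Two seeds separated by ":"; the first one containing a marketplace or cache is used.
# /opt/team-seed is a hypothetical second seed.
export CLAUDE_CODE_PLUGIN_SEED_DIR=/opt/claude-seed:/opt/team-seed

# seed-enable.json is a hypothetical draft file name.
cat > seed-enable.json <<'EOF'
{
  "enabledPlugins": { "code-formatter@your-marketplace": true }
}
EOF
```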

To verify a seed, run `claude -p` with `--output-format stream-json --verbose` in the image. In the `init` event's `plugins` list, each loaded plugin's `path` is under the seed, such as `/opt/claude-seed/cache/your-marketplace/code-formatter/1.0.0`.
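
A rough way to automate that check is to look for the seed prefix on the `init` line. `loads_from_seed` is hypothetical, and it assumes one JSON event per line with unescaped `/` characters in paths.

```bash theme={null}
# Hypothetical helper. Arguments: seed path, marketplace name, plugin name.
# Succeeds when the init line contains a quoted path under the seed's cache.
# Assumption: one event per line, with "/" left unescaped in JSON strings.
loads_from_seed() {
  claude -p "ok" --output-format stream-json --verbose |
    grep -F '"init"' | grep -qF "\"$1/cache/$2/$3/"
}
```

For the example path, run `loads_from_seed /opt/claude-seed your-marketplace code-formatter` inside the image.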

Seed marketplaces follow these rules:

* **Read-only**: Claude Code never writes to the seed and forces `autoUpdate` off for seed marketplaces.
* **Build from the declared source**: if user or managed settings declare a seed marketplace's name in `extraKnownMarketplaces`, build the seed from the same source and `ref` that the entry declares.
* **Opting out**: when the repository's settings enable a seed plugin, users opt out with `claude plugin disable`, not by removing the marketplace.
* **Update and remove fail**: on a seed marketplace, `claude plugin marketplace update <name>` and `remove` without `--scope` fail with a message that names the seed directory.
* **Policy still applies**: the [allowlist and blocklist](#restrict-what-users-can-install) check a seed marketplace's recorded source too. Allow the source you built the seed from.

For fleets with no outbound git access, combine a seed with `directory` or `file` marketplace sources on a shared mount. Set `CLAUDE_CODE_DISABLE_NONESSENTIAL_TRAFFIC=1` as well, which also turns off [plugin auto-update](/docs/en/plugins/loading#when-auto-update-runs). If a proxy is available, see [Proxy configuration](/docs/en/network-config#proxy-configuration) for the variables to set.
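
A minimal sketch of that combination follows. The mount path `/mnt/shared/marketplace`, the name `offline-tools`, and the draft file name are hypothetical.

```bash theme={null}
# Load plugin caches from the seed, and turn off nonessential traffic,
# which also turns off plugin auto-update.
export CLAUDE_CODE_PLUGIN_SEED_DIR=/opt/claude-seed
export CLAUDE_CODE_DISABLE_NONESSENTIAL_TRAFFIC=1

# Hypothetical names: offline-policy.json, offline-tools, /mnt/shared/marketplace.
cat > offline-policy.json <<'EOF'
{
  "extraKnownMarketplaces": {
    "offline-tools": {
      "source": { "source": "directory", "path": "/mnt/shared/marketplace" }
    }
  }
}
EOF
```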

## Restrict what users can install

The managed `strictKnownMarketplaces` allowlist and `blockedMarketplaces` blocklist decide which marketplace sources plugins may come from. A marketplace's source is the git repository, URL, or local path that Claude Code fetches it from. Both lists match the source of the marketplace a plugin comes from, not the plugin's own entry inside that marketplace.

For the common lockdown, which allows the official marketplace and your own, see [Allow the official marketplace and your own](#allow-the-official-marketplace-and-your-own). Pair it with [`disableSideloadFlags`](#control-matrix) so users can't load plugins from a local directory or URL either.

Both lists apply before anything downloads and again at session start:

* **Before a download**: the lists apply when a user adds a marketplace and on every install, update, refresh, and auto-update.
* **At session start**: Claude Code checks installed marketplace plugins again. When a list stops one from loading, `/plugin` shows an error such as one of these:
  * `Marketplace "<name>" is not in the allowed marketplace list`
  * `Marketplace "<name>" is blocked by enterprise policy`

Where the two lists are enforced depends on where you set them:

* **The claude.ai admin console**: Claude Code enforces both lists in the sessions that [read server-managed settings](/docs/en/managed-settings#where-and-when-a-policy-applies). claude.ai checks them when anyone in your organization adds a marketplace from a git repository on claude.ai, or from the Desktop app's **Customize** or **Plugins** page outside the Code tab.

  That covers a marketplace a member adds for their own account and one added for the whole organization. claude.ai refuses a repository that the allowlist doesn't allow or that the blocklist names. It doesn't re-check a marketplace that was added in either place before you set the lists, and it doesn't check uploaded plugins.

  If you [give groups different settings](/docs/en/server-managed-settings#give-groups-different-settings), claude.ai checks a marketplace added for the whole organization against the allowlist in the catch-all configuration, **Everyone else**.
* **A managed settings file, OS-level policy, or other managed source**: Claude Code enforces both lists where it reads that source. claude.ai doesn't read it.

While any allowlist is set, or a blocklist names any source other than [`skills-dir`](#blocklist-with-blockedmarketplaces), a plugin whose marketplace Claude Code can't find doesn't load. `/plugin` shows the policy error for it rather than a not-found error. The common case is a stale `enabledPlugins` entry for a marketplace nobody registered.

### Control matrix

The table lists each plugin policy key, what it enforces, and what it can't do.

| Key | What it enforces | What it can't do |
| :- | :- | :- |
| `strictKnownMarketplaces` | Allowlist of marketplace sources. `[]` blocks every source, including the official marketplace. Alias: `allowedMarketplaces` | Doesn't register a marketplace, restrict entries inside an allowed marketplace, or block `--plugin-dir` |
| `blockedMarketplaces` | Blocklist of marketplace sources, checked before the allowlist | Doesn't block a marketplace already registered from a source it doesn't match |
| `syncClaudeAiPlugins` | Set `false` to stop terminal sessions from downloading and loading the plugins [synced from claude.ai](/docs/en/plugins/loading#synced-plugins) for each user's account. Requires Claude Code v2.1.273 or later | Doesn't turn off a single synced plugin. For that, set `"<name>@synced": false` in [`enabledPlugins`](/docs/en/settings-reference#enabledplugins) |
| `enabledPlugins` | `true` force-enables, `false` blocks at every scope and hides the plugin | Doesn't install a plugin whose marketplace isn't registered or allowed |
| `disableSideloadFlags` | Rejects `--plugin-dir`, `--plugin-url`, `--agents`, the Agent SDK `plugins` option, and folders named in the [`CLAUDE_CODE_PLUGIN_DIRS`](/docs/en/env-vars#variables) variable at startup. Rejects `--mcp-config` too, unless every MCP server in it is an [in-process `type: "sdk"` entry](/docs/en/agent-sdk/mcp#sdk-mcp-servers). Still accepts a `--mcp-config` server whose name you list in the [`allowedMcpConfigFlagServers`](/docs/en/settings-reference#allowedmcpconfigflagservers) setting. A session with that server runs without `--plugin-dir` plugins. Refuses plugin folders an Agent SDK application adds mid-session with the [`addPlugins`](/docs/en/agent-sdk/typescript#load-more-plugin-folders-with-addplugins) option | Doesn't restrict `.mcp.json`, `claude mcp add`, or servers a local Agent SDK application adds with the [`setMcpServers()`](/docs/en/agent-sdk/typescript#mcpsetserversresult) method. Pair it with the [`allowedMcpServers`](/docs/en/managed-mcp) setting |
| `disableCommandPluginSources` | Blocks plugins with a [`command` source](/docs/en/plugins/marketplace-reference#command-plugin-source), which install by running a command on the user's machine. They can't install or update, and they stop loading in terminal sessions. See the [setting's entry](/docs/en/settings-reference#disablecommandpluginsources) for its default and the `headersHelper` commands it also blocks | Doesn't block other source types |
| `allowManagedHooksOnly` | Restricts which hooks run. See [`allowManagedHooksOnly`](/docs/en/settings-reference#allowmanagedhooksonly) | Doesn't trust hooks from plugins users enable themselves |
| [`allowManagedPermissionRulesOnly`](/docs/en/settings-reference#allowmanagedpermissionrulesonly) | Ignores the `allowed-tools` field in a plugin's skills and commands, apart from [exempt sources](#exempt-plugins-from-managed-only-rules) | Doesn't stop a plugin from loading |
| `strictPluginOnlyCustomization` | Blocks skills, agents, hooks, and MCP servers from user and project sources. It also stops [skills-directory plugins](#keep-skills-directory-plugins-loading) from loading. Set `true` to cover all four types, or an array of `skills`, `agents`, `hooks`, and `mcp` values such as `["skills", "hooks"]` to cover some | Doesn't restrict which plugins users install, or reject the CLI flags that sideload plugins, agents, and MCP servers. Pair it with `strictKnownMarketplaces` and `disableSideloadFlags` |
| `pluginSuggestionMarketplaces` | Marketplaces whose plugins may appear as install suggestions in the terminal. See [Recommend plugins](#recommend-plugins) | Doesn't affect the built-in tips |
| `pluginTrustMessage` | Appends your text to the [trust warning](/docs/en/plugins/security#trust-warning-before-you-install) in the `/plugin` details pane. On v2.1.339 or later, users who [type `/plugin install`](/docs/en/plugins/install#install-a-plugin) with `name@marketplace` or a [git address](/docs/en/plugins/install#install-from-a-git-address) see your text after the install | Doesn't change the warning's text |
| `allowedChannelPlugins` | Replaces the default list of plugins allowed to push channel messages. Requires `channelsEnabled: true` | See [Restrict which channel plugins can run](/docs/en/channels#restrict-which-channel-plugins-can-run) |
| [`CLAUDE_CODE_DISABLE_OFFICIAL_MARKETPLACE_AUTOINSTALL=1`](/docs/en/env-vars) | Stops interactive terminal sessions from auto-registering the official marketplace | Doesn't remove a marketplace already registered. The allowlist and blocklist gate the same auto-registration without it. A machine that started once with it set doesn't resume auto-registration after you unset it |
| [`allowManagedModsOnly`](/docs/en/plugins/mods/admin#stop-user-installed-mods-from-loading) | Stops every installed [mod](/docs/en/plugins/mods/overview) that doesn't [count as your organization's](/docs/en/plugins/mods/admin#install-your-organizations-mods) from running its hooks | Doesn't stop a plugin that contains a mod from installing. For that, use the marketplace keys in this table |

Every key in the table is a managed setting, apart from these:

* **`enabledPlugins`**: you can set it in any scope, and managed settings lock it.
* **`syncClaudeAiPlugins`**: each user can also set it in their own user or local settings. See its [scope in the settings reference](/docs/en/settings-reference#syncclaudeaiplugins).
* **`CLAUDE_CODE_DISABLE_OFFICIAL_MARKETPLACE_AUTOINSTALL`**: this is an environment variable that you deliver through the managed `env` block shown under [Turn updates off for the whole fleet](#turn-updates-off-for-the-whole-fleet).
* **`allowManagedModsOnly`**: this is an option on a built-in plugin, which you set under `pluginConfigs` in managed settings. See [Stop user-installed mods from loading](/docs/en/plugins/mods/admin#stop-user-installed-mods-from-loading).

Each settings key here has an entry in the [settings reference](/docs/en/settings-reference).
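
Because each key leaves a gap, several are meant to be paired. This sketch drafts one such pairing for managed settings and delivers the environment variable through the `env` block. The draft file name is hypothetical, `your-org` is a placeholder, and the choice of `skills` and `hooks` is only an example.

```bash theme={null}
# paired-controls.json is a hypothetical draft file name; your-org is a placeholder.
# strictPluginOnlyCustomization blocks skills and hooks from user and project sources,
# strictKnownMarketplaces limits installs, and disableSideloadFlags rejects the sideload flags.
cat > paired-controls.json <<'EOF'
{
  "strictPluginOnlyCustomization": ["skills", "hooks"],
  "strictKnownMarketplaces": [
    { "source": "github", "repo": "your-org/*" }
  ],
  "disableSideloadFlags": true,
  "env": {
    "CLAUDE_CODE_DISABLE_OFFICIAL_MARKETPLACE_AUTOINSTALL": "1"
  }
}
EOF
```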

#### Aliases for the marketplace keys

`strictKnownMarketplaces` can also be spelled `allowedMarketplaces`, and `extraKnownMarketplaces` can also be spelled `additionalMarketplaces`.

* **Version**: the aliases require Claude Code v2.1.232 or later, and older clients ignore them. In a file that a mixed fleet reads, keep the canonical names.
* **Both spellings set**: when a file sets both spellings, the canonical key's value applies.

### Allowlist with `strictKnownMarketplaces`

Set the allowlist to a list of these source objects. Most entries match exactly, `hostPattern` and `pathPattern` entries match as regular expressions, and `github` owner wildcards match by owner:

* **`github`**: `{ "source": "github", "repo": "your-org/approved-plugins" }`, with optional `ref` and `path`.
* **`github` owner wildcard**: `{ "source": "github", "repo": "your-org/*" }` matches every repository under that owner. The `*` must stand for the whole repository name. Claude Code ignores entries such as `*/plugins` and `your-org/tools-*` as invalid, so they match nothing. Requires Claude Code v2.1.223 or later.
* **`git`**: `{ "source": "git", "url": "https://gitlab.example.com/tools/plugins.git" }`, with optional `ref` and `path`.
* **`url`**: `{ "source": "url", "url": "https://plugins.example.com/marketplace.json" }`.
* **`file` and `directory`**: `{ "source": "file", "path": "/opt/marketplace/marketplace.json" }` or `{ "source": "directory", "path": "/opt/marketplace/plugins" }`, with absolute paths.
* **`hostPattern`**: `{ "source": "hostPattern", "hostPattern": "^github\\.example\\.com$" }`, matched against the host of `github`, `git`, and `url` sources. The pattern matches anywhere in the hostname, so anchor it with `^` and `$` as shown to match the whole host. A `github` source always counts as `github.com`. Use a `hostPattern` entry for a GitHub Enterprise Server or GitLab host where developers create their own marketplaces. The [GHES page](/docs/en/github-enterprise-server#allowlist-ghes-marketplaces-in-managed-settings) has the worked example.
* **`pathPattern`**: `{ "source": "pathPattern", "pathPattern": "^/opt/approved/" }`, matched against the `path` of `file` and `directory` sources. The pattern matches anywhere in the path, so start it with `^` to pin a directory prefix.
* **`skills-dir`**: `{ "source": "skills-dir" }` matches no marketplace. For what it does, see [Keep skills-directory plugins loading](#keep-skills-directory-plugins-loading).
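
To see why the anchors matter, you can try the patterns locally. This sketch uses `grep -E` as a stand-in for Claude Code's regular expression engine, which is an assumption that should hold for patterns this simple. The `matches` helper and the sample host and path are hypothetical.

```bash theme={null}
# Hypothetical helper. Arguments: pattern, value. Succeeds when the pattern matches.
# Assumption: grep -E treats these simple patterns as Claude Code does.
matches() {
  printf '%s\n' "$2" | grep -Eq "$1"
}

# Unanchored, the pattern also admits a lookalike host.
matches 'github\.example\.com' 'github.example.com.attacker.test' && echo "match"

# Anchored at both ends, it rejects the lookalike.
matches '^github\.example\.com$' 'github.example.com.attacker.test' || echo "no match"

# A leading ^ pins the directory prefix.
matches '^/opt/approved/' '/tmp/opt/approved/plugins' || echo "no match"
```

In the JSON settings file, write each backslash twice, as in `"^github\\.example\\.com$"`.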

#### How entries match

A `url` entry matches on its `url` value; `headers` aren't compared. For `github` and `git` entries, the `repo` or `url` must match, and the `ref` and the `path` must each match or be absent on both sides:

* An entry without `ref` doesn't cover a source with `ref: "main"`.
* An entry for `your-org/your-marketplace` doesn't cover a `git` URL that clones the same repository.
* A trailing slash, a `.git` suffix, or `ssh://` in place of `https://` makes a URL a different value.

If developers add a marketplace from more than one source, add an entry for each source.
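
For example, this sketch allows one repository under three forms, assuming developers add it with no ref, pinned to `main`, or by its `https://` clone URL. The draft file name is hypothetical and the repository is a placeholder.

```bash theme={null}
# allow-variants.json is a hypothetical draft file name; the repository is a placeholder.
# Each entry covers one exact form: no ref, ref "main", and the git clone URL.
cat > allow-variants.json <<'EOF'
{
  "strictKnownMarketplaces": [
    { "source": "github", "repo": "your-org/your-marketplace" },
    { "source": "github", "repo": "your-org/your-marketplace", "ref": "main" },
    { "source": "git", "url": "https://github.com/your-org/your-marketplace.git" }
  ]
}
EOF
```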

Owner-wildcard entries follow the same exact-match rule for `ref`, and they match any `path` inside the repository unless the entry pins one. Wildcard matching is case-sensitive on the allowlist.

#### Keep skills-directory plugins loading

Skills-directory plugins are the plugins users keep under `~/.claude/skills/` or a project's `.claude/skills/` in folders that carry a `.claude-plugin/plugin.json`. If you set any allowlist without a `{ "source": "skills-dir" }` entry, these plugins stop loading. If you lock any customization type with [`strictPluginOnlyCustomization`](/docs/en/settings-reference#strictpluginonlycustomization), they stop loading whether or not the entry is present. The allowlist doesn't apply to plain [skills](/docs/en/skills), meaning a `SKILL.md` without that manifest.

#### Marketplaces hosted on claude.ai

The allowlist and blocklist match a [marketplace hosted on claude.ai](/docs/en/plugins/install#add-from-claude-ai) by its host. To allow or block one, add a `hostPattern` entry that matches `claude.ai` to `strictKnownMarketplaces` or `blockedMarketplaces`. On the allowlist, such an entry admits your organization's claude.ai marketplaces and the claude.ai default marketplaces, but not a marketplace made of a member's own claude.ai uploads or one whose scope claude.ai didn't state. Requires Claude Code v2.1.273 or later.
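
A minimal sketch of the allowlist form follows, with the pattern anchored to the whole host. The draft file name is hypothetical. Put the same entry under `blockedMarketplaces` to block instead.

```bash theme={null}
# allow-claude-ai.json is a hypothetical draft file name.
# The quoted heredoc keeps the doubled backslash that JSON requires.
cat > allow-claude-ai.json <<'EOF'
{
  "strictKnownMarketplaces": [
    { "source": "hostPattern", "hostPattern": "^claude\\.ai$" }
  ]
}
EOF
```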

#### Lock every source out

An empty allowlist, `[]`, locks every marketplace source out, including the official marketplace.

This lockdown doesn't cover the plugins [synced from claude.ai](/docs/en/plugins/loading#synced-plugins), which Claude Code downloads from each user's account rather than from a marketplace. To stop those as well, turn off the **Plugins and skills** setting on claude.ai for your organization. To stop them in terminal sessions and keep that setting on, set [`syncClaudeAiPlugins`](/docs/en/settings-reference#syncclaudeaiplugins) to `false` in managed settings.
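
As a sketch, this fragment combines the empty allowlist with the sync switch for terminal sessions. It also adds `disableSideloadFlags`, since the allowlist alone doesn't block `--plugin-dir`. The draft file name is hypothetical.

```bash theme={null}
# lockdown.json is a hypothetical draft file name.
# [] blocks every marketplace source, syncClaudeAiPlugins stops synced plugins in
# terminal sessions, and disableSideloadFlags rejects flags such as --plugin-dir.
cat > lockdown.json <<'EOF'
{
  "strictKnownMarketplaces": [],
  "syncClaudeAiPlugins": false,
  "disableSideloadFlags": true
}
EOF
```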

### Blocklist with `blockedMarketplaces`

`blockedMarketplaces` takes the same source objects as [`strictKnownMarketplaces`](#allowlist-with-strictknownmarketplaces) and is checked first, so a source on both lists is blocked. Blocklist matching is wider than allowlist matching:

* The `git@` and `https://` forms, `.git` suffixes, and trailing slashes of one `github.com` repository all match the same entry.
* A `github` entry also blocks the equivalent `git` URL, and the other way around.
* For an `owner/*` entry, the owner comparison is case-insensitive.
* An entry without `ref` or `path` blocks every ref and path of the repositories it matches.

This entry blocks every marketplace repository under one GitHub owner:

```json theme={null}
{
  "blockedMarketplaces": [
    { "source": "github", "repo": "untrusted-org/*" }
  ]
}
```

The `url` entries in `blockedMarketplaces` also apply when a user adds an `https://` repository URL that Claude Code [clones rather than fetches](/docs/en/plugins/cli-reference#plugin-marketplace-add), such as a bare `github.com` or `gitlab.com` repository URL. The user can't add that URL if an entry names it. The match ignores the `.git` suffix and any ref the user appends after `#`. Requires Claude Code v2.1.232 or later.

A `{ "source": "skills-dir" }` entry here stops [skills-directory plugins](#keep-skills-directory-plugins-loading) in both `~/.claude/skills/` and a project's `.claude/skills/` from loading.
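
Both entry types can be sketched in one blocklist. The GitLab repository URL and the draft file name are hypothetical.

```bash theme={null}
# Hypothetical names: blocklist.json and the untrusted-group/plugins repository.
# The url entry also covers that URL with a .git suffix or a #ref appended.
# The skills-dir entry stops skills-directory plugins from loading.
cat > blocklist.json <<'EOF'
{
  "blockedMarketplaces": [
    { "source": "url", "url": "https://gitlab.com/untrusted-group/plugins" },
    { "source": "skills-dir" }
  ]
}
EOF
```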

### Allow the official marketplace and your own

Most organizations allow the official marketplace and their own, and register both so every machine has them. This managed settings policy allows both marketplaces, registers both, force-enables two plugins, and rejects `--plugin-dir`:

```json theme={null}
{
  "strictKnownMarketplaces": [
    { "source": "github", "repo": "anthropics/claude-plugins-official" },
    { "source": "github", "repo": "your-org/*" },
    { "source": "skills-dir" }
  ],
  "extraKnownMarketplaces": {
    "claude-plugins-official": {
      "source": { "source": "github", "repo": "anthropics/claude-plugins-official" }
    },
    "your-marketplace": {
      "source": { "source": "github", "repo": "your-org/your-marketplace" },
      "autoUpdate": true
    }
  },
  "enabledPlugins": {
    "code-formatter@your-marketplace": true,
    "deploy-helper@your-marketplace": true
  },
  "disableSideloadFlags": true
}
```

On a machine with this policy, adding any source outside the list, for example `/plugin marketplace add https://example.com/other-marketplace.git`, fails with a message containing `is blocked by enterprise policy` followed by the allowed sources. `claude --plugin-dir ./x` exits with a message naming `disableSideloadFlags`.

If you remove the `{ "source": "skills-dir" }` entry from this allowlist, [skills-directory plugins](#keep-skills-directory-plugins-loading) stop loading.

Register both marketplaces with explicit `extraKnownMarketplaces` entries, as this policy does, rather than relying on the allowlist or on the official marketplace registering itself:

* **The allowlist doesn't register anything**: an `extraKnownMarketplaces` entry does, and it must itself pass the allowlist. Claude Code refuses to register a managed marketplace whose source the allowlist doesn't match.
* **The official marketplace registers itself only in an interactive terminal session**: even there, it registers only when the allowlist permits it. A `-p` run or a terminal attached to a cloud session never registers it.
* **A blocked attempt is remembered**: if a machine ever ran under a policy that blocked the official marketplace, Claude Code records the blocked attempt and doesn't retry after the policy changes. An empty-allowlist (`[]`) lockdown is one such policy. That machine registers the official marketplace again only through an `extraKnownMarketplaces` entry such as the one in this policy, an `enabledPlugins` entry for one of its plugins, or a manual `/plugin marketplace add`.

## Exempt plugin `allowed-tools` frontmatter from managed-only rules

If you turn on the [`allowManagedPermissionRulesOnly`](/docs/en/settings-reference#allowmanagedpermissionrulesonly) setting, developers can get permission prompts for tools that a plugin's skills and commands pre-approve in their [`allowed-tools`](/docs/en/skills#pre-approve-tools-for-a-skill) field. To exempt that field in your own marketplace's plugins, declare that marketplace in the managed `extraKnownMarketplaces` setting, as [Allow the official marketplace and your own](#allow-the-official-marketplace-and-your-own) shows.

In Claude Code v2.1.284 or later, the `allowManagedPermissionRulesOnly` setting applies to that field in plugins from every source except these:

* **Marketplaces in your managed settings**: a marketplace declared in `extraKnownMarketplaces`, or matched by a [`strictKnownMarketplaces`](#allowlist-with-strictknownmarketplaces) entry other than a `hostPattern` or `pathPattern` entry. Entries that an embedding host supplies as [parent settings](/docs/en/managed-settings#let-an-embedding-host-add-policy) don't count.
* **Your organization's [claude.ai marketplaces](/docs/en/plugins/install#add-from-claude-ai)**: a marketplace your organization added, or a default marketplace that claude.ai hosts itself. It counts when the developer is signed in to that organization, with or without an `extraKnownMarketplaces` entry. A marketplace of a member's own uploads doesn't count.
* **Anthropic**: built-in plugins, and an [official marketplace](/docs/en/plugins/security#official-marketplace-names) registered from Anthropic's GitHub organization with no `ref` or `path` field. In cloud sessions, [synced plugins](/docs/en/plugins/loading#synced-plugins) that claude.ai marks as official count too.
* **Session-only plugins**: for example, a plugin loaded with the `--plugin-dir` flag, apart from the [Claude Desktop and `anthropic-skills` cases](/docs/en/settings-reference#allowmanagedpermissionrulesonly). To block that flag, turn on the [`disableSideloadFlags`](#control-matrix) setting.
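
As a minimal sketch, a managed policy that exempts your own marketplace and blocks the session-only route might look like this. The marketplace name `your-marketplace` and the repository `your-org/your-marketplace` are placeholders, and the sketch assumes both settings are turned on with `true`:

```json theme={null}
{
  "allowManagedPermissionRulesOnly": true,
  "disableSideloadFlags": true,
  "extraKnownMarketplaces": {
    "your-marketplace": {
      "source": { "source": "github", "repo": "your-org/your-marketplace" }
    }
  }
}
```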

If `/status` [lists a skill from your marketplace as ignored](/docs/en/skills#when-only-managed-permission-rules-apply), check that the marketplace's entry meets the conditions for its type, for example:

* **A `github` entry in `strictKnownMarketplaces`**: check that its `path` field matches the path the marketplace was added with, or that both omit it.
* **A marketplace you define inline with the `settings` source**: omit [`command`](/docs/en/plugins/marketplace-reference#command-plugin-source) plugin entries. Give each [`npm` plugin entry](/docs/en/plugins/marketplace-reference#npm-plugin-source) a `registry` field and a bare `package` name such as `@example/formatter`, with no version, URL, or `npm:` alias in it.
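
This sketch shows an inline marketplace whose `npm` entry follows those conditions. The names `inline-tools` and `formatter` and the registry URL are placeholders. The `name` and `plugins` layout of the `settings` source is an assumption, so check it against the [marketplace reference](/docs/en/plugins/marketplace-reference#marketplace-sources):

```json theme={null}
{
  "extraKnownMarketplaces": {
    "inline-tools": {
      "source": {
        "source": "settings",
        "name": "inline-tools",
        "plugins": [
          {
            "name": "formatter",
            "source": {
              "source": "npm",
              "package": "@example/formatter",
              "registry": "https://npm.example.com"
            }
          }
        ]
      }
    }
  }
}
```

A `package` value such as `@example/formatter@1.0.0` wouldn't qualify, because it includes a version.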

## Set update policy

You can set update policy per marketplace, for the whole fleet, or per user group through release channels.

### Turn auto-update on or off per marketplace

Plugin auto-update runs in the background after startup for marketplaces that have it turned on. For which marketplaces have it on by default, see [When auto-update runs](/docs/en/plugins/loading#when-auto-update-runs). To decide for the fleet, set `"autoUpdate": true` or `false` on a managed `extraKnownMarketplaces` entry:

* If the managed entry sets the field, Claude Code refuses the user's `/plugin` toggle with an error that starts `Auto-update for '<name>' is set by`.
* If the managed entry leaves the field unset, the user's toggle persists.
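
For example, this sketch turns auto-update off for one marketplace and leaves the choice to users for another. Both marketplace names and repositories are placeholders:

```json theme={null}
{
  "extraKnownMarketplaces": {
    "reviewed-tools": {
      "source": { "source": "github", "repo": "your-org/reviewed-tools" },
      "autoUpdate": false
    },
    "team-tools": {
      "source": { "source": "github", "repo": "your-org/team-tools" }
    }
  }
}
```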

### Turn updates off for the whole fleet

To turn plugin auto-update off for every marketplace, set `DISABLE_AUTOUPDATER` in the managed `env` block, as this example does. The same variable also stops Claude Code's own updates:

```json theme={null}
{
  "env": {
    "DISABLE_AUTOUPDATER": "1"
  }
}
```

To stop Claude Code's own updates but keep plugin auto-update, add `"FORCE_AUTOUPDATE_PLUGINS": "1"` to the same block. The other [environment variables that stop plugin auto-update](/docs/en/plugins/loading#when-auto-update-runs) work the same way.
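
A minimal sketch of that combination, assuming your managed `env` block sets no other variables:

```json theme={null}
{
  "env": {
    "DISABLE_AUTOUPDATER": "1",
    "FORCE_AUTOUPDATE_PLUGINS": "1"
  }
}
```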

`DISABLE_AUTOUPDATER` doesn't cover plugins with a [`command` source](/docs/en/plugins/marketplace-reference#command-plugin-source). Every session, Claude Code re-runs the command of each such enabled plugin and installs the output if it has changed. For what stops those runs, see [When a command source re-runs](/docs/en/plugins/loading#when-a-command-source-re-runs).

### Assign release channels to user groups

To run stable and early-access channels, [host two marketplaces](/docs/en/plugins/host-marketplace#run-release-channels) that point at different refs of the same plugins. You can then give each user group its own marketplace in these ways:

* **Endpoint-managed settings**: deploy a separate [managed settings file or MDM profile](/docs/en/managed-settings#delivery-mechanisms) to each group's devices. If a device also has an organization-wide source, check [which source applies](/docs/en/managed-settings#precedence-within-the-managed-tier).
* **Claude apps gateway**: define one [gateway policy](/docs/en/claude-apps-gateway-config#managed) per group. By default, the gateway applies the first policy that matches a user, so order the policies so that each user matches their group's policy first. List every marketplace a group needs in its `extraKnownMarketplaces` map, because policies' maps don't merge.
* **Server-managed settings**: on an Enterprise plan, [give each group its own configuration](/docs/en/server-managed-settings#give-groups-different-settings) in the admin console. That configuration doesn't merge with the organization-wide one, so include every setting and marketplace the group needs.

With any of these mechanisms, give the stable group this setting:

```json theme={null}
{
  "extraKnownMarketplaces": {
    "stable-tools": {
      "source": { "source": "github", "repo": "your-org/stable-tools" },
      "autoUpdate": true
    }
  }
}
```

Give the early-access group the same setting for the second marketplace, `latest-tools`.
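
A sketch of the early-access setting, assuming the second marketplace lives in a placeholder repository named `your-org/latest-tools`:

```json theme={null}
{
  "extraKnownMarketplaces": {
    "latest-tools": {
      "source": { "source": "github", "repo": "your-org/latest-tools" },
      "autoUpdate": true
    }
  }
}
```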

## Recommend plugins

Marketplace owners can attach `relevance` signals to a plugin's entry so that Claude Code suggests the plugin when a project matches those signals.

Suggestions from a marketplace appear only when all of these conditions hold:

* The marketplace is registered on the user's machine.
* You list its name in `pluginSuggestionMarketplaces` in managed settings.
* You declare its source in the same policy, either as the marketplace's `extraKnownMarketplaces` entry or as an allowlist entry.

The official marketplace needs only the name. See [Enable suggestions in managed settings](/docs/en/plugins/relevance#enable-suggestions-in-managed-settings).
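
This sketch enables suggestions from one marketplace of your own. It assumes `pluginSuggestionMarketplaces` takes an array of names, and `your-marketplace` and its repository are placeholders:

```json theme={null}
{
  "extraKnownMarketplaces": {
    "your-marketplace": {
      "source": { "source": "github", "repo": "your-org/your-marketplace" }
    }
  },
  "pluginSuggestionMarketplaces": ["your-marketplace"]
}
```

Here the `extraKnownMarketplaces` entry both registers the marketplace and declares its source, while an allowlist entry alone only declares the source.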

> [!NOTE]
>
> In a cloud session's conversation or the desktop app's Code tab, Claude can suggest plugins whether or not you set `pluginSuggestionMarketplaces`. To turn those suggestions off, see [Turn off plugin suggestions](/docs/en/claude-code-on-the-web#turn-off-plugin-suggestions).

## Audit and review

OpenTelemetry events and the Analytics API tell you what your fleet installs and runs.

For what a plugin can run on a machine and what each trust tier permits, read [Plugin security](/docs/en/plugins/security) before you approve a marketplace.

### OpenTelemetry events

The `claude_code.plugin_installed` event records installs such as those from the `/plugin` command. The `claude_code.plugin_loaded` event records each enabled plugin at session start. Both events redact or omit third-party plugin and marketplace names unless you set `OTEL_LOG_TOOL_DETAILS=1`, as [Redacted plugin names in your backend](/docs/en/plugins/measure#redacted-plugin-names-in-your-backend) shows. Field lists are under [Plugin installed event](/docs/en/monitoring-usage#plugin-installed-event) and [Plugin loaded event](/docs/en/monitoring-usage#plugin-loaded-event).
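
As a sketch, a managed `env` block that exports these events with plugin names included might look like this. Only `OTEL_LOG_TOOL_DETAILS` comes from this page. The other variables and the choice of OTLP over gRPC are assumptions to confirm against [Monitoring usage](/docs/en/monitoring-usage), and the collector address is a placeholder:

```json theme={null}
{
  "env": {
    "CLAUDE_CODE_ENABLE_TELEMETRY": "1",
    "OTEL_LOGS_EXPORTER": "otlp",
    "OTEL_EXPORTER_OTLP_PROTOCOL": "grpc",
    "OTEL_EXPORTER_OTLP_ENDPOINT": "http://collector.example.com:4317",
    "OTEL_LOG_TOOL_DETAILS": "1"
  }
}
```

`OTEL_LOG_TOOL_DETAILS` may add detail to events other than the plugin events, so review what it exports before you turn it on for the fleet.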

### Analytics API

On the Enterprise plan, `GET /v1/organizations/analytics/plugins` returns per-plugin, per-day install and invocation counts across Claude Code and Cowork. You can group the counts by user or RBAC group. Plugin activity that reaches Anthropic without a plugin name appears in one aggregate `third-party` row. See the [endpoint reference](https://platform.claude.com/docs/en/api/admin/analytics/plugins/list) and [Access data programmatically](/docs/en/analytics#access-data-programmatically) for the key it needs.

## Plan for what managed settings can't enforce

The following requests from security reviews have no dedicated key in the current settings schema. Each entry lists the nearest existing control:

* **Per-user or per-group targeting**: deliver each group its own settings, as described in [Assign release channels to user groups](#assign-release-channels-to-user-groups).
* **Restricting entries inside an allowed marketplace**: the allowlist matches marketplace sources. To block one plugin from an allowed marketplace, set it to `false` in managed `enabledPlugins`.
* **Hiding `/plugin`**: no key disables the command. The nearest equivalent combines an allowlist naming only your marketplace, managed `enabledPlugins` entries for the plugins you supply, and `disableSideloadFlags`.
* **Gating `--plugin-dir` through the allowlist**: the allowlist doesn't cover `--plugin-dir`. `disableSideloadFlags` does.
* **Enforcing the claude.ai plugin toggles through these keys**: you can't set these keys from the [plugins page in **Organization settings**](https://claude.ai/admin-settings/skills?tab=inventory). What members and your organization turn on in claude.ai reaches the CLI as [synced plugins](/docs/en/plugins/loading#synced-plugins), which have their own controls.
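
This sketch combines the nearest equivalent to hiding `/plugin` with blocking one plugin from an allowed marketplace. All plugin, marketplace, and repository names are placeholders. It assumes `enabledPlugins` keys use the `plugin@marketplace` form and that `disableSideloadFlags` is turned on with `true`:

```json theme={null}
{
  "strictKnownMarketplaces": [
    { "source": "github", "repo": "your-org/your-marketplace" }
  ],
  "extraKnownMarketplaces": {
    "your-marketplace": {
      "source": { "source": "github", "repo": "your-org/your-marketplace" }
    }
  },
  "enabledPlugins": {
    "approved-plugin@your-marketplace": true,
    "blocked-plugin@your-marketplace": false
  },
  "disableSideloadFlags": true
}
```

The allowlist entry uses the same source as the `extraKnownMarketplaces` entry so that the marketplace can register. Because this allowlist has no `{ "source": "skills-dir" }` entry, [skills-directory plugins](#keep-skills-directory-plugins-loading) don't load under it.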

## Troubleshoot policy

If plugin policy doesn't behave as expected on a machine, check for these symptoms first:

* **The managed file didn't parse**: when a `managed-settings.json` isn't valid JSON, Claude Code refuses to start and prints [an error naming the file](/docs/en/errors#managed-settings-document-could-not-be-parsed). A file that parses but has one invalid entry keeps the rest of its policy. See [Invalid entries in managed settings](/docs/en/managed-settings#invalid-entries-in-managed-settings).
* **The managed source didn't load**: run `/status` inside Claude Code in a terminal and look for `Enterprise managed settings` in the list of setting sources. If it's missing, see [Read the source in /status](/docs/en/managed-settings#read-the-source-in-/status).
* **A user reports that a marketplace is `blocked by enterprise policy`**: to find the setting behind the message, see [Blocked by your organization](/docs/en/plugins/troubleshooting#blocked-by-your-organization).
* **A plugin the user disabled in `~/.claude/settings.json` still loads**: another settings source re-enabled it, such as a managed `enabledPlugins` entry that force-enables it. `/plugin` and `claude plugin list` show `Disabled in ~/.claude/settings.json but still loads` with that settings source.

## Next steps

* [Marketplace reference](/docs/en/plugins/marketplace-reference#marketplace-sources): the `source` values `extraKnownMarketplaces`, `strictKnownMarketplaces`, and `blockedMarketplaces` accept
* [Host and maintain a marketplace](/docs/en/plugins/host-marketplace): run the marketplace your policy points at
* [Plugin security and trust](/docs/en/plugins/security): what a plugin can do on a machine and how to review one before installing
* [Manage mods for your organization](/docs/en/plugins/mods/admin): turn off or limit mods, the plugins that run JavaScript inside Claude Code
* [Server-managed settings](/docs/en/server-managed-settings): deliver these keys from the claude.ai admin console
* [Troubleshoot plugins](/docs/en/plugins/troubleshooting#blocked-by-your-organization): the messages users see when policy blocks them