# Plugins overview
Source: https://code.claude.com/docs/en/plugins/overview

Understand what a Claude Code plugin is, when you need one instead of a standalone skill or MCP server, and which page to read to install or create one.

A Claude Code plugin is a directory of skills, agents, hooks, MCP servers, or other components that Claude Code installs and loads as one unit. Most plugins come from a marketplace, which is a catalog that lists plugins and where to fetch each one. You can also load a plugin from a folder someone gives you, or [build your own](/docs/en/plugins/create).

> [!NOTE]
>
> These cases are covered on other pages:
>
> * **You use claude.ai chat or Cowork and not Claude Code**: see [Plugins on claude.ai and in Cowork](https://claude.com/docs/plugins/overview)
> * **You built an MCP server and want it in Anthropic's directory**: see [Publish to the directory](https://claude.com/docs/directory/publish)
> * **You want Claude Code inside VS Code or a JetBrains IDE**: that's the VS Code extension or the JetBrains plugin, not a Claude Code plugin. See [Use Claude Code in VS Code](/docs/en/vs-code) or [JetBrains IDEs](/docs/en/jetbrains)

To try a plugin now, run `/plugin` in a Claude Code terminal session and install one from the **Discover** tab, which lists the plugins from your marketplaces. From there:

* [Install and manage plugins](/docs/en/plugins/install): the full install steps, scopes, and other surfaces
* [Create a plugin](/docs/en/plugins/create): build your own
* [Decide whether you need a plugin](#decide-whether-you-need-a-plugin): whether a plugin is the right tool for what you want

## Understand what a plugin is

A plugin is a directory of components, usually with a manifest. The manifest, a JSON file at `.claude-plugin/plugin.json`, gives the plugin its name and can add a version, a description, and other [metadata](/docs/en/plugins/manifest-reference). The components are what the plugin adds to Claude Code, such as:

* [**Skills**](/docs/en/plugins/components#skills): `SKILL.md` instructions that Claude loads when relevant and that you can also run as a command
* [**Agents**](/docs/en/plugins/components#agents): subagent definitions Claude can delegate to
* [**Hooks**](/docs/en/plugins/components#hooks): commands Claude Code runs at points in its lifecycle, such as after every edit
* [**A hooks module**](/docs/en/plugins/mods/overview): hooks written as JavaScript functions, which can also draw panes and add commands. A plugin that has one is called a mod. Some mods are [built into Claude Code](/docs/en/plugins/mods/overview#mods-built-into-claude-code).
* [**MCP servers**](/docs/en/plugins/components#mcp-servers): tool servers Claude Code connects to while the plugin is enabled

This diagram shows a plugin named `my-plugin` that holds a skill, an agent, hooks, and an MCP server, and what you get from each file once the plugin loads.

![Diagram in two columns joined by five straight arrows. Left, the directory of a plugin named my-plugin, holding a manifest at .claude-plugin/plugin.json, skills/review/SKILL.md, agents/reviewer.md, hooks/hooks.json, .mcp.json, and other components. Right, what each file gives you in your session: the manifest sets the plugin name, my-plugin; the skill runs as /my-plugin:review; the agent file is a subagent Claude can delegate to; the hooks file holds hooks that run on lifecycle events; and .mcp.json adds an MCP server that gives Claude tools.](https://mintcdn.com/claude-code/YB7cfQ3GGHWloF2k/images/plugin-directory.svg?fit=max\&auto=format\&n=YB7cfQ3GGHWloF2k\&q=85\&s=bc814b36681b2e30bd04f688add9b56a)
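
To make the layout concrete, here's a minimal sketch that creates a manifest and one skill, then derives the `/my-plugin:review` command from the plugin name and the skill's folder name. The paths come from the diagram. The manifest keys, the `SKILL.md` frontmatter, and the helpers `scaffold` and `skill_commands` are assumptions for illustration, so check the [manifest reference](/docs/en/plugins/manifest-reference) for the actual schema.

```python
import json
import tempfile
from pathlib import Path


def scaffold(root: Path, name: str) -> Path:
    """Hypothetical helper: create a plugin with a manifest and one skill."""
    plugin = root / name
    meta = plugin / ".claude-plugin"
    meta.mkdir(parents=True)
    # Assumed key names for the name, version, and description metadata.
    manifest = {"name": name, "version": "0.1.0", "description": "Example plugin"}
    (meta / "plugin.json").write_text(json.dumps(manifest, indent=2))

    skill = plugin / "skills" / "review"
    skill.mkdir(parents=True)
    # Assumed format: frontmatter with a description, then the instructions.
    (skill / "SKILL.md").write_text(
        "---\ndescription: Review the current changes\n---\n\nList any bugs in the diff.\n"
    )
    return plugin


def skill_commands(plugin: Path) -> list[str]:
    """Hypothetical helper: name each skill /<plugin name>:<skill folder>."""
    manifest = json.loads((plugin / ".claude-plugin" / "plugin.json").read_text())
    return sorted(
        f"/{manifest['name']}:{path.parent.name}"
        for path in plugin.glob("skills/*/SKILL.md")
    )


with tempfile.TemporaryDirectory() as tmp:
    commands = skill_commands(scaffold(Path(tmp), "my-plugin"))

print(commands)  # ['/my-plugin:review']
```

Only the manifest goes in `.claude-plugin/`. Component folders such as `skills/` sit beside it at the plugin's root.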

For the component types a plugin can hold, with an example of each, see [Plugin components](/docs/en/plugins/components). To see where each piece goes in a plugin's directory, use the [plugin explorer](/docs/en/plugins/components#explore-the-plugin-directory) on that page.

### Decide whether you need a plugin

Skills, subagents, hooks, and MCP servers all work on their own, without a plugin. A skill you save in `~/.claude/skills/`, for example, is available in every project on your machine. To set one up on its own, see [Skills](/docs/en/skills), [Subagents](/docs/en/sub-agents), [Hooks](/docs/en/hooks-guide), or [MCP](/docs/en/mcp).

Use a plugin when you want several skills, subagents, hooks, or MCP servers packaged as one unit. Install one to get a setup someone else built: it takes one command, and updates come from its marketplace. Make one to share your own setup, install it in many projects, or publish versioned releases.

### What an enabled plugin adds to your sessions

An enabled plugin is part of every session, not only the sessions where you use it. That has a few consequences worth knowing before you install one:

* **Context and usage**: for each skill, agent, and command that [Claude can invoke on its own](/docs/en/skills#control-who-invokes-a-skill), the name and description are in Claude's context on every turn so that Claude knows it exists. Those tokens count toward your usage and leave less room in the [context window](/docs/en/context-window), even in sessions where nothing from the plugin runs. The full text of a skill or agent loads only when it's used. How much the plugin's MCP servers add per turn depends on [MCP tool search](/docs/en/mcp#scale-with-mcp-tool-search).
* **Processes**: MCP servers the plugin defines run alongside each session where it's enabled, and its hooks fire at their events.
* **Permissions**: any code the plugin runs has your user privileges. See [Plugin security and trust](/docs/en/plugins/security) for what to review first.
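
The context cost has two parts: a listing you pay for on every turn and full text you pay for on use. This rough sketch shows the difference. The `Component` type and the sample components are for illustration, the ratio of 2.5 characters per token is the rough figure for the current tokenizer, and MCP servers are left out.

```python
import math
from dataclasses import dataclass

CHARS_PER_TOKEN = 2.5  # 1M tokens is roughly 2.5M Unicode characters.


@dataclass
class Component:
    """Hypothetical stand-in for a skill, agent, or command."""
    name: str
    description: str
    body: str
    claude_can_invoke: bool = True


def tokens(text: str) -> int:
    """Estimate a token count, rounding up."""
    return math.ceil(len(text) / CHARS_PER_TOKEN)


def context_tokens(components: list[Component], used: set[str]) -> int:
    # Names and descriptions of components Claude can invoke are always listed.
    listing = sum(
        tokens(c.name + c.description) for c in components if c.claude_can_invoke
    )
    # Full text is added only for components that were used.
    loaded = sum(tokens(c.body) for c in components if c.name in used)
    return listing + loaded


plugin = [
    Component("review", "Review the current changes", "x" * 4000),
    Component("deploy", "Ship a release", "x" * 2000, claude_can_invoke=False),
]

idle = context_tokens(plugin, used=set())
active = context_tokens(plugin, used={"review"})
print(idle, active)  # 13 1613
```

The idle figure is small for one component, but it applies to every turn and grows with each enabled plugin.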

You can check or reduce a plugin's footprint at each stage:

* **Before you install**: open the plugin from the **Marketplaces** tab in `/plugin`. Plugins in Anthropic's official marketplace show a **Context cost** estimate there.
* **After you install**: [Measure what a plugin costs](/docs/en/plugins/measure#measure-what-a-plugin-costs) shows how to read a plugin's footprint, and the **Installed** tab's **Not used recently** group lists plugins you could turn off.
* **To stop it without uninstalling**: disable the plugin with `/plugin` or, in your shell, `claude plugin disable`. See [Manage installed plugins](/docs/en/plugins/install#manage-installed-plugins).

## Get plugins from a marketplace

A marketplace is a repository or directory with a `.claude-plugin/marketplace.json` file that lists plugins and where to fetch each one. It's a catalog, not a hosted store. You add a marketplace once, then install plugins from it by name, such as `commit-commands@claude-plugins-official`.
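
As a minimal sketch of that lookup, the code below splits a `plugin@marketplace` name and finds where to fetch the plugin. The `team-tools` catalog and the `resolve` helper are for illustration. The file requires a `name`, an `owner`, and a `plugins` array, and each plugin entry needs a `name` and a `source`, which [Create a marketplace](/docs/en/plugins/create-marketplace) covers.

```python
import json

# Sample contents of .claude-plugin/marketplace.json.
CATALOG = """
{
  "name": "team-tools",
  "owner": {"name": "Your Name"},
  "plugins": [
    {"name": "my-plugin", "source": "./plugins/my-plugin"}
  ]
}
"""


def resolve(plugin_id: str, added: dict[str, dict]) -> str:
    """Hypothetical helper: return where to fetch plugin@marketplace from."""
    plugin, _, marketplace = plugin_id.rpartition("@")
    if marketplace not in added:
        raise LookupError(f"marketplace not added: {marketplace}")
    for entry in added[marketplace]["plugins"]:
        if entry["name"] == plugin:
            return entry["source"]
    raise LookupError(f"{marketplace} doesn't list {plugin}")


catalog = json.loads(CATALOG)
added = {catalog["name"]: catalog}  # Adding the marketplace happens once.

print(resolve("my-plugin@team-tools", added))  # ./plugins/my-plugin
```

The catalog entry is a pointer to the plugin, which is why the marketplace has to be added before the name resolves.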

> [!NOTE]
>
> A plugin marketplace isn't [Claude Marketplace](https://claude.com/marketplace). Claude Marketplace is the website at claude.com/marketplace where you browse plugins, connectors, partner products, and service partners. It isn't a marketplace you add with `/plugin marketplace add`.

Claude Code adds Anthropic's official marketplace the first time you start an interactive terminal session, unless a [managed policy](/docs/en/plugins/org#allow-the-official-marketplace-and-your-own) blocks it. For topic-specific and deprecated marketplaces, see [Anthropic's marketplaces](/docs/en/plugins/anthropic-marketplaces). To see what the official one lists, open the **Discover** tab of `/plugin` in a session or browse [Claude Marketplace](https://claude.com/marketplace/plugins).

This diagram shows the path from a marketplace to your session. A marketplace lists a plugin, you install that plugin, and Claude Code loads its components.

![Diagram of the marketplace path in three boxes, left to right. A marketplace, a catalog of plugins, lists a plugin. The plugin is one directory installed as a unit, holding skills, agents, hooks, MCP servers, and other components. You install the plugin into Claude Code, which loads its components.](https://mintcdn.com/claude-code/YB7cfQ3GGHWloF2k/images/plugins-model.svg?fit=max\&auto=format\&n=YB7cfQ3GGHWloF2k\&q=85\&s=252cfa8905b2de3328e46c8b99163e7d)

[Install and manage plugins](/docs/en/plugins/install#install-a-plugin) has the install steps for each place you run Claude Code. While you're developing a plugin, load it straight from its folder with `--plugin-dir`, as [Develop without a marketplace](/docs/en/plugins/create#develop-without-a-marketplace) shows.

### Make an installed plugin available in your session

You can run a skill from an installed plugin only once the plugin is present at each of these layers:

* **Settings**: your settings list the marketplaces you've added and the plugins that are enabled.
* **Disk**: `~/.claude/plugins/` holds what Claude Code has fetched and installed.
* **Session**: plugins load at startup, or when you [reload plugins](/docs/en/plugins/loading#check-which-stage-a-plugin-reached).
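
One way to picture the layers is as three checks made in order. This simplified model shows why a plugin that's enabled and on disk can still be missing from a running session until it reloads. The `State` type, both helpers, and the `my-plugin@team-tools` name are hypothetical and don't reflect Claude Code's internals.

```python
from dataclasses import dataclass, field
from typing import Optional


@dataclass
class State:
    """Hypothetical model of the three layers, keyed by plugin name."""
    enabled: set[str] = field(default_factory=set)  # Settings
    on_disk: set[str] = field(default_factory=set)  # ~/.claude/plugins/
    loaded: set[str] = field(default_factory=set)   # Current session


def first_missing_layer(plugin_id: str, state: State) -> Optional[str]:
    """Return the first layer that lacks the plugin, or None if it's usable."""
    layers = [
        ("settings", state.enabled),
        ("disk", state.on_disk),
        ("session", state.loaded),
    ]
    return next((name for name, ids in layers if plugin_id not in ids), None)


def reload_plugins(state: State) -> None:
    # Assumption: startup or reload loads what is both enabled and on disk.
    state.loaded = state.enabled & state.on_disk


plugin_id = "my-plugin@team-tools"  # Hypothetical name.
state = State(enabled={plugin_id}, on_disk={plugin_id})

before = first_missing_layer(plugin_id, state)
reload_plugins(state)
after = first_missing_layer(plugin_id, state)
print(before, after)  # session None
```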

Read [Plugin loading reference](/docs/en/plugins/loading) for the rules at each layer, including which settings file takes precedence and where the files are on disk.

## Tell Anthropic's marketplaces from third-party ones

A marketplace's name places it in one of three tiers. Claude Code accepts the official and community names for marketplaces sourced from `github.com/anthropics/` repositories:

* **Official**: marketplaces with one of Anthropic's [official marketplace names](/docs/en/plugins/security#official-marketplace-names), including `claude-plugins-official` and `claude-code-plugins`.
* **Community**: marketplaces with one of Anthropic's community names, such as `claude-community`. [Identify Anthropic's marketplaces by name](/docs/en/plugins/security#marketplace-tiers) lists them.
* **Third-party**: every other marketplace. A marketplace your coworker or your organization publishes is third-party.
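
The tiers can be sketched as a name lookup. The name sets below hold only the examples on this page, not the full lists. The `tier` helper is for illustration.

```python
# Partial lists: only the names mentioned on this page.
OFFICIAL = {"claude-plugins-official", "claude-code-plugins"}
COMMUNITY = {"claude-community"}


def tier(name: str) -> str:
    """Hypothetical helper: classify a marketplace by name."""
    if name not in OFFICIAL | COMMUNITY:
        return "third-party"
    return "official" if name in OFFICIAL else "community"


print(tier("claude-plugins-official"))  # official
print(tier("team-tools"))  # third-party
```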

Whatever the tier, a plugin you install can run code with your user privileges. Read [Plugin security and trust](/docs/en/plugins/security) for how to review a plugin before you install it.

Through [managed settings](/docs/en/settings#settings-files), an organization can allowlist or block marketplaces, force-install plugins, and turn off session-only loading. Read [Manage plugins for your organization](/docs/en/plugins/org) for those controls.

## Understand install scopes

You can enable a plugin for yourself, for everyone in a repository, or for yourself in one repository:

* **User scope**: enabled for you in every project on this computer
* **Project scope**: enabled for everyone who works in this repository, through the committed `.claude/settings.json`. Each collaborator still [installs it on their own machine](/docs/en/plugins/loading#enabled-in-project-settings-but-not-installed)
* **Local scope**: enabled for you in this repository only
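
Each scope corresponds to a settings file, and this minimal sketch reports which ones enable a given plugin. The project path comes from the list above. The user and local paths, the `enabledPlugins` key, the helpers, and the plugin name are assumptions here, and the sketch ignores which file takes precedence.

```python
import json
import tempfile
from pathlib import Path


def scope_files(home: Path, repo: Path) -> dict[str, Path]:
    """Map each scope to its settings file (user and local paths are assumed)."""
    return {
        "user": home / ".claude" / "settings.json",
        "project": repo / ".claude" / "settings.json",  # Committed and shared.
        "local": repo / ".claude" / "settings.local.json",
    }


def enabled_scopes(plugin_id: str, home: Path, repo: Path) -> list[str]:
    """Hypothetical helper: list the scopes whose settings enable the plugin."""
    scopes = []
    for scope, path in scope_files(home, repo).items():
        if not path.is_file():
            continue
        # Assumed shape: {"enabledPlugins": {"plugin@marketplace": true}}
        enabled = json.loads(path.read_text()).get("enabledPlugins", {})
        if enabled.get(plugin_id) is True:
            scopes.append(scope)
    return scopes


plugin_id = "my-plugin@team-tools"  # Hypothetical name.
with tempfile.TemporaryDirectory() as tmp:
    repo = Path(tmp) / "repo"
    (repo / ".claude").mkdir(parents=True)
    (repo / ".claude" / "settings.json").write_text(
        json.dumps({"enabledPlugins": {plugin_id: True}})
    )
    # Two users with no settings of their own read the same project file.
    mine = enabled_scopes(plugin_id, Path(tmp) / "me", repo)
    theirs = enabled_scopes(plugin_id, Path(tmp) / "coworker", repo)

print(mine, theirs)  # ['project'] ['project']
```

The shared file only marks the plugin as enabled. It doesn't put the plugin's files on a collaborator's disk.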

The terminal, the desktop app's local sessions, and the VS Code extension all read the same settings files, so a plugin you install at user scope in one of them is available in the other two on that computer. See [Choose an install scope](/docs/en/plugins/install#choose-an-install-scope) for how to pick one.

A cloud session, including one in the browser at claude.ai/code, doesn't load the plugins in your local settings. For install steps in the terminal, VS Code, and the desktop app, and for what a cloud session loads, see [Install a plugin](/docs/en/plugins/install#install-a-plugin).

> [!NOTE]
>
> The same plugin format also installs on claude.ai and in Cowork, where a different set of components loads. For those surfaces, see [Plugins on claude.ai and in Cowork](https://claude.com/docs/plugins/overview) on claude.com and its [component support table](https://claude.com/docs/plugins/platform-support#compare-component-support-by-app).

## Next steps

Start by [installing a plugin](/docs/en/plugins/install) from Anthropic's official marketplace, which Claude Code adds the first time you start an interactive terminal session. To see what's available, run `/plugin` in a terminal session or browse [Claude Marketplace](https://claude.com/marketplace/plugins) on the web.

To build your own, follow [Create a plugin](/docs/en/plugins/create), which starts with an empty directory and ends with a working plugin.

Once you've installed or built a plugin, these pages cover what comes next:

* **Share what you built**: [Publish and distribute a plugin](/docs/en/plugins/publish), through your own marketplace or [Anthropic's directory](/docs/en/plugins/publish#submit-to-anthropics-directory)
* **Check whether it works and is used**: [Test plugins with evals](/docs/en/plugin-evals) and [Measure plugin cost and usage](/docs/en/plugins/measure)
* **Run a marketplace**: [Create a marketplace](/docs/en/plugins/create-marketplace), then [Host and maintain a marketplace](/docs/en/plugins/host-marketplace)
* **Set plugin policy for an organization**: [Manage plugins for your organization](/docs/en/plugins/org)
* **Fix a problem**: [Troubleshoot plugins](/docs/en/plugins/troubleshooting)