# Publish and distribute a plugin
Source: https://code.claude.com/docs/en/plugins/publish

Publish a Claude Code plugin through your own marketplace or Anthropic's directory, work through a pre-release checklist, and learn how users get updates.

Publishing a Claude Code plugin means adding it to a marketplace so that other people can install it by name and receive your updates. A marketplace is a JSON catalog that lists plugins and where to fetch each one. You can run your own marketplace or submit your plugin to Anthropic's directory. To share a plugin without publishing it, send people the plugin's directory or a `.zip` of it to load themselves.

This page is for the author of a working plugin who is ready to share it.

> [!NOTE]
>
> These cases are covered on other pages:
>
> * **Your plugin isn't finished yet**: start with [Create a plugin](/docs/en/plugins/create)
> * **You maintain a CLI or SDK with a plugin in an official marketplace**: see [Recommend your plugin from your CLI](/docs/en/plugins/cli-hints)

Start with [Choose how to distribute](#choose-how-to-distribute) to compare the distribution options. If you already know your route, go to [Prepare your plugin for release](#prepare-your-plugin-for-release), then follow your route's section for what to tell your users and how they receive your updates.

## Choose how to distribute

Choose a distribution option based on who needs to install the plugin:

| Route | Who can install | What you need | Do users get your updates automatically? |
| :- | :- | :- | :- |
| [No marketplace](#share-a-plugin-without-a-marketplace) | The people who receive the plugin folder or a `.zip` of it from you | The plugin's folder | No. They load the copy you sent |
| [Your own marketplace](#publish-through-your-own-marketplace) | Anyone who can reach the repository, which can be a private one your team can clone | A git repository or other host with a `.claude-plugin/marketplace.json` that lists your plugin | Not by default. Auto-update starts off for your marketplace |
| [Anthropic's directory](#submit-to-anthropics-directory) | People who add it on claude.ai or in Cowork. It also loads in their Claude Code sessions through [account sync](/docs/en/plugins/loading#synced-plugins) | A GitHub repository holding the plugin and a paid claude.ai plan to submit from | Yes, after the version you push is published |

Auto-update is a per-marketplace setting on the user's side that fetches new versions in the background.

## Prepare your plugin for release

Follow these steps before your first release so that the plugin works for its users. Before each later release, check the version, validate the plugin, and confirm the new version loads.

**1. Choose a permanent name**

Choose a kebab-case name such as `deploy-helper`, because `claude plugin validate` warns on other forms. Treat it as [permanent](#rename-or-remove-a-plugin), because users install, enable, and configure your plugin by `name@marketplace`.

Set `displayName` in `plugin.json` for the label users see.

**2. Decide how you'll version**

Either increment `version` in `plugin.json` on every release, or omit it in a git-hosted marketplace so Claude Code [uses the commit SHA](/docs/en/plugins/loading#versions-and-updates) instead.

If you set `version` and later push commits without changing it, users who added your marketplace from its repository keep the old copy. For them, `claude plugin update` prints `<name> is already at the latest version (1.0.0).`
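
One way to catch a forgotten bump is to compare the `version` in your working tree with the one on the branch you last released from. This is a minimal sketch, assuming the plugin sits at the repository root and the top-level `version` is the first such field on its own line in `plugin.json`. Both function names are hypothetical.

```bash
# Hypothetical helper: print the first "version" value from a plugin.json on stdin.
# Assumption: the field sits on its own line, as in pretty-printed JSON.
manifest_version() {
  sed -n 's/^[[:space:]]*"version"[[:space:]]*:[[:space:]]*"\([^"]*\)".*/\1/p' | head -n 1
}

# Hypothetical helper: fail when version is set but matches the one at the given git ref.
check_version_bumped() {
  old=$(git show "$1:.claude-plugin/plugin.json" | manifest_version)
  new=$(manifest_version < .claude-plugin/plugin.json)
  if [ -n "$new" ] && [ "$old" = "$new" ]; then
    echo "version is still $new; increment it before you release" >&2
    return 1
  fi
}
```

Call it as `check_version_bumped origin/main`, substituting your release branch. It passes when `version` is omitted, since the commit SHA identifies the release in that case.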

**3. Validate**

In your shell, run `claude plugin validate --strict ./your-plugin`. A clean run prints `✔ Validation passed`.

* **In CI**: keep `--strict`, which also fails the run with exit code 1 on warnings such as an unknown manifest field or a missing `version`. Drop `--strict` if you chose to omit `version` in the previous step.
* **Paths**: validation reports component paths that don't start with `./`. Inside hook commands and MCP server configs, refer to files as `${CLAUDE_PLUGIN_ROOT}/...`. See [path rules](/docs/en/plugins/manifest-reference#path-rules).
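
If one CI job validates several plugins and only some of them set `version`, the choice of flag can be scripted. This is a minimal sketch, assuming `version` sits on its own line in `plugin.json`. The function name is hypothetical.

```bash
# Hypothetical helper: validate strictly only when the manifest sets a version.
# Assumption: "version" appears at the start of its own line in plugin.json.
validate_plugin() {
  dir=$1
  if grep -q '^[[:space:]]*"version"[[:space:]]*:' "$dir/.claude-plugin/plugin.json"; then
    claude plugin validate --strict "$dir"
  else
    claude plugin validate "$dir"
  fi
}
```

The trade-off is that a `version` deleted by accident no longer fails the run. If all your plugins set `version`, always pass `--strict` instead.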

**4. Install it from a local marketplace**

[Create a local marketplace](/docs/en/plugins/create-marketplace) that lists the plugin. In your shell, add it with `claude plugin marketplace add ./path-to-marketplace`, install the plugin from it, and start a session to confirm it loads.
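
This step can be sketched as a short script. The function name, the `local-marketplace` directory, its `plugins/` layout, and the marketplace name `local-test` are placeholders chosen for this example.

```bash
# Hypothetical helper: copy a plugin into a throwaway marketplace and install it from there.
# Assumption: the directory layout and the name "local-test" are placeholders.
install_from_local_marketplace() {
  plugin_dir=${1:?plugin directory required}
  name=${2:?plugin name required}

  mkdir -p local-marketplace/.claude-plugin local-marketplace/plugins
  # Remove any copy from an earlier run so that cp doesn't nest the directory.
  rm -rf "local-marketplace/plugins/$name"
  cp -R "$plugin_dir" "local-marketplace/plugins/$name"

  cat > local-marketplace/.claude-plugin/marketplace.json <<EOF
{
  "name": "local-test",
  "owner": { "name": "Your Name" },
  "plugins": [
    { "name": "$name", "source": "./plugins/$name" }
  ]
}
EOF

  claude plugin marketplace add ./local-marketplace &&
    claude plugin install "$name@local-test"
}
```

For example, run `install_from_local_marketplace ./your-plugin deploy-helper`, where the second argument matches `name` in `plugin.json`.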

To know whether an install loads your source directory or a cached copy, see [In-place and copied plugins](/docs/en/plugins/loading#in-place-and-copied-plugins).

**5. Fill in the metadata users see**

Set `description`, `author`, `homepage`, and `repository` in `plugin.json`, and add a `README.md` at the plugin root. `homepage` must parse as a URL. For what each field accepts, see the [manifest reference](/docs/en/plugins/manifest-reference#fields).
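
A release-ready manifest might look like the sketch below, written to a scratch directory so that it doesn't overwrite yours. All values are placeholders, and the shapes of `author` (an object with `name`) and `repository` (a URL string) are assumptions to confirm against the manifest reference.

```bash
# Write a sample manifest and README to a scratch directory (placeholder path).
# Assumption: author is an object with a name, and repository is a URL string.
mkdir -p metadata-example/.claude-plugin
cat > metadata-example/.claude-plugin/plugin.json <<'EOF'
{
  "name": "deploy-helper",
  "displayName": "Deploy Helper",
  "version": "1.0.0",
  "description": "Helps plan and run deployments",
  "author": { "name": "Your Name" },
  "homepage": "https://example.com/deploy-helper",
  "repository": "https://github.com/your-org/deploy-helper"
}
EOF

# The README goes at the plugin root, outside .claude-plugin/.
echo '# Deploy Helper' > metadata-example/README.md
```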

**6. Run your eval suite**

If you have an [eval suite](/docs/en/plugin-evals), run `claude plugin eval` in your shell to catch regressions when you change the plugin.

## Share a plugin without a marketplace

If the plugin is in a git repository, people can clone it and load the checkout, or start Claude Code from their shell with `--plugin-url` pointed at a `.zip` you attach to a release. To get your next version, they pull or download it again. If the plugin isn't in a repository, send them the directory or a `.zip` of it. They load their copy in one of two ways:

* **For one session**: they start Claude Code from their shell with `claude --plugin-dir ./deploy-helper`, where the path is the clone, the unzipped folder, or the `.zip` itself. See [Flags that load a plugin for one session](/docs/en/plugins/cli-reference#flags-that-load-a-plugin-for-one-session).
* **For every session**: they move the plugin directory, with its `.claude-plugin/plugin.json`, under `~/.claude/skills/`. From then on Claude Code loads it at startup, unless their administrator has [blocked skills-directory plugins](/docs/en/plugins/loading#skills-directory-plugins-blocked-by-managed-settings).
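
The every-session route can be sketched as a small script you send along with the plugin. The function name is hypothetical, and keeping the folder's own name under `~/.claude/skills/` is an assumption.

```bash
# Hypothetical helper: move an unzipped plugin folder under ~/.claude/skills/.
# Assumption: the folder keeps its own name at the destination.
install_for_every_session() {
  src=${1%/}
  dest="$HOME/.claude/skills/$(basename "$src")"

  if [ ! -f "$src/.claude-plugin/plugin.json" ]; then
    echo "$src has no .claude-plugin/plugin.json" >&2
    return 1
  fi
  # Refuse to touch an existing folder with the same name.
  if [ -e "$dest" ]; then
    echo "$dest already exists" >&2
    return 1
  fi

  mkdir -p "$HOME/.claude/skills" && mv "$src" "$dest"
}
```

For example, `install_for_every_session ./deploy-helper` moves the folder to `~/.claude/skills/deploy-helper`.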

To let your users install by name and update with a command, [publish through your own marketplace](#publish-through-your-own-marketplace).

### Ship a plugin with your own tool

If you maintain a CLI or SDK, publish the plugin in a marketplace. Then have your installer run, or your post-install message print, the two commands a user needs: `claude plugin marketplace add <source>`, then `claude plugin install <name>@<marketplace>`. For in-session discovery when someone uses your tool, see [Recommend your plugin from your CLI](/docs/en/plugins/cli-hints).
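
A post-install message could be as small as the sketch below. The function name, the wording, and the source and names passed to it are placeholders.

```bash
# Hypothetical helper: print the two install commands instead of running them.
# Arguments: marketplace source, plugin name, marketplace name.
print_plugin_hint() {
  printf 'To use this tool from Claude Code, run:\n'
  printf '  claude plugin marketplace add %s\n' "$1"
  printf '  claude plugin install %s@%s\n' "$2" "$3"
}

# Placeholder values; replace them with yours.
print_plugin_hint your-org/your-marketplace deploy-helper your-marketplace
```

Printing the commands leaves the decision to the user and doesn't require `claude` to be on the `PATH` while your installer runs.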

## Publish through your own marketplace

Your own marketplace is a `.claude-plugin/marketplace.json` file that lists your plugin, added to a git repository. Once the file is in the repository, the plugin is published, with no submission form. You can keep the file in the plugin's own repository or in a separate one.

### Add the marketplace file to your repository

To publish from the plugin's own repository, save the marketplace file beside `plugin.json` in `.claude-plugin/`, with one entry whose `source` is `"./"`, the repository root. Give the entry the same `name` as `plugin.json`, per [Keep the entry name and the manifest name the same](/docs/en/plugins/create-marketplace#keep-the-entry-name-and-the-manifest-name-the-same):

```json .claude-plugin/marketplace.json
{
  "name": "your-marketplace",
  "owner": { "name": "Your Name" },
  "plugins": [
    { "name": "deploy-helper", "source": "./" }
  ]
}
```

Replace `your-marketplace` with a name that other authors are unlikely to pick, because a user [can't have two marketplaces with the same name](/docs/en/plugins/marketplace-reference#marketplace-file). In your shell, run `claude plugin validate .` in the repository before you push. For what the run checks, see [Validate a directory](/docs/en/plugins/cli-reference#validate-a-directory).

[Create a marketplace](/docs/en/plugins/create-marketplace) covers the layout with several plugins in one repository.

### Control who can install

Anyone who can clone the repository can install from it, so if the repository is private, the marketplace is private too. For hosts other than a git repository, see [Host a marketplace](/docs/en/plugins/host-marketplace). To reach everyone at a company, including those who don't use git, see [Roll out to a whole company](/docs/en/plugins/host-marketplace#roll-out-to-a-whole-company).

### Tell users how to install

Tell your users to add the marketplace and then install the plugin from their shell, replacing the source and names with yours:

* Add the marketplace once: `claude plugin marketplace add your-org/your-marketplace`, where the argument is a GitHub `owner/repo` shorthand, a URL, or a path
* Install the plugin: `claude plugin install deploy-helper@your-marketplace`
* Or do both from inside a session: `/plugin install deploy-helper --marketplace your-org/your-marketplace`. Requires Claude Code v2.1.275 or later. See [Add a marketplace and install in one command](/docs/en/plugins/install#add-a-marketplace-and-install-in-one-command)
* Or do both from the shell in one command: `claude plugin install deploy-helper --marketplace your-org/your-marketplace`. Requires Claude Code v2.1.292 or later

### Ship updates to users

Users receive a release when they ask for it or when auto-update is on for your marketplace:

* **On request**: `claude plugin update deploy-helper@your-marketplace` in the user's shell refreshes the marketplace and installs the new copy when your plugin's version has changed
* **Auto-update**: off by default for your marketplace. See [Turn on auto-update](/docs/en/plugins/host-marketplace#turn-on-auto-update). Once on, it does the same as `claude plugin update` on a delay after the session starts

[Install plugins](/docs/en/plugins/install#keep-plugins-updated) covers the user-side commands, and [when auto-update runs](/docs/en/plugins/loading#when-auto-update-runs) covers the timing.

## Submit to Anthropic's directory

[Anthropic's directory](https://claude.ai/directory) is the catalog that users browse on claude.ai and in Cowork to add plugins and connectors. Your listing also reaches Claude Code users. You submit from the developer portal at [claude.ai/directory/manage](https://claude.ai/directory/manage), and [Submit a plugin](https://claude.com/docs/plugins/submit#submit-a-plugin) on claude.com walks through the portal.

Anthropic's official marketplace, `claude-plugins-official`, doesn't take submissions through the directory portal.

To submit a plugin, follow these steps:

**1. Confirm you can submit**

Submitting requires a paid claude.ai plan. On Team and Enterprise, you also need a [role that can submit](https://claude.com/docs/directory/publish#confirm-you-can-submit-to-the-directory), such as Owner.

**2. Check which plugin components your organization can include**

If your organization isn't [Verified](https://claude.com/docs/directory/publish#prepare-for-review), the directory refuses a plugin that includes certain components, such as a hook or a local MCP server. Remove these components before you submit, or publish through [your own marketplace](#publish-through-your-own-marketplace) instead.

**3. Validate the plugin locally**

To find [problems that would get a submission refused](/docs/en/plugins/cli-reference#check-a-plugin-against-anthropics-directory), run this command in your shell, replacing `./your-plugin` with the path to your plugin directory:

```bash
claude plugin validate ./your-plugin --profile directory
```

The `--profile directory` flag requires Claude Code v2.1.305 or later.

**4. Work through the pre-submission checklist**

The `claude plugin validate` command runs a subset of Anthropic's directory checks, so also work through the [plugin pre-submission checklist](https://claude.com/docs/plugins/pre-submission-checklist#run-the-checks-before-you-submit) on claude.com.

**5. Check which components load outside Claude Code**

To see which of your plugin's components load on claude.ai and in Cowork, check the [component support table](https://claude.com/docs/plugins/platform-support#compare-component-support-by-app) on claude.com.

**6. Submit in the developer portal**

Open the developer portal at [claude.ai/directory/manage](https://claude.ai/directory/manage) and follow [Submit a plugin](https://claude.com/docs/plugins/submit#submit-a-plugin) on claude.com.

The rest of the process is documented on claude.com:

* [Prepare for review](https://claude.com/docs/directory/publish#prepare-for-review): what happens to each version before it's published
* [Submit your plugin, and your MCP server as a connector](https://claude.com/docs/directory/publish#submit-your-plugin-and-your-mcp-server-as-a-connector): what you can submit
* [Move an earlier submission to the developer portal](https://claude.com/docs/directory/publish#move-an-earlier-submission-to-the-developer-portal): what to do if you submitted a plugin through one of the earlier submission forms, before the portal existed

### How a listed plugin reaches Claude Code users

A person who installs your plugin from the directory on claude.ai has it on their account, and Claude Code loads it as `<name>@synced`. [Plugins synced from claude.ai](/docs/en/plugins/loading#synced-plugins) covers what they see and how they turn it off.

## Ship updates, renames, and removals

### Release a new version

If you publish through your own marketplace and your `plugin.json` sets `version`, increment it and push. Users who run `claude plugin update` or have auto-update on then receive the new version, as described under [Ship updates to users](#ship-updates-to-users). For a directory listing, see [Update a published plugin](https://claude.com/docs/plugins/submit#update-a-published-plugin).

### Tag a release

Tag the release in git when other plugins declare a version range on yours, because those ranges resolve against tags.

To tag, run `claude plugin tag` in your shell from the plugin directory. It creates a `{name}--v{version}` tag. Add `--push` to send the tag to `origin`. The [`plugin tag` reference](/docs/en/plugins/cli-reference#plugin-tag) lists its flags.
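
One possible release sequence, assuming the version bump is already committed and the remote is `origin`, is sketched below. The function name is hypothetical.

```bash
# Hypothetical helper: run from the plugin directory after committing the version bump.
# Each step runs only if the previous one succeeded.
release_plugin() {
  claude plugin validate --strict . &&
    git push origin HEAD &&
    claude plugin tag --push
}
```

For a plugin named `deploy-helper` at version `1.4.0`, the tag is `deploy-helper--v1.4.0`. Validating first keeps a broken manifest from being tagged.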

### Offer an earlier compatible release

To keep serving users whose Claude Code version is outside your newest release's [`engines` range](/docs/en/plugins/manifest-reference#fields), tag an earlier release that supports their version. Those users can then get that release when they install from your marketplace or update from a lower version. They need Claude Code v2.1.323 or later.

For a `github`, `url`, `git-subdir`, or relative-path [source](/docs/en/plugins/marketplace-reference#plugin-sources), set up your tags and marketplace entry so that Claude Code can find the release:

* **Tag each release**: set `version` in `plugin.json`, then [create and push a tag](/docs/en/plugins/dependencies#create-a-release-tag) in [the repository that hosts the plugin](/docs/en/plugins/dependencies#tag-plugin-releases-for-version-resolution). To tag a past release, check out its commit first
* **Keep a compatible release among your five highest tags**: Claude Code tries up to five, highest first. It skips pre-release versions and tags at or above the out-of-range release's version, so increment `version` when you change the range
* **Match the names**: give the entry the same `name` as `plugin.json`, because Claude Code looks up tags by the entry's name
* **Leave `engines` out of the entry**: set the range in `plugin.json`. Claude Code applies the entry's range to an earlier release that sets none, which can exclude those users
* **Leave the source unpinned**: omit `ref` and `sha` from the source. For a relative path, tell users to add your marketplace's git repository without a ref such as `#stable`
* **Plan for users with no GitHub SSH key**: for a source written as `owner/repo`, or a relative path in a marketplace added that way, tell them to set [`CLAUDE_CODE_PLUGIN_PREFER_HTTPS=1`](/docs/en/env-vars#variables) so that the tag lookup uses HTTPS
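
To preview which tags are likely candidates, you can approximate the lookup rules above. This sketch isn't Claude Code's implementation: the function name is hypothetical, and it needs a `sort` that supports `-V`.

```bash
# Hypothetical helper: read tag names on stdin and print candidate versions, highest first.
# Arguments: marketplace entry name, version of the out-of-range release.
fallback_candidates() {
  name=$1
  newest=$2
  {
    # Keep this plugin's tags with purely numeric versions, which drops pre-releases.
    sed -n "/^${name}--v[0-9][0-9.]*\$/s/^${name}--v//p"
    # Add the out-of-range version as a marker to cut the sorted list at.
    echo "$newest"
  } | sort -rV |
    awk -v n="$newest" '$0 == n { seen = 1; next } seen'
}
```

For example, `git tag --list | fallback_candidates deploy-helper 2.0.0` lists the versions below `2.0.0`. Check that at least one of them is among your five highest tags and has an `engines` range that covers the users you want to serve.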

To test the setup:

1. [Install a Claude Code version](/docs/en/setup#install-a-specific-version), v2.1.323 or later, that the earlier release supports and the newest doesn't.
2. Add the marketplace from its git host.
3. With the plugin not yet installed, run `claude plugin install deploy-helper@your-marketplace` in your shell.
4. Look for text such as `Installed 1.4.0, the newest that works on your version`.
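
With the older Claude Code version installed, steps 2 through 4 can be sketched as a script. The function name is hypothetical, and matching on the message text assumes the wording stays the same across versions.

```bash
# Hypothetical helper: add the marketplace, install the plugin, and check the message.
# Arguments: marketplace source, plugin as name@marketplace.
# Assumption: the fallback message keeps the wording matched below.
check_fallback_install() {
  claude plugin marketplace add "$1" || return 1
  out=$(claude plugin install "$2" 2>&1) || { echo "$out" >&2; return 1; }
  echo "$out"
  case $out in
    *"the newest that works on your version"*) return 0 ;;
    *) echo "No earlier release was offered" >&2; return 1 ;;
  esac
}
```

For example, run `check_fallback_install your-org/your-marketplace deploy-helper@your-marketplace`.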

### Rename or remove a plugin

Treat a published plugin's `name` as permanent. Each install is recorded under the old name, so after a rename, users who already installed the plugin lose it unless a `renames` entry in your marketplace file migrates them. To show a different label, change `displayName` instead.

If a rename is unavoidable, use the marketplace file's `renames` map so that existing installs migrate instead of failing with [`Plugin "<name>" not found in marketplace`](/docs/en/plugins/troubleshooting#plugin-not-found-in-marketplace). To remove a plugin from the marketplace, or for the full `renames` details, see [Rename or remove a plugin](/docs/en/plugins/host-marketplace#rename-or-remove-a-plugin) on the hosting page. The [marketplace reference](/docs/en/plugins/marketplace-reference#top-level-fields) documents the field.
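
The sketch below writes a sample marketplace file to a scratch directory. The old name `deploy-tools` is hypothetical, and the shape of `renames` (old name as the key, current name as the value) is an assumption to confirm against the marketplace reference.

```bash
# Write a sample marketplace file to a scratch directory (placeholder path).
# Assumption: renames maps each former plugin name to its current name.
# "deploy-tools" is a hypothetical former name.
mkdir -p renames-example/.claude-plugin
cat > renames-example/.claude-plugin/marketplace.json <<'EOF'
{
  "name": "your-marketplace",
  "owner": { "name": "Your Name" },
  "plugins": [
    { "name": "deploy-helper", "source": "./" }
  ],
  "renames": {
    "deploy-tools": "deploy-helper"
  }
}
EOF
```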

## Declare dependencies

If your plugin needs another plugin from the same marketplace to be enabled, list it in the `dependencies` array of `plugin.json`. Each entry is a bare name or an object with a semver `version` range. When a user installs your plugin, Claude Code installs and enables the dependency too.
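
The sketch below shows both entry forms in a minimal manifest, written to a scratch directory. The dependency names are hypothetical, and the `name` key in the object form is an assumption.

```bash
# Write a sample manifest to a scratch directory (placeholder path).
# "audit-logger" (bare name) and "secrets-vault" (object with a range) are hypothetical.
# Assumption: the object form identifies the dependency with a "name" key.
mkdir -p dependencies-example/.claude-plugin
cat > dependencies-example/.claude-plugin/plugin.json <<'EOF'
{
  "name": "deploy-helper",
  "version": "1.4.0",
  "dependencies": [
    "audit-logger",
    { "name": "secrets-vault", "version": "^2.1.0" }
  ]
}
EOF
```

Because version ranges resolve against tags, the ranged entry needs tagged releases of the plugin it names.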

[Plugin dependencies](/docs/en/plugins/dependencies) covers the range syntax and cross-marketplace dependencies.

## Next steps

* [Host and maintain a marketplace](/docs/en/plugins/host-marketplace): release new versions and keep users up to date
* [Plugin dependencies](/docs/en/plugins/dependencies): declare and version the plugins yours relies on
* [Recommend your plugin from your CLI](/docs/en/plugins/cli-hints): prompt Claude Code users of your CLI to install the plugin
* [Measure plugin cost and usage](/docs/en/plugins/measure): see what your plugin costs in context and where its usage shows up