# Recommend plugins for your org
Source: https://code.claude.com/docs/en/plugins/relevance

Add a relevance block to marketplace plugin entries so Claude Code suggests them when a user's work matches, and allowlist the marketplace in managed settings.

Claude Code can suggest installing a plugin from your organization's marketplace when a user's session matches signals you define for that plugin. Signals include the working directory, files Claude has read, and commands Claude has run. You define them by adding a `relevance` block to the plugin's entry in `marketplace.json`.

A marketplace operator writes the `relevance` entries. An administrator then allowlists the marketplace in managed settings. In the terminal, users see no suggestions from a marketplace until it's allowlisted.

> [!NOTE]
>
> These cases are covered on other pages:
>
> * **You want to install plugins**: see [Install and manage plugins](/docs/en/plugins/install)
> * **You want to turn suggestions off**: see [Understand how plugin relevance works](#understand-how-plugin-relevance-works), or for the suggestions Claude makes in the conversation, [Turn off plugin suggestions](/docs/en/claude-code-on-the-web#turn-off-plugin-suggestions)

Start with the sections for your role:

* **Marketplace operators**: read [how suggestions work](#understand-how-plugin-relevance-works), then [add relevance to a plugin entry](#add-relevance-to-a-plugin-entry) and [validate your marketplace](#validate-your-marketplace)
* **Administrators**: [enable suggestions in managed settings](#enable-suggestions-in-managed-settings)

## Understand how plugin relevance works

Each plugin entry in `marketplace.json` can include a `relevance` object. The object names a topic and one or more signals. A signal is a pattern that Claude Code tests against the current session, such as the working directory or files Claude has read.

Signal matching happens locally on the user's machine and adds no network traffic. Claude Code doesn't report which signals matched or their values to Anthropic or to the marketplace operator.

When a signal matches and the plugin isn't already installed, Claude Code suggests the plugin in these places:

* **Spinner tip**: a message with the `/plugin install` command appears below the spinner while Claude is responding.
* **Session-start notification**: if a `cwd` signal matches the working directory, a one-line notification appears before the user sends a first message.
* **`/plugin` Discover tab**: the plugin is pinned to the top of the Discover list.

[Preview what the user sees](#preview-what-the-user-sees) shows the exact text of each suggestion and how often it repeats.

Claude Code doesn't install the plugin automatically; the user decides whether to install it.

The spinner tip and the session-start notification both stop appearing when the user or project sets [`spinnerTipsEnabled`](/docs/en/settings-reference#spinnertipsenabled) to `false`, or when a [`spinnerTipsOverride`](/docs/en/settings-reference#spinnertipsoverride) with `excludeDefault` replaces the built-in tips. The Discover-tab pin isn't affected by either setting.
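
The following TypeScript sketch models how the matched signals and these two settings combine to decide where a suggestion can appear. It's a simplified reading of the rules in this section, not Claude Code's implementation: every type, field, and function name is hypothetical, and it ignores the marketplace allowlist and the frequency limits.

```typescript
// Hypothetical model of the documented rules; not Claude Code internals.
type SignalName = "cwd" | "cli" | "hosts" | "filesRead" | "manifestDeps";
type Surface = "spinnerTip" | "sessionStart" | "discoverPin";

interface SessionState {
  matched: SignalName[]; // signals that match the current session
  installed: boolean;
  spinnerTipsEnabled: boolean;
  overrideExcludesDefault: boolean; // spinnerTipsOverride with excludeDefault
}

function eligibleSurfaces(state: SessionState): Surface[] {
  // Installed plugins and plugins with no matching signal aren't suggested.
  if (state.installed || state.matched.length === 0) return [];

  const surfaces: Surface[] = [];
  if (state.spinnerTipsEnabled && !state.overrideExcludesDefault) {
    surfaces.push("spinnerTip");
    // Only a cwd match produces the session-start notification.
    if (state.matched.some((signal) => signal === "cwd")) {
      surfaces.push("sessionStart");
    }
  }
  // Neither spinner setting affects the Discover-tab pin.
  surfaces.push("discoverPin");
  return surfaces;
}

const tipsOff: SessionState = {
  matched: ["cwd"],
  installed: false,
  spinnerTipsEnabled: false,
  overrideExcludesDefault: false,
};
console.log(eligibleSurfaces(tipsOff).join(", ")); // discoverPin
```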

## Add relevance to a plugin entry

Add a `relevance` object to the plugin's entry in your `marketplace.json`. The following example declares that the `terraform-helpers` plugin is relevant when Claude reads a `.tf` file or runs `terraform`:

```json theme={null}
{
  "name": "your-marketplace",
  "owner": { "name": "Your Org" },
  "plugins": [
    {
      "name": "terraform-helpers",
      "source": "./plugins/terraform-helpers",
      "description": "Your organization's Terraform conventions and helpers",
      "relevance": {
        "topic": "Terraform",
        "signals": {
          "cli": ["terraform"],
          "filesRead": ["**/*.tf"]
        }
      }
    }
  ]
}
```

Until one of its signals matches, the plugin keeps its normal position in the Discover list and doesn't appear as a spinner tip.

To check the block before publishing, [validate your marketplace](#validate-your-marketplace).

## Field reference

The `relevance` object and its nested `signals` object accept the fields in the following tables.

Older clients still load a marketplace that uses `relevance` fields they don't recognize, because unknown fields under `relevance` and `relevance.signals` are ignored at load time. A recognized field whose value exceeds its limit in the [field reference](#field-reference) invalidates the whole plugin entry, and users can't install that plugin from the marketplace until you fix it; `claude plugin validate` reports the same limits.
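
This minimal sketch shows the difference between the two cases, using the limits from this section's tables. The `limitErrors` helper, its messages, and the `futureSignal` field are hypothetical, and it assumes each limit is inclusive and counted with JavaScript's string `length`. Use `claude plugin validate` for the authoritative check.

```typescript
// Hypothetical pre-publish check; not the real validator.
interface Signals {
  cwd?: string[];
  cli?: string[];
  hosts?: string[];
  filesRead?: string[];
  manifestDeps?: { file: string; pattern: string }[];
  [unknownField: string]: unknown; // unrecognized fields are never inspected
}

interface Relevance {
  topic?: string;
  signals?: Signals;
  [unknownField: string]: unknown;
}

const STRING_LIMITS = [
  { field: "cwd", maxItems: 10, maxLength: 256 },
  { field: "cli", maxItems: 10, maxLength: 64 },
  { field: "hosts", maxItems: 20, maxLength: 128 },
  { field: "filesRead", maxItems: 10, maxLength: 256 },
] as const;

// Assumption: a value exactly at its limit is allowed.
function limitErrors(relevance: Relevance): string[] {
  const errors: string[] = [];
  if ((relevance.topic ?? "").length > 64) errors.push("topic: too long");

  const signals: Signals = relevance.signals ?? {};
  for (const { field, maxItems, maxLength } of STRING_LIMITS) {
    const values = signals[field] ?? [];
    if (values.length > maxItems) errors.push(`${field}: too many entries`);
    values.forEach((value, i) => {
      if (value.length > maxLength) errors.push(`${field}[${i}]: too long`);
    });
  }

  const deps = signals.manifestDeps ?? [];
  if (deps.length > 10) errors.push("manifestDeps: too many entries");
  deps.forEach((dep, i) => {
    if (dep.file.length > 256 || dep.pattern.length > 256) {
      errors.push(`manifestDeps[${i}]: too long`);
    }
  });
  return errors;
}

// futureSignal is a made-up field that this client doesn't recognize.
const withUnknown: Relevance = {
  signals: { cli: ["terraform"], futureSignal: ["anything"] },
};
console.log(limitErrors(withUnknown).length); // 0
```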

### `relevance`

| Field | Type | Description |
| :- | :- | :- |
| `topic` | string | Optional. The phrase that fills "Working with *topic*?" in the spinner tip. Defaults to the plugin name with each hyphen segment capitalized. Maximum 64 characters. |
| `signals` | object | Matchers that determine when the plugin is relevant. Claude Code suggests the plugin only if at least one signal is set. See [`relevance.signals`](#relevance-signals). |

The `topic` is often the product name, for example `Terraform`. Use a domain such as `design` when the plugin name doesn't sound natural as a topic.

### `relevance.signals`

The `signals` object accepts the following fields.

| Field | Type | Description | Limit |
| :- | :- | :- | :- |
| `cwd` | array of strings | Glob patterns matched against the session's working directory. See [working directory matching](#working-directory-matching). | 10 patterns of 256 characters each |
| `cli` | array of strings | Command names from shell commands Claude has run this session, for example `["terraform"]`. Exact match. See [command name matching](#command-name-matching). | 10 entries of 64 characters each |
| `hosts` | array of strings | Hostnames seen in `http://` or `https://` URLs in Bash commands this session, for example `["registry.terraform.io"]`. Bare lowercase hostname only: no scheme, port, or path. Exact case-insensitive match. | 20 entries of 128 characters each |
| `filesRead` | array of strings | Glob patterns matched against the paths of files Claude has read this session, for example `["**/*.tf"]`. Forward-slash normalized and case-insensitive. | 10 patterns of 256 characters each |
| `manifestDeps` | array of objects | Dependencies declared in package manifests Claude has read this session. Each entry is `{ "file": "...", "pattern": "..." }`, where both values are regular expressions. See [manifest dependency matching](#manifest-dependency-matching). | 10 entries, each value at most 256 characters. Manifest files larger than 512 KB are skipped |

The `filesRead` and `manifestDeps` signals also match against files Claude has written or edited this session and against the project's auto-loaded `CLAUDE.md` memory files.
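
The `filesRead` and `hosts` rules can be approximated as follows. This is a sketch, not Claude Code's matcher: the function names and sample paths are hypothetical, the glob translation handles only `*` and `**`, and the URL extraction is a simple regular expression.

```typescript
// Assumption: a reduced glob dialect where * stays within one path segment
// and ** spans segments. All other special characters are treated literally.
function globToRegExp(glob: string): RegExp {
  const source = glob.replace(/\*\*\/|\*\*|\*|[.+?^${}()|[\]\\]/g, (token) => {
    if (token === "**/") return "(?:.*/)?";
    if (token === "**") return ".*";
    if (token === "*") return "[^/]*";
    return "\\" + token;
  });
  return new RegExp(`^${source}$`, "i");
}

// paths covers files read, written, or edited, plus CLAUDE.md memory files.
function filesReadMatches(patterns: string[], paths: string[]): boolean {
  const normalized = paths.map((path) => path.replace(/\\/g, "/"));
  return patterns.some((pattern) => {
    const regex = globToRegExp(pattern);
    return normalized.some((path) => regex.test(path));
  });
}

// Extracts hostnames from http(s) URLs and compares them exactly, ignoring case.
function hostsMatch(hosts: string[], bashCommand: string): boolean {
  const urls: string[] = bashCommand.match(/https?:\/\/[^\s/:"'?#]+/gi) ?? [];
  const seen = urls.map((url) => url.replace(/^https?:\/\//i, "").toLowerCase());
  return hosts.some((host) => seen.some((s) => s === host.toLowerCase()));
}

console.log(filesReadMatches(["**/*.tf"], ["C:\\work\\infra\\Main.TF"])); // true
console.log(
  hostsMatch(["registry.terraform.io"], "curl https://Registry.Terraform.io/"),
); // true
```

Because `hosts` uses an exact match, list each subdomain you care about separately: an entry of `terraform.io` doesn't match `registry.terraform.io`.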

#### Working directory matching

`cwd` is the only signal that can match at session start, before the user sends a first message.

Claude Code matches each `cwd` pattern as follows:

* The pattern is matched against the working directory as an absolute path. When the session is inside a git repository, it's also matched against the working directory's path relative to the repository root.
* Matching is forward-slash normalized and case-insensitive.
* Every pattern matches the directory itself and everything under it, so `infra`, `infra/`, and `infra/**` behave identically.
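
These rules can be sketched as follows. The `cwdMatches` function and the sample directories are hypothetical, and the glob handling covers only `*` and `**`, so treat it as an approximation of the documented behavior.

```typescript
// Converts backslashes to forward slashes and drops trailing slashes.
const normalizePath = (path: string): string =>
  path.replace(/\\/g, "/").replace(/\/+$/, "");

// Hypothetical approximation of cwd matching; not Claude Code internals.
function cwdMatches(pattern: string, cwd: string, repoRoot?: string): boolean {
  // "infra", "infra/", and "infra/**" all reduce to "infra".
  const base = normalizePath(pattern).replace(/\/\*\*$/, "");
  // This sketch handles only * and **.
  const source = base.replace(/\*\*\/|\*\*|\*|[.+?^${}()|[\]\\]/g, (token) => {
    if (token === "**/") return "(?:.*/)?";
    if (token === "**") return ".*";
    if (token === "*") return "[^/]*";
    return "\\" + token;
  });
  // The optional suffix matches everything under the directory.
  const regex = new RegExp(`^${source}(?:/.*)?$`, "i");

  const absolute = normalizePath(cwd);
  const candidates = [absolute];
  if (repoRoot !== undefined) {
    // Inside a repository, also test the path relative to its root.
    const prefix = normalizePath(repoRoot) + "/";
    if (absolute.toLowerCase().indexOf(prefix.toLowerCase()) === 0) {
      candidates.push(absolute.slice(prefix.length));
    }
  }
  return candidates.some((candidate) => regex.test(candidate));
}

console.log(cwdMatches("infra", "/home/dev/app/infra/prod", "/home/dev/app")); // true
console.log(cwdMatches("**/infra", "/home/dev/app/infra/prod")); // true
```

Here, `infra` matches through the repository-relative path, while `**/infra` matches the absolute path outside a repository.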

#### Command name matching

Claude Code records one command name for each shell command Claude runs: the first token after any leading environment variable assignments and `sudo`. Compound commands contribute only their leading command, so `cd infra && terraform plan` records `cd`, not `terraform`.
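
A minimal sketch of this rule, assuming tokens are separated by whitespace, follows. The `recordedCommand` name is hypothetical, and the sketch doesn't handle shell quoting or options passed to `sudo`.

```typescript
// Matches a leading assignment such as TF_LOG=debug.
const ENV_ASSIGNMENT = /^[A-Za-z_][A-Za-z0-9_]*=/;

// Hypothetical helper. Assumption: whitespace splitting, no quote handling.
function recordedCommand(command: string): string | undefined {
  const tokens = command.split(/\s+/).filter((token) => token !== "");
  for (const token of tokens) {
    if (token === "sudo" || ENV_ASSIGNMENT.test(token)) continue;
    return token; // anything after the first real token is ignored
  }
  return undefined;
}

console.log(recordedCommand("TF_LOG=debug terraform plan")); // terraform
console.log(recordedCommand("sudo terraform apply")); // terraform
console.log(recordedCommand("cd infra && terraform plan")); // cd
```

If your tool often runs after `cd` in a compound command, pair `cli` with another signal such as `filesRead` so the plugin can still match.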

#### Manifest dependency matching

Each `manifestDeps` entry pairs two JavaScript `RegExp` source strings:

* `file`: matched case-insensitively against the manifest file's path. The path is typically absolute, so anchor the pattern at the end rather than the start. Paths aren't separator-normalized for this signal, so Windows paths use backslashes.
* `pattern`: matched case-sensitively against that file's contents.

The following example uses `manifestDeps` to suggest your plugin once Claude has read a `package.json` that depends on your SDK's npm package, shown here as the placeholder `<SDK_PACKAGE>`:

```json theme={null}
{
  "name": "your-plugin",
  "source": "./plugins/your-plugin",
  "relevance": {
    "signals": {
      "manifestDeps": [
        {
          "file": "[/\\\\]package\\.json$",
          "pattern": "\"<SDK_PACKAGE>\"\\s*:"
        }
      ]
    }
  }
}
```

In this example, the `file` pattern uses `[/\\\\]` so it matches both forward-slash and backslash path separators, and `\\.` so the dot is literal. In JSON, each backslash in the regular expression is written twice.
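
Because both values are JavaScript `RegExp` source strings, you can try them locally before publishing. This sketch substitutes a hypothetical package name, `example-sdk`, uses made-up paths and a hypothetical `depMatches` helper, and ignores the 512 KB manifest limit. Double-quoted TypeScript strings escape backslashes and quotes the same way JSON does, so these values can be pasted in unchanged.

```typescript
interface ManifestDep {
  file: string;
  pattern: string;
}

// "example-sdk" is a hypothetical package name.
const dep: ManifestDep = {
  file: "[/\\\\]package\\.json$",
  pattern: "\"example-sdk\"\\s*:",
};

// Hypothetical helper: the path test ignores case, the contents test doesn't.
function depMatches(entry: ManifestDep, path: string, contents: string): boolean {
  return (
    new RegExp(entry.file, "i").test(path) &&
    new RegExp(entry.pattern).test(contents)
  );
}

const manifest = JSON.stringify({ dependencies: { "example-sdk": "^1.0.0" } });

console.log(depMatches(dep, "/repo/package.json", manifest)); // true
console.log(depMatches(dep, "C:\\repo\\package.json", manifest)); // true
console.log(depMatches(dep, "/repo/package.json.bak", manifest)); // false
```

The `pattern` runs against the raw file contents, so it matches the key wherever it appears, including under `devDependencies`.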

## Validate your marketplace

In your shell, run `claude plugin validate` against your marketplace directory to check the `relevance` block before publishing:

```bash theme={null}
claude plugin validate ./my-marketplace
```

The validator reports errors and warnings on the `relevance` block. Among other checks, it does the following:

* Reports unknown keys under `relevance` and `relevance.signals` as warnings
* Flags a `relevance` value that isn't an object
* Rejects a `signals.hosts` entry that includes a scheme, port, or path

Each finding prints with the path of the field it concerns, and the output ends with `Validation passed`, `Validation passed with warnings`, or `Validation failed`.
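
To illustrate which `signals.hosts` entries are rejected, here is a rough approximation of that one check. The `hostProblem` helper, its messages, and its regular expressions are assumptions rather than the validator's code or output.

```typescript
// Hypothetical check; the messages aren't the validator's real output.
function hostProblem(entry: string): string | undefined {
  if (/^[a-z][a-z0-9+.-]*:\/\//i.test(entry)) return "includes a scheme";
  // A colon and digits before any slash is treated as a port.
  if (/^[^/]*:\d+/.test(entry)) return "includes a port";
  if (/\//.test(entry)) return "includes a path";
  return undefined;
}

console.log(hostProblem("registry.terraform.io")); // undefined
console.log(hostProblem("https://registry.terraform.io")); // includes a scheme
console.log(hostProblem("registry.terraform.io:443")); // includes a port
console.log(hostProblem("registry.terraform.io/docs")); // includes a path
```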

## Enable suggestions in managed settings

In the terminal, users see no suggestions from a marketplace until an administrator allowlists it in [managed settings](/docs/en/plugins/org), even when its `marketplace.json` declares `relevance`.

To allowlist a marketplace, edit your managed settings as follows:

* Add the marketplace name to `pluginSuggestionMarketplaces`.
* For any marketplace other than the official Anthropic marketplace, also declare the marketplace source, either as that name's entry in [`extraKnownMarketplaces`](/docs/en/plugins/org#require-a-marketplace-and-its-plugins) or as an entry in [`strictKnownMarketplaces`](/docs/en/plugins/org#allowlist-with-strictknownmarketplaces).

No suggestions from the marketplace appear on a machine where it isn't registered, or where the allowlisted name is registered from a different source. This source check stops an unrelated source from registering under an allowlisted name to get its plugins suggested across your org.

The following `managed-settings.json` registers an org marketplace from a GitHub repository and enables its suggestions:

```json theme={null}
{
  "extraKnownMarketplaces": {
    "your-marketplace": {
      "source": {
        "source": "github",
        "repo": "your-org/your-marketplace"
      }
    }
  },
  "pluginSuggestionMarketplaces": ["your-marketplace"]
}
```

The official marketplace's name can be registered only from the official Anthropic source, so it needs no source declaration. Allowlist the name alone:

```json theme={null}
{
  "pluginSuggestionMarketplaces": ["claude-plugins-official"]
}
```
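
Taken together, the allowlist and the source check behave roughly like the following sketch. The `suggestionsEnabled` function and the `other/fork` repository are hypothetical. `strictKnownMarketplaces` is an array of source objects. The sketch covers only `github` sources with an exact `repo`, not entries such as `your-org/*` or `hostPattern`.

```typescript
interface MarketplaceSource {
  source: string;
  repo?: string;
}

interface ManagedSettings {
  pluginSuggestionMarketplaces?: string[];
  extraKnownMarketplaces?: Record<string, { source: MarketplaceSource }>;
  strictKnownMarketplaces?: MarketplaceSource[];
}

// Hypothetical model; registered is the source this machine registered, if any.
function suggestionsEnabled(
  settings: ManagedSettings,
  marketplace: string,
  registered?: MarketplaceSource,
): boolean {
  if (registered === undefined) return false;
  const allowlist = settings.pluginSuggestionMarketplaces ?? [];
  if (!allowlist.some((entry) => entry === marketplace)) return false;

  // The official name can only come from the official source.
  if (marketplace === "claude-plugins-official") return true;

  // This sketch covers only github sources with an exact repo.
  const { source, repo } = registered;
  const sameSource = (declared?: MarketplaceSource): boolean =>
    declared !== undefined && declared.source === source && declared.repo === repo;

  return (
    sameSource(settings.extraKnownMarketplaces?.[marketplace]?.source) ||
    (settings.strictKnownMarketplaces ?? []).some((entry) => sameSource(entry))
  );
}

const orgSource = { source: "github", repo: "your-org/your-marketplace" };
const managed: ManagedSettings = {
  extraKnownMarketplaces: { "your-marketplace": { source: orgSource } },
  pluginSuggestionMarketplaces: ["your-marketplace"],
};

const impostor = { source: "github", repo: "other/fork" };
console.log(suggestionsEnabled(managed, "your-marketplace", orgSource)); // true
console.log(suggestionsEnabled(managed, "your-marketplace", impostor)); // false
```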

## Preview what the user sees

When a plugin's `relevance` signal matches during a session, the tip below the spinner reads:

```text theme={null}
Working with Terraform? Install the terraform-helpers plugin:
/plugin install terraform-helpers@your-marketplace
```

When a `cwd` signal matches at session start, the one-line notification reads:

```text theme={null}
plugin suggestion: terraform-helpers@your-marketplace · /plugin
```

In the `/plugin` Discover tab, the plugin is pinned above the other results with an annotation that names the matching signal, such as `suggested for this directory` or `suggested for terraform commands`.

Claude Code limits how often it suggests a given plugin:

* The suggestion appears at most once every three sessions across the spinner tip and the session-start notification combined.
* The session-start notification stops appearing once the spinner tip and the notification have shown the plugin a combined total of two times.
* Neither the spinner tip nor the session-start notification repeats once the plugin is installed.
* The Discover tab pins the plugin the first time the user opens the tab while the plugin's signals match. Claude Code records that in `~/.claude.json`, so every later time the user opens `/plugin` on that machine, the plugin appears in normal order.
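
These limits can be modeled as in the following sketch, which assumes the plugin's signals already match. The record fields and function name are hypothetical and don't reflect the format of `~/.claude.json`. It reads "once every three sessions" as a gap of at least three in a running session count, which is an assumption.

```typescript
type SuggestionSurface = "spinnerTip" | "sessionStart" | "discoverPin";

// Hypothetical per-plugin state; not the layout of ~/.claude.json.
interface SuggestionRecord {
  installed: boolean;
  timesShown: number; // spinner tip and notification combined
  lastShownSession?: number;
  pinnedBefore: boolean;
}

function canShow(
  surface: SuggestionSurface,
  record: SuggestionRecord,
  session: number,
): boolean {
  if (record.installed) return false;
  // The Discover tab pins the plugin only once per machine.
  if (surface === "discoverPin") return !record.pinnedBefore;
  // The notification stops after two combined appearances.
  if (surface === "sessionStart" && record.timesShown >= 2) return false;
  // Assumption: shown in session N means eligible again in session N + 3.
  const last = record.lastShownSession;
  return last === undefined || session - last >= 3;
}

const shownTwice: SuggestionRecord = {
  installed: false,
  timesShown: 2,
  lastShownSession: 4,
  pinnedBefore: true,
};

console.log(canShow("spinnerTip", shownTwice, 6)); // false
console.log(canShow("spinnerTip", shownTwice, 7)); // true
console.log(canShow("sessionStart", shownTwice, 7)); // false
```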

## See also

* [Host a marketplace](/docs/en/plugins/host-marketplace): run the marketplace that hosts your plugins
* [Marketplace reference](/docs/en/plugins/marketplace-reference#plugin-entries): every field a plugin entry accepts
* [Recommend your plugin from your CLI](/docs/en/plugins/cli-hints): prompt users from your own CLI instead of from Claude Code's session signals
* [Manage plugins for your organization](/docs/en/plugins/org): `extraKnownMarketplaces`, `strictKnownMarketplaces`, and the rest of the plugin policy keys