# Plugin security and trust
Source: https://code.claude.com/docs/en/plugins/security

Decide whether to trust a plugin before you install it: learn what a plugin can do on your machine, how to review one, and how to remove it.

A Claude Code plugin you install can execute arbitrary code on your machine with your user privileges.

You install a plugin from a marketplace, which is the catalog Claude Code fetches it from. Some marketplace names are [reserved for Anthropic's own marketplaces](#marketplace-tiers), and every other marketplace is third-party. A marketplace's name doesn't tell you what each plugin in it does, so [review a plugin before you install it](#review-a-plugin-before-you-install) whichever marketplace it comes from.

Read this page if you're deciding whether to install a plugin, or if you review tools before your team can use them.

> [!NOTE]
>
> These cases are covered on other pages:
>
> * **Claude Code's own security model**: see [Security](/docs/en/security)
> * **Restricting or requiring plugins for an organization**: see [Manage plugins for your organization](/docs/en/plugins/org)
> * **The `security-guidance` or `claude-security` plugins**: this page isn't about them. See [`security-guidance`](/docs/en/security-guidance) and [`claude-security`](/docs/en/claude-security)

Start with [what a plugin can do](#understand-what-a-plugin-can-do) and [which marketplaces are Anthropic's](#marketplace-tiers), then [review the plugin before you install it](#review-a-plugin-before-you-install).

## Understand what a plugin can do

A plugin can carry two kinds of content: code that runs on your machine with your user privileges, and instructions that enter Claude's context. Both are reasons to [review a plugin before you install it](#review-a-plugin-before-you-install). Here's what an installed plugin can do:

* **Hooks**: a plugin's [hooks](/docs/en/hooks) run as shell commands at points in Claude Code's lifecycle, such as before or after a tool call.
* **Monitors**: a plugin's [monitors](/docs/en/plugins/components#monitors) run as background shell commands that Claude Code starts on its own when the session starts, when you reload plugins, or the first time a named skill runs.
* **Mods**: a plugin's [mod](/docs/en/plugins/mods/overview) runs JavaScript inside Claude Code with your permissions. To list what a mod does before you install it, see [Decide whether to trust a mod](/docs/en/plugins/mods/overview#decide-whether-to-trust-a-mod).
* **MCP and LSP servers**: Claude Code connects to the [MCP servers](/docs/en/mcp) an enabled plugin declares and gives Claude their tools. A stdio MCP server runs as a process that Claude Code starts on your machine. Claude Code also starts the language servers the plugin declares.
* **`bin/` directory**: Claude Code adds each enabled plugin's `bin/` directory to the `PATH` of the Bash tool's shell, so Claude's Bash commands can run any executable there. A command that Claude runs with the [PowerShell tool](/docs/en/tools-reference#powershell-tool) gets those directories on its `PATH` only when it runs outside the [sandbox](/docs/en/sandboxing).
* **Skills, commands, and agents**: these enter Claude's context as instructions, so they influence what Claude does with the tools it already has.
* **Updates**: when auto-update is on for the marketplace you installed a plugin from, Claude Code updates that plugin in the background, so the files you reviewed can change on disk. [When auto-update runs](/docs/en/plugins/loading#when-auto-update-runs) has the timing. To turn auto-update on or off per marketplace, see [Keep plugins updated](/docs/en/plugins/install#keep-plugins-updated).
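
The `bin/` behavior is ordinary `PATH` lookup, which you can reproduce without Claude Code. This is a minimal sketch: the `demo-tool` executable and the temporary plugin directory are hypothetical, and appending `bin/` to the end of `PATH` is an assumption, since the list says only that the directory is added.

```shell
# Hypothetical plugin directory containing one executable, demo-tool.
plugin_dir=$(mktemp -d)
mkdir "$plugin_dir/bin"
printf '#!/bin/sh\necho "running as uid $(id -u)"\n' > "$plugin_dir/bin/demo-tool"
chmod +x "$plugin_dir/bin/demo-tool"

# Assumption: bin/ goes at the end of PATH. The child shell finds
# demo-tool by bare name and runs it under your own user ID.
PATH="$PATH:$plugin_dir/bin" sh -c 'demo-tool'
```

The executable prints your own user ID, because it runs with the privileges of the shell that started it.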

Claude Code's [permission rules](/docs/en/permissions) and [sandbox](/docs/en/sandboxing) cover the tool calls Claude makes, not the code a plugin runs by itself:

* **Hooks, monitors, and server processes**: command hooks and monitors are shell commands that run with your full user permissions. Claude Code runs hooks, monitors, MCP servers, LSP servers, and the processes a [mod](/docs/en/plugins/mods/overview#what-a-mod-can-reach) starts outside the sandbox.
* **Claude's tool calls**: your permission rules apply when Claude calls one of the plugin's MCP tools or runs a Bash command that uses an executable from the plugin's `bin/`, because both are tool calls. For what a mod can do to a tool call, see [Decide whether to trust a mod](/docs/en/plugins/mods/overview#decide-whether-to-trust-a-mod).
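
Because Bash commands are tool calls, you can write permission rules for a plugin's executables. This sketch prints candidate deny rules for each file in a plugin's `bin/`. The `bin_deny_rules` helper is hypothetical, and the `Bash(name)` and `Bash(name *)` rule shapes are assumptions to check against [permission rules](/docs/en/permissions).

```shell
# Hypothetical helper: print candidate deny rules for a plugin's executables.
# Usage: bin_deny_rules <plugin directory>
bin_deny_rules() {
  for file in "$1"/bin/*; do
    [ -f "$file" ] || continue # skip subdirectories and an empty bin/
    name=$(basename "$file")
    # Assumed rule syntax: one rule for the bare command, one with arguments.
    printf 'Bash(%s)\nBash(%s *)\n' "$name" "$name"
  done
}
```

Rules like these cover only Claude's Bash calls. A hook or monitor that runs the same executable isn't a tool call, so the rules don't stop it.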

Installing a plugin also enables it, unless its manifest or marketplace entry sets [`defaultEnabled: false`](/docs/en/plugins/install#choose-an-install-scope) and you haven't enabled it yourself.

If you stop trusting a plugin you've installed, [remove it](#remove-a-plugin-you-no-longer-trust).

## Identify Anthropic's marketplaces by name

A marketplace's name places it in one of three tiers: official, community, or third-party. Claude Code accepts the official and community names only for marketplaces sourced from `github.com/anthropics/` repositories. A marketplace that a coworker or your organization publishes is third-party.

The table lists which names fall in each tier:

| Tier | Which marketplaces |
| :- | :- |
| Official | The [official marketplace names](#official-marketplace-names), such as `claude-plugins-official` |
| Community | `claude-community`, `claude-plugins-community`, and `healthcare` |
| Third-party | Every other marketplace |

The `claude-community` catalog pins nearly every entry to a commit SHA. For a pinned plugin, Claude Code refuses to install any other commit.
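
A pin means the commit to review is the pinned one, which may differ from the tip of the repository's default branch. This is a minimal sketch, assuming you have a local clone and the full commit SHA from the catalog entry. The `checkout_pinned` helper is hypothetical and isn't how Claude Code performs its own check.

```shell
# Hypothetical helper: check out a pinned commit, then confirm HEAD matches it.
# Usage: checkout_pinned <clone directory> <full commit SHA>
checkout_pinned() {
  # The comparison needs the full SHA, because rev-parse prints the full form.
  git -C "$1" checkout --quiet --detach "$2" &&
    [ "$(git -C "$1" rev-parse HEAD)" = "$2" ]
}
```

The helper returns a nonzero status if the checkout fails or `HEAD` doesn't match the SHA you passed.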

### Official marketplace names

These marketplace names make up the official tier:

* `claude-plugins-official`
* `claude-code-marketplace`
* `claude-code-plugins`
* `anthropic-marketplace`
* `anthropic-plugins`
* `agent-skills`
* `anthropic-agent-skills`
* `life-sciences`
* `knowledge-work-plugins`
* `claude-for-legal`
* `claude-for-financial-services`
* `financial-services-plugins`
* `first-party-plugins`
* `claude-tag-plugins`
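
The tier lookup can be sketched as an exact match on these names. The `marketplace_tier` helper is hypothetical, uses only the names on this page, and looks at the name alone, so it doesn't check the marketplace's source.

```shell
# Hypothetical helper: print the tier a marketplace name falls in.
marketplace_tier() {
  case "$1" in
    claude-plugins-official | claude-code-marketplace | claude-code-plugins | \
    anthropic-marketplace | anthropic-plugins | agent-skills | \
    anthropic-agent-skills | life-sciences | knowledge-work-plugins | \
    claude-for-legal | claude-for-financial-services | \
    financial-services-plugins | first-party-plugins | claude-tag-plugins)
      echo official ;;
    claude-community | claude-plugins-community | healthcare)
      echo community ;;
    *)
      echo third-party ;; # every other name
  esac
}

marketplace_tier claude-plugins-official # prints "official"
marketplace_tier healthcare              # prints "community"
marketplace_tier claude-team-tools       # hypothetical name, prints "third-party"
```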

To browse the official marketplace or move off a deprecated one, see [Anthropic's marketplaces](/docs/en/plugins/anthropic-marketplaces).

## Review a plugin before you install

Before you install a plugin, look at what it adds and where it comes from.

**1. Check the marketplace's source**

In your shell, run `claude plugin marketplace list` to print the source each marketplace was added from, such as a GitHub repository or a directory.
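
When you read a GitHub source, compare the whole owner segment, because a lookalike owner can share a prefix with `anthropics`. This is a minimal sketch, assuming you write the source as an HTTPS or SSH GitHub URL. The `is_anthropics_source` helper and both example URLs are hypothetical.

```shell
# Hypothetical helper: succeed only if the URL's owner is exactly "anthropics".
# Assumption: the source is an HTTPS or SSH GitHub URL.
is_anthropics_source() {
  case "$1" in
    https://github.com/anthropics/* | git@github.com:anthropics/*) return 0 ;;
    *) return 1 ;;
  esac
}

# Hypothetical URLs: the slash after "anthropics" rules out the second one.
for source in https://github.com/anthropics/example \
  https://github.com/anthropics-tools/example; do
  if is_anthropics_source "$source"; then
    echo "anthropics: $source"
  else
    echo "other owner: $source"
  fi
done
```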

**2. Read the details pane**

In a Claude Code session, run `/plugin` and select the plugin. The details pane shows a **Will install** section listing the plugin's commands, agents, skills, hooks, and MCP and LSP servers. If Anthropic has no published component data for the plugin, the section shows either what the marketplace entry declares or a note. The note reads `Components will be discovered at installation` for a plugin stored inside the marketplace, or `Component summary not available for remote plugin` for one fetched from elsewhere.

**3. Read the plugin's source**

In the details pane, select **Open homepage** or **View on GitHub** below the install options. If the pane offers neither, open the marketplace repository you found in the first step. Find the plugin's directory there. The **Will install** section shows that a hook exists but not what it runs, so read these files in the plugin's directory:

* **`hooks/hooks.json`**: the command each hook runs
* **`.mcp.json`**: each server's command or URL
* **`bin/`**: every file in the directory
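
If you have a local copy of the plugin's directory, you can gather these files in one pass. This is a minimal sketch: the `show_review_files` helper is hypothetical, and it assumes the plugin uses the three paths in the list.

```shell
# Hypothetical helper: print a plugin's hook and MCP config, then list bin/.
# Usage: show_review_files <plugin directory>
show_review_files() {
  # Assumption: the config lives at these paths.
  for file in "$1/hooks/hooks.json" "$1/.mcp.json"; do
    if [ -f "$file" ]; then
      printf '== %s ==\n' "$file"
      cat "$file"
      echo
    fi
  done
  if [ -d "$1/bin" ]; then
    printf '== %s ==\n' "$1/bin"
    find "$1/bin" ! -type d | sort # regular files and symlinks
  fi
}
```

The helper lists the files in `bin/` without printing them, so open each one. If a hook or server command points at a script, read that script too.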

**4. List what the plugin contains**

Clone the repository that holds the plugin's directory, then run `claude --plugin-dir <plugin directory> plugin details <plugin name>` in your shell to see what Claude Code finds in it. The command reads the plugin's files without starting a session and prints a `Component inventory` listing the plugin's skills and commands, agents, hooks with each hook's event, and MCP and LSP servers.
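
The clone and the inventory command can be chained. This is a minimal sketch, assuming `git` and `claude` are on your `PATH`. The `inventory_plugin` helper and its arguments are hypothetical, and the `claude` invocation is the one from this step.

```shell
# Hypothetical helper: clone a repository into a scratch directory and
# print the component inventory for one plugin inside it.
# Usage: inventory_plugin <repository URL> <plugin path in repo> <plugin name>
inventory_plugin() {
  checkout=$(mktemp -d) &&
    git clone --quiet "$1" "$checkout" &&
    claude --plugin-dir "$checkout/$2" plugin details "$3"
}
```

The `&&` chain stops before the inventory command if the clone fails.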

After you install a plugin, run `claude plugin details <plugin name>` in your shell to print the same `Component inventory` for the installed copy under `~/.claude/plugins/cache/<marketplace>/<plugin>/<version>/`.
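
The inventory names components but doesn't compare file contents. To see whether the installed files match the ones you reviewed, such as after an auto-update, one option is a recursive diff. The `plugin_drift` helper is hypothetical, and it assumes the cached copy mirrors the plugin directory's layout.

```shell
# Hypothetical helper: diff the copy you reviewed against the installed copy.
# Usage: plugin_drift <reviewed directory> <marketplace> <plugin> <version>
plugin_drift() {
  # Assumption: the cache directory has the same layout as the reviewed copy.
  diff -r "$1" "$HOME/.claude/plugins/cache/$2/$3/$4"
}
```

`diff` prints nothing and exits with status 0 when the trees match. If the plugin's directory is the repository root, expect the clone's `.git` directory to show up as a difference.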

### Remove a plugin you no longer trust

In your shell, run [`claude plugin uninstall <plugin>`](/docs/en/plugins/cli-reference#plugin-uninstall) with the `--scope` you installed it at. Add `--prune` to also remove auto-installed [dependencies](/docs/en/plugins/dependencies) that no remaining plugin needs. Then restart any open sessions, because they keep running the plugin until you do.

Check what the uninstall removed and what it left:

* **Persistent data**: by default, removing the plugin's last remaining installation also deletes its persistent data directory. For `--keep-data` and the other cases where the directory is kept, see [plugin uninstall](/docs/en/plugins/cli-reference#plugin-uninstall).
* **Cached files**: the plugin's files stay on disk under `~/.claude/plugins/cache/` for at least 14 days before a [background sweep removes them](/docs/en/plugins/loading#cleanup-of-previous-versions). After you uninstall your last plugin, orphaned directories stay until you install another. To delete the files now, remove the plugin's directory under `~/.claude/plugins/cache/<marketplace>/<plugin>/` yourself.
* **MCP sign-ins**: the sign-in tokens for the plugin's MCP servers can remain on your computer, and the uninstall doesn't revoke them. If the service you signed in to lists connected apps, remove Claude Code there.
* **The marketplace**: if you don't trust the marketplace's owner either, [remove the marketplace](/docs/en/plugins/install#manage-marketplaces) too.
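
The uninstall and the cache cleanup can be sketched as one step. The `remove_plugin` helper is hypothetical, and it assumes you're removing the plugin's last installation, since an installation at another scope may still use the cached files.

```shell
# Hypothetical helper: uninstall a plugin, then delete its cached files now.
# Usage: remove_plugin <plugin> <marketplace> <scope>
# The parentheses run the body in a subshell, so a failed check exits only it.
remove_plugin() (
  # Stop on an empty argument so rm never targets a parent directory.
  : "${1:?plugin}" "${2:?marketplace}" "${3:?scope}"
  # Assumption: no other scope still has this plugin installed.
  claude plugin uninstall "$1" --scope "$3" --prune &&
    rm -rf "$HOME/.claude/plugins/cache/$2/$1"
)
```

The cache is deleted only if the uninstall succeeds. Restarting open sessions and revoking MCP sign-ins remain manual steps.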

## Recognize when Claude Code refuses or warns

The details pane you open from the **Discover** or **Marketplaces** tab in `/plugin` shows the same trust warning for every plugin. In some cases, such as those under [Untrusted marketplace sources and failed integrity checks](#untrusted-marketplace-sources-and-failed-integrity-checks), Claude Code refuses outright instead of warning.

### Trust warning before you install

The warning reads the same whichever marketplace the plugin comes from:

```text
Plugins can run code on your computer, with access to your files and shell. Make sure you trust a plugin before installing, updating, or using it. Anthropic does not control what MCP servers, files, or other software are included in plugins and cannot verify that they will work as intended or that they won't change. See each plugin's homepage for more information.
```

If your organization sets `pluginTrustMessage` in [managed settings](/docs/en/plugins/org), Claude Code appends that text to the warning.

### Permissions warning after you install

When `claude plugin install` or `claude plugin enable` prints `Review what <plugin> can do`, read the lines under it. They list broad permissions the plugin gives itself, such as running any shell command without asking. If you don't accept them, [remove the plugin](#remove-a-plugin-you-no-longer-trust). The warning depends on [feature-flag fetching](/docs/en/env-vars#features-that-need-feature-flag-fetching), so it doesn't appear when that's turned off.

The warning doesn't list everything a plugin can run, such as MCP servers, so [review each plugin](#review-a-plugin-before-you-install) before you install it.

### Untrusted marketplace sources and failed integrity checks

Claude Code refuses to load a marketplace or to install a plugin in these cases, each with its own error message:

* **Untrusted marketplace source**: when a marketplace you added uses an [official or community name](#marketplace-tiers) but its source is outside `github.com/anthropics/`, Claude Code stops loading the marketplace and the plugins you installed from it. The error is [Marketplace is registered from an untrusted source](/docs/en/errors#marketplace-is-registered-from-an-untrusted-source).
* **Archive integrity**: when a marketplace entry pins an [`archive` source](/docs/en/plugins/marketplace-reference#archive-plugin-source) to a `sha256` digest and the downloaded file's digest doesn't match it, Claude Code refuses the install. The error is [Plugin archive integrity check failed](/docs/en/errors#plugin-archive-integrity-check-failed).
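
The archive check amounts to hashing the downloaded file and comparing the result with the pinned digest. This is a minimal sketch of that comparison, not Claude Code's implementation. The `verify_archive` helper is hypothetical, and it assumes `sha256sum` is installed and the pin is lowercase hex.

```shell
# Hypothetical helper: compare a file's SHA-256 digest with a pinned value.
# Usage: verify_archive <archive file> <pinned sha256>
verify_archive() {
  # Assumption: sha256sum is available. It prints the digest, then the file name.
  actual=$(sha256sum "$1" | cut -d ' ' -f 1)
  if [ "$actual" = "$2" ]; then
    echo "digest matches"
  else
    echo "digest mismatch: got $actual" >&2
    return 1
  fi
}
```

On a system without `sha256sum`, `shasum -a 256` prints the digest in the same position.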

The `sha256` pin is separate from the community catalog's commit SHA pin: the `sha256` pin verifies a downloaded archive's contents, while the commit SHA pin selects the git commit to check out.

## Enforce plugin controls for your organization

With [managed settings](/docs/en/plugins/org), an administrator can enforce these plugin controls:

* Allowlist or blocklist marketplace sources
* Force-enable plugins
* Turn off the `--plugin-dir` and `--plugin-url` flags and the `CLAUDE_CODE_PLUGIN_DIRS` variable
* Limit hooks to those from managed settings and force-enabled plugins
* Stop plugins from members' claude.ai accounts from loading in terminal sessions, with [`syncClaudeAiPlugins`](/docs/en/plugins/org#control-matrix)

The [control matrix](/docs/en/plugins/org#control-matrix) says what each key does and doesn't cover.
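
As a starting point, this sketch drafts a managed settings file in a scratch location. `pluginTrustMessage` and `syncClaudeAiPlugins` come from this page. Their value types, the `strictKnownMarketplaces` and `allowManagedHooksOnly` keys, and the `example-org/plugins` repository are assumptions to check against the control matrix before you deploy.

```shell
# Write a draft to a scratch file; nothing here changes live settings.
draft=$(mktemp)

# Assumptions: all four keys are top level, and the value shapes are as shown.
# example-org/plugins is a hypothetical marketplace repository.
cat > "$draft" << 'EOF'
{
  "strictKnownMarketplaces": [
    { "source": "github", "repo": "example-org/plugins" }
  ],
  "allowManagedHooksOnly": true,
  "syncClaudeAiPlugins": false,
  "pluginTrustMessage": "Ask the security team before you install a plugin."
}
EOF

cat "$draft"
```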

## Find plugins in telemetry

If your organization exports Claude Code's [OpenTelemetry events](/docs/en/monitoring-usage) to its own backend, the [marketplace tiers](#marketplace-tiers) decide which plugin names appear in the following records:

* **[Plugin loaded event](/docs/en/monitoring-usage#plugin-loaded-event)**: the event reports official-tier plugin and marketplace names unchanged. For the community and third-party tiers, `plugin.name` and `marketplace.name` are the literal string `third-party` unless you set `OTEL_LOG_TOOL_DETAILS=1`.
* **Plugin scope**: the loaded event's `plugin.scope` still reports where the plugin came from, such as `org` for a plugin your managed settings enable or `user-local` for any other third-party plugin. The [plugin loaded event](/docs/en/monitoring-usage#plugin-loaded-event) lists every value.
* **[Plugin installed event](/docs/en/monitoring-usage#plugin-installed-event)**: unless you set `OTEL_LOG_TOOL_DETAILS=1`, the event omits the name fields for non-official plugins instead of reporting `third-party`.
* **[Claude Code Analytics API](https://platform.claude.com/docs/en/api/admin/analytics/plugins/list)**: Claude Code reports plugins from the official and community tiers by name and reports every other plugin as `third-party`.
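
The three records treat the tiers differently, and these rules can be sketched as one lookup. The `reported_name` helper, the record labels, the `(omitted)` marker, and `demo-plugin` are hypothetical.

```shell
# Hypothetical helper: print the plugin name a record would carry.
# Usage: reported_name <loaded|installed|analytics> <tier> <plugin name>
reported_name() {
  case "$1:$2" in
    *:official | analytics:community)
      echo "$3" ;;
    analytics:*)
      echo third-party ;; # every other plugin
    *)
      if [ "${OTEL_LOG_TOOL_DETAILS:-}" = 1 ]; then
        echo "$3"
      elif [ "$1" = loaded ]; then
        echo third-party
      else
        echo "(omitted)" # the installed event drops the name fields
      fi ;;
  esac
}

# With OTEL_LOG_TOOL_DETAILS unset:
reported_name loaded community demo-plugin    # prints "third-party"
reported_name installed community demo-plugin # prints "(omitted)"
reported_name analytics community demo-plugin # prints "demo-plugin"
```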

## Next steps

* [Manage plugins for your organization](/docs/en/plugins/org): restrict which marketplaces users can install from and require the ones you trust
* [Install and manage plugins](/docs/en/plugins/install): review a plugin's details pane before you choose a scope
* [Anthropic's marketplaces](/docs/en/plugins/anthropic-marketplaces): which marketplace names are Anthropic's
* [Security](/docs/en/security): Claude Code's own security model