# Troubleshoot plugins
Source: https://code.claude.com/docs/en/plugins/troubleshooting

Fix plugin errors in Claude Code. Messages are grouped by stage, from where `/plugin` runs through install and organization policy, so you can find the exact one you saw.

This page lists error messages and symptoms for Claude Code plugins and for marketplaces, the catalogs Claude Code installs plugins from. Each entry gives the cause and how to fix it.

Where a message names a plugin or marketplace, the entry shows a placeholder such as `<name>` instead.

Use this page whether you install plugins, build them, host a marketplace, or administer plugins for an organization.

> [!NOTE]
>
> These cases are covered on other pages:
>
> * **Why scopes, the cache, and precedence behave the way they do**: read [Plugin loading reference](/docs/en/plugins/loading)
> * **Looking up a flag, field, or command**: use the [plugin commands reference](/docs/en/plugins/cli-reference), the [manifest reference](/docs/en/plugins/manifest-reference), or the [marketplace reference](/docs/en/plugins/marketplace-reference)
> * **A `hooks module not loaded` or `hooks module did not load` message**: the plugin is a [mod](/docs/en/plugins/mods/overview), so read [The mod doesn't load](/docs/en/plugins/mods/troubleshoot#the-mod-doesn’t-load)

Search for the exact message you saw. Each message is listed under the stage that produces it, which isn't always the command you ran. For example, an install can fail because a marketplace is missing, so that message is under [Add a marketplace](#add-a-marketplace).

## Find where `/plugin` runs

`/plugin` is a command you type inside a running Claude Code session, and it opens an interactive panel.

### `/plugin isn't available in this environment`

You typed `/plugin` where it can't run, such as in [non-interactive mode](/docs/en/headless) with `claude -p` or in the Agent SDK.

Install the plugin from the surface you're on instead:

* **VS Code extension**: use the **VS Code** tab under [Install a plugin](/docs/en/plugins/install#install-a-plugin)
* **A terminal you have access to**: run `claude` and type `/plugin` there, or run `claude plugin install <plugin>@<marketplace>` in your shell without starting a session
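
In a script or CI job, where no session exists, you can chain the shell subcommands. This is a minimal sketch: `install_plugin` is a hypothetical helper name, and it assumes `claude` exits non-zero when the marketplace add fails.

```shell theme={null}
# Hypothetical helper: add a marketplace, then install one plugin from it.
# $1: marketplace source, $2: plugin id in <plugin>@<marketplace> form
install_plugin() {
  # Assumes a failed add exits non-zero, so && skips the install
  claude plugin marketplace add "$1" && claude plugin install "$2"
}
```

For example, run `install_plugin anthropics/claude-plugins-official <plugin>@claude-plugins-official`.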

### `zsh: no such file or directory: /plugin`

You typed `/plugin ...` at a shell prompt, and the shell reported that no file named `/plugin` exists. Bash reports `bash: /plugin: No such file or directory`.

`/plugin` is a command you type inside a Claude Code session, not at the shell prompt. Start a session and type the same command there:

```shell theme={null}
claude
```

Then, at the Claude Code prompt:

```text theme={null}
/plugin install <plugin>@<marketplace>
```

If the install fails, find the message under [Add a marketplace](#add-a-marketplace) or [Install a plugin](#install-a-plugin).

To install from the shell without starting a session, run `claude plugin install <plugin>@<marketplace>` instead.

### `The term '/plugin' is not recognized as the name of a cmdlet`

You typed `/plugin ...` at a PowerShell prompt, but `/plugin` is a Claude Code command, not a program. Bash and Zsh report [their own form of this error](#zsh-no-such-file-or-directory-plugin).

Use either of these instead:

* Run `claude`, then type `/plugin` at the Claude Code prompt
* Run `claude plugin install <plugin>@<marketplace>` in PowerShell without starting a session

### `claude: command not found` after `claude plugin ...`

You ran `claude plugin install ...` in your shell, and the shell couldn't find `claude` at all. On Windows the message is `'claude' is not recognized as the name of a cmdlet` or `'claude' is not recognized as an internal or external command`.

The cause isn't the plugin command. Follow [Verify your PATH](/docs/en/troubleshoot-install#verify-your-path), then retry the plugin command.
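
To confirm that `PATH` is the problem in Bash or Zsh, you can ask the shell what it resolves the name to. In this sketch, `where_is` is a hypothetical helper name.

```shell theme={null}
# Hypothetical helper: print what a command name resolves to,
# or print the PATH that was searched when it resolves to nothing.
where_is() {
  command -v "$1" || {
    echo "$1 not found on PATH: $PATH" >&2
    return 1
  }
}
```

Run `where_is claude`. If it prints `not found`, check whether the install directory is in the `PATH` it shows.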

### `Unknown command` and command spellings that don't exist

You typed a plugin command you saw somewhere and got `Unknown command: /<name>` in a session, or `error: unknown command '<name>'` or `error: unknown option '<flag>'` from the `claude` binary in your shell.

Several command spellings circulate that Claude Code doesn't support. The table below maps each one to the real command. The [plugin commands reference](/docs/en/plugins/cli-reference) lists the subcommands and their flags.

| You typed | What Claude Code says | Use instead |
| :- | :- | :- |
| `claude plugin add <source>` | `error: unknown command 'add'` | `claude plugin marketplace add <source>` to add a marketplace, or `claude plugin install <plugin>@<marketplace>` to install a plugin |
| `claude plugin install <plugin> --project` | `error: unknown option '--project'` | `claude plugin install <plugin>@<marketplace> --scope project` |
| `/install <plugin>` | `Unknown command: /install` | `/plugin install <plugin>@<marketplace>` |
| `/plugin add <source>` | The `/plugin` panel opens on the **Discover** tab | `/plugin marketplace add <source>` |
| `marketplace.anthropic.com` as a source | `Invalid marketplace source format` or `That isn't a marketplace source` | `anthropics/claude-plugins-official` for the official marketplace |

These spellings look wrong but work:

* `claude plugins` is an alias of `claude plugin`
* `claude plugin remove` is an alias of `claude plugin uninstall`
* `/plugins` and `/marketplace` in a session open the same panel as `/plugin`

## Add a marketplace

A marketplace is a catalog you add to Claude Code from a git repository, a URL, or a local path. These entries cover the messages you get when adding one fails or a later refresh fails.

### `Marketplace "claude-plugins-official" not found`

You ran `/plugin install <plugin>@claude-plugins-official` in a session, and Claude Code reported that it has no marketplace by that name.

The official marketplace isn't registered on this machine yet. Claude Code normally registers it automatically the first time you start an interactive terminal session, so the registration hasn't run if you've only used Claude Code through the VS Code extension. Claude Code also skips or defers the registration in these cases:

* When a policy blocks the source
* When `CLAUDE_CODE_DISABLE_OFFICIAL_MARKETPLACE_AUTOINSTALL` is set
* After a failed attempt that's waiting to retry

Add it, then retry the install:

```text theme={null}
/plugin marketplace add anthropics/claude-plugins-official
```

When the add works, `/plugin marketplace list` shows the marketplace.
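
To see whether the environment variable is a reason for the skipped registration, check it in the shell you start Claude Code from. This sketch uses a hypothetical `autoinstall_status` helper and checks for the value `1`.

```shell theme={null}
# Hypothetical helper: report whether the opt-out variable is set to 1 in this shell.
autoinstall_status() {
  if [ "${CLAUDE_CODE_DISABLE_OFFICIAL_MARKETPLACE_AUTOINSTALL:-}" = "1" ]; then
    echo "variable set to 1"
  else
    echo "variable not set to 1"
  fi
}
```

The check sees only the current shell's environment, so it doesn't tell you whether a policy blocks the source or whether the managed `env` block sets the variable. A machine that started once with the variable set doesn't resume auto-registration after you unset it.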

For any other marketplace name in this message, see [`Marketplace "<name>" not found`](#marketplace-not-found).

The same string also appears in the `/plugin` **Errors** tab, the panel's list of load failures, when a plugin listed in your settings names a marketplace you haven't added.

### `Marketplace "<name>" not found`

You ran `/plugin install` in a session and Claude Code reported that it has no marketplace by that name. You can see this message with forms of the command such as these:

* **`/plugin install <plugin>@<name>`**: the install line, often one someone sent you, names a marketplace you haven't added. The rest of this entry covers finding and adding it.
* **`/plugin install <git address>`, such as `owner/repo`**: [type the command](/docs/en/plugins/install#install-from-a-git-address) while Claude is idle, and omit any username from an `https://` address. Before v2.1.337, you saw this message even when you typed the command. For those versions, see [Add a marketplace and install in one command](/docs/en/plugins/install#add-a-marketplace-and-install-in-one-command).
* **`/plugin install <path>`**: name the plugin and [pass the path with `--marketplace`](/docs/en/plugins/install#add-a-marketplace-and-install-in-one-command).

If the name starts with `claudeai-`, the marketplace is hosted on claude.ai, and you add it by name from your shell with `claude plugin marketplace add --claudeai <name>`. See [Add a marketplace from claude.ai](/docs/en/plugins/install#add-from-claude-ai).

For any other name, an install line names a marketplace but doesn't say where the marketplace is hosted, and Claude Code has no index to look a marketplace name up in. Ask whoever sent the line for the marketplace's source, which is a GitHub `owner/repo`, a git URL, or a path. Then [add the marketplace](/docs/en/plugins/install#add-a-marketplace) and run the install line again.

A marketplace someone sends you is third-party, so [review the plugin before you install it](/docs/en/plugins/security#review-a-plugin-before-you-install).

If you already added the marketplace, check the spelling against `/plugin marketplace list`.

### `Invalid marketplace source format`

You ran `/plugin marketplace add <source>`, `claude plugin marketplace add <source>`, or `claude plugin install <plugin> --marketplace <source>`. Claude Code replied `Invalid marketplace source format` or `That isn't a marketplace source`.

Claude Code accepts a source in one of these forms:

* A GitHub `owner/repo` shorthand
* An `https://` or `http://` URL
* A `user@host:path` SSH URL
* A local path starting with `./`, `../`, `/`, or `~`

A bare name such as `claude-plugins-official` matches none of them. Neither does a bare hostname such as `marketplace.anthropic.com`.
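
The accepted forms can be approximated with shell patterns, which helps when you check a source before passing it along. This is a rough sketch with a hypothetical `classify_source` helper, not Claude Code's own parser, which may apply stricter rules.

```shell theme={null}
# Hypothetical helper: guess which accepted form a source string matches.
# An approximation of the four accepted forms, not Claude Code's parser.
classify_source() {
  case "$1" in
    https://* | http://*) echo "url" ;;
    ./* | ../* | /* | "~"*) echo "path" ;;
    *@*:*) echo "ssh" ;;
    # An extra segment, or a dot before the slash (a hostname), isn't owner/repo
    */*/* | *.*/*) echo "invalid" ;;
    ?*/?*) echo "github" ;;
    *) echo "invalid" ;;
  esac
}

classify_source anthropics/claude-plugins-official  # prints github
classify_source claude-plugins-official             # prints invalid
classify_source marketplace.anthropic.com           # prints invalid
```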

Retype the source in one of the accepted forms:

```text theme={null}
/plugin marketplace add anthropics/claude-plugins-official
```

When the add works, `/plugin marketplace list` shows the marketplace.

### `'<source>' is not a valid GitHub owner/repo shorthand`

You passed a source that contains a slash but isn't `owner/repo`, such as `github.com/owner/repo` or a `gitlab.example.com/group/project` path. Claude Code refused it with this message and a list of accepted forms.

The `owner/repo` shorthand is GitHub-only and has to follow GitHub's naming rules, so a hostname or an extra path segment fails. Pass the source in the form that matches where the marketplace is hosted:

* **A repository on any host**: the full clone URL
* **A hosted `marketplace.json`**: its `https://` URL
* **A local checkout**: `./path` or an absolute path

For example, to add the official marketplace by its clone URL, in a session:

```text theme={null}
/plugin marketplace add https://github.com/anthropics/claude-plugins-official.git
```

When the add works, `/plugin marketplace list` shows the marketplace.
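
A `host/group/project` path usually turns into a clone URL by adding a scheme and a suffix. This sketch uses a hypothetical `to_clone_url` helper and assumes the host serves HTTPS clones at `https://<host>/<path>.git`, so compare the result with the clone URL the host shows.

```shell theme={null}
# Hypothetical helper: turn host/group/project into an HTTPS clone URL.
# Assumption: the host serves clones at https://<host>/<path>.git
to_clone_url() {
  src=${1%/}                                # drop one trailing slash
  printf 'https://%s.git\n' "${src%.git}"   # avoid doubling the .git suffix
}

to_clone_url gitlab.example.com/group/project
# prints https://gitlab.example.com/group/project.git
```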

### `Invalid git URL`

You added a marketplace, installed a plugin, or ran an update from a git address, and the command failed with `Invalid git URL` in its message.

Claude Code checks every git address before running git. It refuses an address whose protocol it doesn't support. It also refuses an address that git could read as naming a different server or folder than the one the address shows.

The text after the address names what to change. Rewrite the address as the message says and run the command again.

A refusal that instead says `is blocked by enterprise policy` comes from your organization's settings. See [Marketplace source is blocked by enterprise policy](#marketplace-source-is-blocked-by-enterprise-policy).

### `Path does not exist: <path>`

You passed a local path to `marketplace add`, and nothing exists at that path. A relative path resolves against your current directory.

Check the resolved path in the message. Then run the command from the directory the relative path starts from, or pass an absolute path to the marketplace directory.

Claude Code accepts a directory that contains `.claude-plugin/marketplace.json`, or a path to a `.json` file. A path to any other file fails with `File path must point to a .json file (marketplace.json)`.
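
You can apply those rules yourself and get an absolute path to pass to `marketplace add`. This is a minimal sketch with a hypothetical `resolve_marketplace` helper. It checks only that the file exists, not that its contents are valid.

```shell theme={null}
# Hypothetical helper: print an absolute path when $1 looks like a usable local source.
resolve_marketplace() {
  if [ -f "$1/.claude-plugin/marketplace.json" ]; then
    # A directory that contains the manifest
    (CDPATH='' cd -- "$1" && pwd)
  elif [ -f "$1" ] && [ "${1%.json}" != "$1" ]; then
    # A file whose name ends in .json
    echo "$(CDPATH='' cd -- "$(dirname -- "$1")" && pwd)/$(basename -- "$1")"
  else
    echo "no marketplace at $1 (relative paths start from $PWD)" >&2
    return 1
  fi
}
```

For example, run `resolve_marketplace ./my-marketplace` and pass the path it prints to `claude plugin marketplace add`.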

### `Marketplace file not found at <path>/.claude-plugin/marketplace.json`

Claude Code cloned or downloaded the marketplace but found no `marketplace.json` at the expected path inside it. The add command reports it as `Failed to add marketplace: Marketplace file not found at ...`.

The default location is `.claude-plugin/marketplace.json` at the repository root, and the [marketplace reference](/docs/en/plugins/marketplace-reference#fields-by-type) lists the accepted locations.

The fix differs for the owner and for everyone else:

* **You own the marketplace**: put the file at that location and re-add the marketplace
* **Someone else hosts it**: ask the owner for the exact source they publish
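
If you own the repository, a file can exist in your working tree without being committed, in which case a fresh clone won't have it. This sketch, with a hypothetical `manifest_committed` helper, checks the default location in the commit you have checked out.

```shell theme={null}
# Hypothetical helper: succeed only if HEAD contains the manifest at the default location.
# $1: path to your local checkout of the marketplace repository
manifest_committed() {
  git -C "$1" cat-file -e HEAD:.claude-plugin/marketplace.json 2>/dev/null
}
```

Run `manifest_committed . && echo committed`. The check reads your local `HEAD`, so push the commit before you re-add the marketplace.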

### `Cannot add marketplace "<name>": Claude Code cannot install plugins from a marketplace with this name`

You added a marketplace, and the [`name`](/docs/en/plugins/marketplace-reference#top-level-fields) in its `marketplace.json` isn't valid as the part after `@` in a [plugin id](/docs/en/plugins/loading#find-where-a-plugin-came-from) such as `my-plugin@my-marketplace`. Claude Code refuses the add and registers nothing.

The rest of the message states the rule for the name. In this example, `_internal` breaks the rule by starting with `_`:

```text theme={null}
Cannot add marketplace "_internal": Claude Code cannot install plugins from a marketplace with this name. Each part of a plugin id (plugin@marketplace) may use only the letters a-z and A-Z, digits, ".", "_" and "-", and must start with a letter or digit. The name is set by "name" in the marketplace's marketplace.json; ask its maintainer to change it.
```

Give the marketplace a name that fits that rule, then add it again:

* **You own the marketplace**: change `name` in `marketplace.json`, for example to `internal-tools`
* **Someone else hosts it**: ask the owner to change the name

Before v2.1.295, Claude Code reported the add in this example as successful.
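
The rule quoted in the message translates to a short regular expression, so you can test a candidate name before you publish it. This sketch uses a hypothetical `valid_id_part` helper and covers only the character rule.

```shell theme={null}
# Hypothetical helper: succeed if $1 starts with a letter or digit and
# uses only letters, digits, ".", "_", and "-".
valid_id_part() {
  # LC_ALL=C keeps the ranges to ASCII letters and digits
  printf '%s\n' "$1" | LC_ALL=C grep -Eq '^[A-Za-z0-9][A-Za-z0-9._-]*$'
}

valid_id_part internal-tools && echo "ok"   # prints ok
valid_id_part _internal || echo "rejected"  # prints rejected
```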

### `Cannot add marketplace "<name>": Claude Code reserves this name and cannot register a marketplace under it`

You added a marketplace, and the [`name`](/docs/en/plugins/marketplace-reference#top-level-fields) in its `marketplace.json` is one of the member names that every JavaScript object has, such as `constructor`, `toString`, or `valueOf`. Claude Code reserves those names, so it refuses the add and registers nothing. [Reserved names](/docs/en/plugins/marketplace-reference#reserved-names) lists them.

In this example, the marketplace is named `constructor`:

```text theme={null}
Cannot add marketplace "constructor": Claude Code reserves this name and cannot register a marketplace under it. The name is set by "name" in the marketplace's marketplace.json; ask its maintainer to change it.
```

If a settings file declares the marketplace under [`extraKnownMarketplaces`](/docs/en/settings-reference#extraknownmarketplaces), Claude Code's attempt to add it at startup fails the same way, and the message appears on the **Errors** tab in `/plugin`.

Give the marketplace another name, then add it again:

* **You own the marketplace**: change `name` in `marketplace.json`
* **Someone else hosts it**: ask the owner to change the name

Before v2.1.296, adding such a marketplace failed with an internal error in place of this message.
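
As a quick pre-check, you can compare a name against the standard members of `Object.prototype`. This sketch uses a hypothetical `is_object_member` helper and assumes the reserved set includes those members. The reserved names reference is the authoritative list.

```shell theme={null}
# Hypothetical helper: succeed if $1 is a standard Object.prototype member name.
# Assumption: these are among the names Claude Code reserves.
# Members that start with "_", such as __proto__, are left out because a
# marketplace name must start with a letter or digit anyway.
is_object_member() {
  case "$1" in
    constructor | toString | valueOf | toLocaleString | \
    hasOwnProperty | isPrototypeOf | propertyIsEnumerable) return 0 ;;
    *) return 1 ;;
  esac
}

is_object_member constructor && echo "pick another name"  # prints pick another name
```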

### `SSH authentication failed` or `HTTPS authentication failed`

You added or updated a marketplace from a git repository, and the clone failed with `Failed to clone marketplace repository:` followed by `SSH authentication failed` or `HTTPS authentication failed`.

First check the repository itself: a misspelled `owner/repo`, a repository that doesn't exist, or a private repository you can't see also ends in this message. Open the repository URL in your browser, or run `git ls-remote <url>` in your terminal, to confirm it exists and you have access.

If the repository is right, the cause is credentials. Claude Code turns off git's prompts and askpass programs, including one set in `GIT_ASKPASS`, and runs SSH in batch mode. When git needs to prompt, the clone's error includes `fatal: Cannot prompt because user interactivity has been disabled`, `terminal prompts disabled`, or `fatal: unable to get password from user`. Only credentials git can get without a prompt or askpass program succeed:

* **SSH**: `ssh -T git@<host>` must succeed without prompting for a passphrase, and the host must already be in `known_hosts`
* **HTTPS**: your credential helper must hold a token for the host. For GitHub, run `gh auth login` and `gh auth setup-git`. For another host, store a personal access token in your git credential helper. To test, unset `GIT_ASKPASS` in your terminal and run `git -c core.askPass= ls-remote <url>`.

Once the check for your protocol succeeds without a prompt, run the add or update again.
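
One way to test either protocol is to run git with prompts turned off. This sketch uses a hypothetical `check_git_access` helper. The settings it uses are an assumption that approximates the behavior described here, not necessarily the exact ones Claude Code passes.

```shell theme={null}
# Hypothetical helper: succeed only if git can read $1 without any prompt.
# Assumption: these settings approximate Claude Code's non-interactive clone.
check_git_access() {
  (
    # The subshell keeps these changes out of your interactive shell
    unset GIT_ASKPASS SSH_ASKPASS
    export GIT_TERMINAL_PROMPT=0    # git won't prompt on the terminal
    export GCM_INTERACTIVE=false    # Git Credential Manager won't prompt
    export GIT_SSH_COMMAND='ssh -o BatchMode=yes -o StrictHostKeyChecking=yes'
    git -c core.askPass= ls-remote "$1" HEAD >/dev/null
  )
}
```

Run `check_git_access <url> && echo reachable` with the same SSH or HTTPS URL you add the marketplace from.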

By default, Claude Code clones a GitHub `owner/repo` marketplace over SSH when an SSH key for GitHub looks configured, and falls back to HTTPS when the clone fails. To skip the SSH attempt, set `CLAUDE_CODE_PLUGIN_PREFER_HTTPS=1`.

If a plugin clone fails with `The retry over SSH failed too`, also make these checks, then run `claude plugin install` in your shell again:

* Check that this machine can reach `github.com`.
* Check that the repository and `ref` in the plugin's marketplace entry exist. If either is missing, ask the marketplace's owner to fix the entry, then [refresh the catalog](#the-message-ends-with-a-refresh-hint) before you retry.
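
Both checks can come from one `git ls-remote` call, because `--exit-code` makes it exit with status 2 when the repository answers but no ref matches. This sketch uses a hypothetical `check_ref` helper and assumes the `ref` is a branch or tag name, since `ls-remote` doesn't look up commit hashes.

```shell theme={null}
# Hypothetical helper: tell a missing ref apart from an unreachable repository.
# $1: repository URL, $2: branch or tag name (assumed not to be a commit hash)
check_ref() {
  rc=0
  GIT_TERMINAL_PROMPT=0 git ls-remote --exit-code "$1" "$2" >/dev/null || rc=$?
  case "$rc" in
    0) echo "ref found" ;;
    2) echo "repository reachable, ref missing" ;;
    *) echo "repository missing or unreachable" ;;
  esac
}
```

For example, run `check_ref https://github.com/<owner>/<repo>.git <ref>` with the values from the marketplace entry.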

### `Fetching the marketplace from GitHub failed on both attempts`

If you add or update a marketplace and see this message, the full output shows two errors, labeled `SSH` and `HTTPS`. If you've added an SSH key to your GitHub account, fix the SSH error. Otherwise, fix the HTTPS error. If the clone failed on credentials, see [the SSH and HTTPS authentication errors](#ssh-authentication-failed-or-https-authentication-failed).

### `SSH host key is not in your known_hosts file`

You added a marketplace over SSH from a host you've never connected to, and the clone failed with this line and an `ssh -T git@<host>` hint. For a host whose key changed, the message is `SSH host key has changed` with an `ssh-keygen -R <host>` hint instead.

Claude Code clones with `StrictHostKeyChecking=yes`, so it refuses a host whose key you haven't accepted yet rather than accepting the key automatically. Connect once from your terminal to accept the fingerprint, then retry:

```shell theme={null}
ssh -T git@github.com
```

For a public repository, add the marketplace by its `https://` URL instead to avoid SSH entirely.
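
To see whether a host already has an entry without connecting to it, you can search `known_hosts` with OpenSSH's `ssh-keygen -F`. This sketch uses a hypothetical `host_key_status` helper and assumes the default `~/.ssh/known_hosts` file and the default SSH port.

```shell theme={null}
# Hypothetical helper: report whether known_hosts has an entry for $1.
# Assumption: the default ~/.ssh/known_hosts file and port 22.
host_key_status() {
  if ssh-keygen -F "$1" >/dev/null 2>&1; then
    echo "known"
  else
    echo "unknown: run ssh -T git@$1 once to accept the key"
  fi
}
```

A result of `known` means only that an entry exists. It doesn't confirm that the stored key still matches the server.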

### `Command 'git' not found or is in an unsafe location`

On Windows, you added a marketplace and Claude Code reported `Failed to clone marketplace repository: Command 'git' not found or is in an unsafe location (current directory)`.

Claude Code looks for `git` on your `PATH` and refuses to run one found only in the current directory. To fix it, install Git and retry:

1. Install Git for Windows so that `git` is on your `PATH`.
2. Open a new terminal so the updated `PATH` applies.
3. Confirm `git --version` prints a version.
4. Run the `marketplace add` command again.

### `Git clone timed out after 120s`

You added or updated a marketplace, and it failed with `Git clone timed out after 120s`, followed by a hint to set `CLAUDE_CODE_PLUGIN_GIT_TIMEOUT_MS`.

By default, Claude Code allows 120 seconds to clone a marketplace or to re-clone it for an update. For a large repository or a slow connection, raise the limit. The value is in milliseconds:

> [tab] Bash or Zsh
>
> ```bash theme={null}
> export CLAUDE_CODE_PLUGIN_GIT_TIMEOUT_MS=300000
> ```

> [tab] PowerShell
>
> ```powershell theme={null}
> $env:CLAUDE_CODE_PLUGIN_GIT_TIMEOUT_MS = "300000"
> ```

Then retry in the same shell.
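
To raise the limit for one command instead of the whole shell, you can set the variable inline. This sketch uses a hypothetical `add_with_timeout` helper that takes seconds and converts them, so `300` becomes `300000`.

```shell theme={null}
# Hypothetical helper: add a marketplace with a longer clone limit for this call only.
# $1: limit in seconds, $2: marketplace source
add_with_timeout() {
  # The variable expects milliseconds, so multiply by 1000
  CLAUDE_CODE_PLUGIN_GIT_TIMEOUT_MS=$(($1 * 1000)) claude plugin marketplace add "$2"
}
```

For example, `add_with_timeout 300 <source>` allows five minutes.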

If the repository is a monorepo, limit the checkout to the directories you name with `claude plugin marketplace add <source> --sparse <paths>`.

If the repository has large git submodules, update Claude Code. On v2.1.295 and later, Claude Code fetches only the [submodules that hold plugin files](/docs/en/plugins/marketplace-reference#git-submodules-in-the-marketplace-repository). Earlier versions fetch every submodule, which can use up the 120 seconds on its own.

### Marketplace updates keep failing offline

You work in an environment where the marketplace's git host is unreachable, and every session repeats a failed refresh in the background. Your existing checkout of the marketplace stays in place.

When a marketplace has [auto-update on](/docs/en/plugins/loading#which-marketplaces-and-plugins-auto-update), Claude Code checks its git host for new commits in the background every session. When that check can't reach the host, Claude Code tries to clone the marketplace again, and while you're offline that clone fails too.

Set this variable to skip the re-clone attempt and keep using the existing checkout when the check can't reach the host:

> [tab] Bash or Zsh
>
> ```bash theme={null}
> export CLAUDE_CODE_PLUGIN_KEEP_MARKETPLACE_ON_FAILURE=1
> ```

> [tab] PowerShell
>
> ```powershell theme={null}
> $env:CLAUDE_CODE_PLUGIN_KEEP_MARKETPLACE_ON_FAILURE = "1"
> ```

With the variable set, Claude Code skips the re-clone only for a checkout that already contains `.claude-plugin/marketplace.json`. A marketplace that was never cloned or whose clone stopped partway still gets the clone attempt, so add it once while online.
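
The decision depends on two conditions, sketched here so you can predict the outcome for a given checkout. `offline_action` is a hypothetical helper, not Claude Code's implementation, and it assumes the host is unreachable and the variable's value is `1`.

```shell theme={null}
# Hypothetical helper: predict what happens when the update check can't reach the host.
# $1: directory of the existing marketplace checkout
offline_action() {
  # Assumption: the variable is enabled with the value 1
  if [ "${CLAUDE_CODE_PLUGIN_KEEP_MARKETPLACE_ON_FAILURE:-}" = "1" ] &&
     [ -f "$1/.claude-plugin/marketplace.json" ]; then
    echo "skip re-clone"
  else
    echo "attempt clone"
  fi
}
```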

For a fully offline deployment, pre-populate the plugins directory at image build time with `CLAUDE_CODE_PLUGIN_SEED_DIR` instead, following [Seed containers and CI](/docs/en/plugins/org#seed-containers-and-ci).

### Marketplace add fails on a GitHub Enterprise Server host

You added a marketplace from a GitHub Enterprise Server (GHES) URL and got a policy error, or you added it from claude.ai and got a GitHub access error.

Both cases are on the GHES page:

* [A policy error](/docs/en/github-enterprise-server#marketplace-add-fails-with-a-policy-error) means your organization restricted marketplace sources and an admin needs to add a `hostPattern` for the host
* [A GitHub access error on claude.ai](/docs/en/github-enterprise-server#marketplace-add-on-claude-ai-fails-with-a-github-access-error) means your own GitHub Enterprise account isn't connected yet

## Install a plugin

You added a marketplace and ran an install, and the install stopped with a message instead of installing anything. These entries cover those messages. They also cover the related messages that appear later in the `/plugin` **Errors** tab, or as an empty **Discover** tab, when a plugin or its marketplace can't be found, read, or trusted.

### `Plugin "<name>" not found in marketplace "<marketplace>"`

You ran `/plugin install <name>@<marketplace>` or `claude plugin install <name>@<marketplace>`, and the plugin name isn't in the copy of that marketplace's catalog on your machine.

You can also see this message when you haven't added the marketplace. If the message says so, follow the step it gives. Otherwise, if `claude plugin marketplace update <marketplace>` in your shell prints `Marketplace '<marketplace>' not found`, [add the marketplace](/docs/en/plugins/install#add-a-marketplace) first.

#### `not found in marketplace` with a refresh hint

The hint reads `Your local copy may be out of date — try claude plugin marketplace update <marketplace>` or `The marketplace couldn't be refreshed (...)`. Claude Code didn't refresh the marketplace before the lookup, such as when you're offline, so your copy of the catalog may be stale. Refresh with the marketplace's name, then install again:

```text theme={null}
/plugin marketplace update <marketplace>
```

In a terminal, `claude plugin marketplace update` prints `Updated marketplace: <name>`, and `/plugin marketplace update` shows `✔ Updated 1 marketplace`. If the retried install prints the same message, check the name as [`not found in marketplace` with no hint](#the-message-has-no-hint) describes. [When Claude Code refreshes a marketplace before an install](/docs/en/plugins/loading#when-claude-code-refreshes-a-marketplace-before-an-install) lists the other cases where the refresh doesn't run.
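
From your shell, the refresh and the retry can run as one step, with the marketplace name taken from the plugin id. This sketch uses a hypothetical `refresh_and_install` helper and assumes a failed update exits non-zero.

```shell theme={null}
# Hypothetical helper: refresh the catalog, then retry the install.
# $1: plugin id in <name>@<marketplace> form
refresh_and_install() {
  marketplace=${1##*@}   # everything after the last @
  # Assumes a failed update exits non-zero, so && skips the install
  claude plugin marketplace update "$marketplace" && claude plugin install "$1"
}
```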

#### `not found in marketplace` with no hint

The name is the likeliest problem. Open `/plugin`, go to **Discover**, and copy the name from the list.

Before v2.1.232, Claude Code refreshed the named marketplace only after the lookup missed, and only when auto-update was on for it.

### `Plugin "<name>" not found in any marketplace`

You ran `/plugin install <name>` with no `@marketplace`, and no registered marketplace has that plugin. `claude plugin install <name>` reports `Plugin "<name>" not found in any configured marketplace`.

Without a marketplace name, `claude plugin install` searches the catalogs it already has and doesn't refresh them first, and `/plugin install` refreshes only marketplaces that have auto-update on. Name the marketplace, and Claude Code refreshes it before looking the plugin up:

```text theme={null}
/plugin install <name>@<marketplace>
```

If you don't know which marketplace lists the plugin, run `/plugin marketplace list` for the marketplaces you have, and browse **Discover** in `/plugin` for the plugin name.

### `Plugin '<name>@<marketplace>' is already installed globally`

You ran `/plugin install` for a plugin that's already installed at user scope or by managed settings, and Claude Code refused with this message. If you typed the plugin name without `@<marketplace>`, the message omits `globally`.

The plugin is already available in every project, so there's nothing to add. To change its [scope](/docs/en/plugins/install), enable or disable it, or configure it, open `/plugin` and go to **Installed**.

A plugin installed only at project or local scope doesn't trigger this message. Claude Code lets you install it at user scope as well, so it's available in other projects.

`claude plugin install` in your shell prints a different message. For a plugin already installed at the target scope, it prints `Plugin "<name>@<marketplace>" is already installed (scope: user)` and exits 0. If its cache directory is missing, the same command re-downloads it.
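
Because an already installed plugin exits 0, a setup script can run the install every time without checking first. This sketch uses a hypothetical `ensure_plugins` helper and assumes a real install failure exits non-zero.

```shell theme={null}
# Hypothetical helper: install each plugin id, tolerating ones already installed.
ensure_plugins() {
  failed=0
  for id in "$@"; do
    # "already installed" exits 0; a real failure is assumed to exit non-zero
    claude plugin install "$id" || { echo "failed: $id" >&2; failed=1; }
  done
  return "$failed"
}
```

The loop continues past a failure, so one bad id doesn't block the rest.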

### `"<plugin>" was not installed: it would share its folder with "<other>"`

You installed a plugin through `claude plugin install`, `/plugin`, or an install suggestion in a session, and Claude Code refused it with this line, or with `would share its saved data with`.

The refused plugin's id and an installed plugin's id map to the same folder on disk, because they're identical once `.` and `@` are replaced with `-`. On macOS and Windows, ids that differ only in letter case map to the same folder too. Installing both would put one plugin's files in the other's folder, so Claude Code refuses and the installed plugin keeps its files.
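
To check whether two ids collide, you can apply the same substitution to both and compare. This sketch uses a hypothetical `folder_key` helper and hypothetical plugin ids. It always ignores case, which matches macOS and Windows, and the key isn't meant to be the real folder name.

```shell theme={null}
# Hypothetical helper: normalize an id so that colliding ids produce the same key.
folder_key() {
  # Replace . and @ with -, then lowercase as on macOS and Windows
  printf '%s\n' "$1" | sed 's/[.@]/-/g' | tr '[:upper:]' '[:lower:]'
}

# Hypothetical ids that collide
folder_key my.plugin@tools   # prints my-plugin-tools
folder_key My-Plugin@tools   # prints my-plugin-tools
```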

The fix depends on where the other id comes from:

* **The other plugin is installed**: the message says `Only one of the two can be installed.` and names the `claude plugin uninstall` command, or the uninstall step in `/plugin`, that removes the other plugin. Run it, then install again. For what the uninstall removes, see [What an uninstall deletes and keeps](/docs/en/plugins/cli-reference#what-an-uninstall-deletes-and-keeps).
* **Both ids arrive in one install**, such as a plugin and a dependency it needs: no install order helps. Only a maintainer of the marketplace that lists the two plugins can fix it, by renaming one of them. When the two come from different marketplaces, a maintainer of either one can.

### `This plugin uses a source type your Claude Code version does not support`

You installed a plugin whose marketplace entry uses a source type this version of Claude Code can't fetch, and Claude Code stopped with this message and `Update Claude Code and try again.`

Update Claude Code, then retry the install. Source types are on the [marketplace reference](/docs/en/plugins/marketplace-reference#plugin-sources).

### `Plugin archive integrity check failed`

You installed a plugin that's distributed as a zip archive, and Claude Code refused it with this line and `The archive was not installed.`

The plugin's marketplace entry uses an [`archive` source](/docs/en/plugins/marketplace-reference#archive-plugin-source) with a `sha256` pin, and the digest of the downloaded file doesn't match the pin. Claude Code refuses the install, so nothing changes in the plugin cache. The mismatch has three possible causes:

* The file at the URL changed after the author computed the pin
* The author entered the wrong digest in the marketplace entry
* The URL serves a different file than the author pinned

The full message looks like this:

```text theme={null}
Plugin archive integrity check failed for https://artifacts.example.com/claude-plugins/my-plugin.zip: expected sha256 6bfa50e3d2e00c052b46abe51fff89346ac803e45771f76dcf6df1ab74cca5e1, got ac52220c0914ef8ca6a602e4a7362f88d30fb021110f72a6d15b68c3fe7df2b7. The archive was not installed. Verify the sha256 in the marketplace entry, or that the URL serves the intended file.
```

The fix differs for the publisher and the installer:

* **You publish the plugin**: confirm the URL serves the file you intended, then recompute its digest and update the `sha256` value in the marketplace entry. Use `shasum -a 256 my-plugin.zip`, or `Get-FileHash -Algorithm SHA256 my-plugin.zip` in PowerShell
* **You install the plugin**: run `/plugin marketplace update <name>` in a session to refresh the catalog in case the entry was corrected, then retry the install. If the digests still disagree after the refresh, ask the marketplace owner which file they pinned before installing
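
Either side can compare a downloaded archive with the pin directly. This sketch uses hypothetical `sha256_of` and `verify_pin` helpers and assumes `shasum` or `sha256sum` is installed.

```shell theme={null}
# Hypothetical helper: print a file's SHA-256 digest with whichever tool exists.
sha256_of() {
  if command -v shasum >/dev/null 2>&1; then
    shasum -a 256 "$1"
  else
    sha256sum "$1"
  fi | cut -d ' ' -f 1
}

# Hypothetical helper: compare a file ($1) with the pinned digest ($2).
verify_pin() {
  # Lowercase the pin, since Get-FileHash prints uppercase hex
  expected=$(printf '%s' "$2" | tr '[:upper:]' '[:lower:]')
  actual=$(sha256_of "$1")
  if [ "$actual" = "$expected" ]; then
    echo "match"
  else
    echo "mismatch: got $actual"
    return 1
  fi
}
```

Download the file from the URL in the entry, for example with `curl -fsSL -o my-plugin.zip <url>`, then run `verify_pin my-plugin.zip <sha256>`. Hashing the downloaded file rather than your local build catches a URL that serves a different file.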

### `An npm plugin source must name a registry package`

A plugin whose marketplace entry uses an [`npm` source](/docs/en/plugins/marketplace-reference#npm-plugin-source) failed to install, update, or load, and the message includes this sentence. Claude Code checked the entry's `package` value before fetching anything and refused it. The message names the value and the reason:

```text theme={null}
"github:acme/formatter" was not installed: it is not an http or https link. An npm plugin source must name a registry package (name or name@version) or link to a tarball file. For a plugin in a git repository, use a "github", "url" or "git-subdir" source.
```

The marketplace's owner has to change the entry:

* **If that's you**: change `package` to a value the [npm plugin source reference](/docs/en/plugins/marketplace-reference#npm-plugin-source) accepts, or switch the entry to a `github`, `url`, or `git-subdir` source
* **If it isn't you**: report the message to the marketplace owner
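
As the owner, you can screen a `package` value against the forms the message names. This is a loose sketch with a hypothetical `npm_package_kind` helper and a simplified name pattern. The npm plugin source reference has the actual rules.

```shell theme={null}
# Hypothetical helper: guess whether $1 is a registry package or a link.
npm_package_kind() {
  case "$1" in
    # A link still has to point to a tarball file; this doesn't check that
    http://* | https://*) echo "link"; return 0 ;;
  esac
  # Simplified pattern (an assumption): optional @scope/, a name, optional @version
  if printf '%s\n' "$1" |
     LC_ALL=C grep -Eq '^(@[a-z0-9._-]+/)?[a-z0-9._-]+(@[^/:]+)?$'; then
    echo "registry"
  else
    echo "refused"
  fi
}

npm_package_kind github:acme/formatter   # prints refused
npm_package_kind @acme/formatter@1.2.0   # prints registry (hypothetical package)
```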

### `Marketplace "<name>" is registered from an untrusted source`

A marketplace you added earlier stopped loading, and so did its plugins. Running `claude plugin marketplace update <name>` in your shell prints this line.

The marketplace is registered under a name that is [reserved for official Anthropic marketplaces](/docs/en/plugins/marketplace-reference#reserved-names), but its registered source isn't an `anthropics` GitHub repository. Reserved names are re-checked every time a marketplace loads or refreshes, so the marketplace and the plugins installed from it stop loading.

The full message names the reserved name and the fix:

```text theme={null}
Marketplace "claude-community" is registered from an untrusted source: The name 'claude-community' is reserved for official Anthropic marketplaces. Only repositories from 'github.com/anthropics/' can use this name. To fix it, remove the marketplace and re-add it from the official source.
```

For a source other than GitHub or Git, such as a local directory, the reserved-name sentence ends with `can only be used with GitHub sources from the 'anthropics' organization`.

The fix differs for users and publishers:

* **You use the marketplace**: in your shell, run `claude plugin marketplace remove <name>`, then add the marketplace again from the official `github.com/anthropics` repository
* **You publish a third-party marketplace that used the name before it became reserved**: rename it and ask users to re-add it from your source
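
Removing a marketplace uninstalls its plugins, so note which ones you use before you start. The remove, add, and reinstall steps can be sketched as a hypothetical `readd_marketplace` helper, assuming the new source registers under the same name and each command exits non-zero on failure.

```shell theme={null}
# Hypothetical helper: remove a marketplace, add it from a new source, reinstall plugins.
# $1: marketplace name, $2: new source, remaining arguments: plugin names
readd_marketplace() {
  name=$1
  src=$2
  shift 2
  claude plugin marketplace remove "$name" || return 1
  claude plugin marketplace add "$src" || return 1
  for plugin in "$@"; do
    # Assumption: the new source registers under the same marketplace name
    claude plugin install "$plugin@$name" || return 1
  done
}
```

For example, run `readd_marketplace <name> anthropics/<repo> <plugin>`.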

`claude plugin marketplace add` runs the same check, and refuses a reserved name with `Failed to add marketplace:` followed by the same reserved-name sentence.

Before v2.1.205, Claude Code checked the name only when you added the marketplace, so an entry registered before its name became reserved kept loading.

### `Marketplace "<name>" is added but ignored`

The marketplace has an entry in `~/.claude/plugins/known_marketplaces.json`, but the entry failed a check Claude Code runs every time it reads that file, so the marketplace and the plugins installed from it stop loading. In your shell, `claude plugin list` reports each affected plugin with a line that names the reason and the fix:

```text theme={null}
Marketplace team-tools is added but ignored. Its location is on a network drive, has "." or ".." in its path, or couldn't be checked. Re-add the marketplace (one added from a folder or file must be re-added from a copy on this computer), or, to trust a folder on a network drive, declare it under extraKnownMarketplaces in user or managed settings.
```

In a session, the `/plugin` **Errors** tab puts the marketplace name in quotation marks, ends the line after the reason, and shows the fix on the line under it.

The sentence after `is added but ignored` names the check the entry failed:

* `Its location is on a network drive, has "." or ".." in its path, or couldn't be checked`, or the same sentence about `The folder or file it was added from`: the marketplace's directory, or the local path it was added from, is on a network location, has a `.` or `..` segment in its path, or couldn't be checked
* `Its git URL can't be used: <reason>` or `Its URL can't be read as an https:// or http:// address`: the entry's recorded source URL is one Claude Code refuses to clone or fetch from
* `Its source doesn't match its extraKnownMarketplaces entry in user or managed settings`: the entry doesn't match the [`extraKnownMarketplaces`](/docs/en/settings-reference#extraknownmarketplaces) declaration of the same name

When `(see the debug log)` follows `is added but ignored` in place of a reason, Claude Code refuses the marketplace's name, such as [another spelling of a reserved name](/docs/en/errors#marketplace-name-is-another-spelling-of-a-reserved-name). The [debug log](/docs/en/debug-your-config) names the entry.

**What to do:**

* Follow the fix in the message. In your shell, run `claude plugin marketplace remove <name>`, then add the marketplace again from a supported source or a local path and reinstall its plugins, which the remove command uninstalls
* To keep a marketplace on a network location, declare it under [`extraKnownMarketplaces`](/docs/en/settings-reference#extraknownmarketplaces) in your user or managed settings; a declaration in a repository's `.claude/settings.json` or `.claude/settings.local.json` doesn't count
* For a source that differs from its settings declaration, re-add the marketplace from the declared source or change the declaration. `claude plugin marketplace add` refuses the same mismatch; see [the matching `Cannot add marketplace` entry](#cannot-add-marketplace-source-doesnt-match)
* For a refused name, remove the marketplace, using the command after `Remove it:` when the line gives one; adding it again under the same name is refused again
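
The remove, re-add, and reinstall steps for a marketplace in a local folder might look like this sketch. The `readd_local` function name is hypothetical. It assumes the local copy keeps the same marketplace name and that the default install scope is the one you want.

```shell theme={null}
# Hypothetical helper: readd_local <name> <directory> [plugin...]
readd_local() {
  name=$1
  # pwd -P prints an absolute path with no "." or ".." segments.
  dir=$(cd "$2" && pwd -P) || return 1
  shift 2
  claude plugin marketplace remove "$name" || return 1
  claude plugin marketplace add "$dir" || return 1
  # The remove command uninstalled these plugins, so install each one again.
  # Assumption: the marketplace in "$dir" is still called "$name".
  for plugin in "$@"; do
    claude plugin install "$plugin@$name" || return 1
  done
}
```

For example, `readd_local team-tools ~/team-tools formatter` re-adds the marketplace from a copy on this computer and reinstalls one plugin. Resolving the path doesn't help when the folder itself is on a network drive.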

Before v2.1.286, whatever the reason, `claude plugin list` reported such a marketplace as `Marketplace <name> not found`, and the `/plugin` **Errors** tab reported it as `Marketplace "<name>" is registered but was refused (see the debug log)`. The reason appeared only in the debug log. In v2.1.286, the reason and fix sentences used different wording, such as `Its recorded location is network-shaped or unclassifiable (never probed)`.

### `Marketplace "<name>", which managed settings declare, stands from another source and cannot be taken back while its declared source is unreachable`

Claude Code hasn't replaced your marketplace with the one your organization declares, because it couldn't reach the declared source.

To let Claude Code replace your marketplace, restore your access to the declared source, then start a new interactive session. If you don't know what the declared source is, ask your administrator.

### `The list of installed plugins (installed_plugins.json) could not be read, so marketplace "<name>", which managed settings declare, cannot be taken back from another source`

Before Claude Code replaces your marketplace with the one your organization declares, it reads [`installed_plugins.json`](/docs/en/plugins/loading#find-plugins-on-disk), and that read failed.

Run `claude plugin list` in your shell. If it reports [a record that this version of Claude Code can't read](#installed-plugins-json-holds-a-record-this-version-cannot-read), follow that entry's steps. Otherwise, make `~/.claude/plugins/installed_plugins.json` readable again, for example by fixing its JSON or restoring it from your own backup. After either fix, start a new interactive session so Claude Code can replace your marketplace.
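
To tell a permissions problem from a JSON problem, a check like this sketch can help. The `check_installed_list` function name is hypothetical, and it assumes `python3` is on your `PATH`. It checks syntax only, not whether this version of Claude Code understands each record.

```shell theme={null}
# Hypothetical helper: check_installed_list [file]
check_installed_list() {
  file=${1:-"$HOME/.claude/plugins/installed_plugins.json"}
  if [ ! -r "$file" ]; then
    echo "missing or not readable: $file"
    return 1
  fi
  # Assumption: python3 is installed. On a syntax error, json.tool prints
  # the line and column to stderr and exits non-zero.
  python3 -m json.tool "$file" > /dev/null || return 1
  echo "valid JSON: $file"
}
```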

### `Plugin <name> has a corrupt manifest file` or `has an invalid manifest file`

Claude Code fetched the plugin, then failed to read its `.claude-plugin/plugin.json`. In the shell, the `<name>` in this line can be a temporary directory name; the `Failed to install plugin "<name>@<marketplace>"` prefix carries the plugin's real name. The wording says which check failed:

* **`corrupt manifest file`, followed by `JSON parse error:`**: the file isn't valid JSON
* **`invalid manifest file`, followed by `Validation errors:`**: the file parses but fails the schema, such as `name: Invalid input` for a missing required field

`claude plugin install` reports either as `Failed to install plugin "<name>@<marketplace>":` and exits with code 1.

The plugin's author has to fix the file, and the plugin can't be installed until then:

* **If that's you**: run `claude plugin validate <plugin-directory>` in your shell to see the same error with the offending path, then fix the file
* **If it isn't you**: report the message to the marketplace owner
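
If you maintain several plugins in one folder, you can validate them all before publishing. This is a minimal sketch: the `validate_all` function name is hypothetical, and it assumes `claude plugin validate` exits with a non-zero code when validation fails.

```shell theme={null}
# Hypothetical helper: validate_all <folder-of-plugins>
validate_all() {
  failed=0
  for dir in "$1"/*/; do
    # Skip subdirectories that have no manifest.
    [ -f "${dir}.claude-plugin/plugin.json" ] || continue
    # Assumption: validate exits non-zero on failure. Keep going so that
    # every broken manifest is reported in one run.
    claude plugin validate "$dir" || failed=1
  done
  return "$failed"
}
```

For example, run `validate_all ./plugins` from the marketplace's root.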

### `Plugin directory not found at path: <path>`

The **Errors** tab in `/plugin` shows this when a marketplace lists an enabled plugin by a relative path, such as `./plugins/my-plugin`, and no directory exists at that path inside the marketplace. If you maintain the marketplace, correct the entry's `source` path or restore the folder. Otherwise, report the message to the marketplace owner.
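
As a maintainer, you can list every relative `source` that points at a missing folder. In this sketch, the `check_sources` function name is hypothetical. It assumes the catalog is at `.claude-plugin/marketplace.json` and that relative paths resolve from the marketplace's root. It matches text instead of parsing JSON.

```shell theme={null}
# Hypothetical helper: check_sources <marketplace-root>
check_sources() {
  # Assumption: the catalog lives at .claude-plugin/marketplace.json.
  # Pick out "source" values that start with ./ and keep only the path.
  grep -o '"source" *: *"\./[^"]*"' "$1/.claude-plugin/marketplace.json" |
    cut -d'"' -f4 |
    while read -r rel; do
      # Print only the paths with no directory behind them.
      [ -d "$1/$rel" ] || echo "missing: $rel"
    done
}
```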

`Marketplace directory not found at path: <path>` means the marketplace's own directory is missing instead. For a marketplace you added from a local path, that directory moved or was deleted. Restore it, or remove the marketplace and add it again from its new location.

### `No plugins yet` or `No marketplaces configured`

You opened `/plugin` and the **Discover** tab is empty, or `claude plugin marketplace list` printed `No marketplaces configured`.

No marketplace is registered, so there's no catalog to show. In a session, add the official marketplace, `anthropics/claude-plugins-official`:

```text theme={null}
/plugin marketplace add anthropics/claude-plugins-official
```

When the add works, **Discover** lists the marketplace's plugins.

### `Marketplace "<name>" is already added from a different source`

You named a new marketplace source with [`--marketplace <source>` on the install command](/docs/en/plugins/install#add-a-marketplace-and-install-in-one-command), in a session or from your shell. The catalog Claude Code fetched from that source has the same name as a marketplace you already added from a different source. Claude Code keeps the existing marketplace instead of replacing it, and the plugin isn't installed.

The full message looks like this:

```text theme={null}
Marketplace "acme-tools" is already added from a different source (github:acme/plugins). To use this source instead, remove that marketplace first with /plugin marketplace remove acme-tools.
```

Choose which source you want:

* **The marketplace you already added**: install from it by name with `/plugin install <plugin>@<name>`
* **The new source**: run `/plugin marketplace remove <name>`, then retry the install

### `Cannot add marketplace "<name>": its source doesn't match its extraKnownMarketplaces entry in user or managed settings`

You added a marketplace, and the `name` in its `marketplace.json` already has an [`extraKnownMarketplaces`](/docs/en/settings-reference#extraknownmarketplaces) entry in your user settings or managed settings. The source you gave differs from the one that entry lists, so Claude Code refuses the add and registers nothing.

Two sources match when they have the same type and the same value in every field. An entry that sets a `ref` you didn't pass counts as different. A `github` entry also counts as different when you gave the repository as an `https://github.com/` URL, because Claude Code records that URL as a [`git` source](/docs/en/plugins/marketplace-reference#marketplace-sources). Do one of these:

* **Use the declared source**: Claude Code [registers marketplaces declared in settings](/docs/en/settings-reference#extraknownmarketplaces) on its own, so first run `/plugin marketplace list` in a session. If the list shows the name, the marketplace is already registered and there's nothing to add.

  If the list doesn't show it, add it with the source typed the way the entry writes it. For an entry whose `source` object is `{ "source": "github", "repo": "acme-corp/claude-plugins", "ref": "v1.2.0" }`, run this:

  ```text theme={null}
  /plugin marketplace add acme-corp/claude-plugins#v1.2.0
  ```

* **Use the new source**: edit or remove the `extraKnownMarketplaces` entry, then add the marketplace again. If managed settings declare it, ask your administrator

Before v2.1.287, the message read `Cannot add marketplace "<name>": its network source differs from the one declared for it in settings (kind, target, or a fetch-shaping field such as headers / ref / path / sparsePaths)`.

### `SSH not configured, cloning via HTTPS`

If the command you ran succeeded, ignore this notice. If it failed on a private repository, [set up a git credential helper](#ssh-authentication-failed-or-https-authentication-failed) that stores a token for `https://github.com`.

If you later see an SSH error when you install or update a plugin, such as from `/plugin`, set `CLAUDE_CODE_PLUGIN_PREFER_HTTPS=1` in the shell you start Claude Code from.
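
A minimal sketch, assuming a POSIX shell such as bash or zsh:

```shell theme={null}
# Assumption: a POSIX shell. export passes the variable to programs
# started from this shell, including claude.
export CLAUDE_CODE_PLUGIN_PREFER_HTTPS=1
```

Then start `claude` from that shell. To keep the setting in new terminals, add the line to your shell's startup file.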

### `Couldn't install: <plugin> (<reason>)` or `Failed to install: <plugin> (<reason>)`

You selected plugins to install in the `/plugin` menu, none of them installed, and the menu closed with this summary of what failed.

Some reasons, such as git's output after a failed clone, show only their first line. When such a reason was shortened, the summary ends with `Installing a plugin from its details (Enter) in /plugin shows its full error.`

What to do depends on whether the summary shortened the reason:

* **The reason is complete**: fix what the reason in parentheses names
* **The reason was shortened**: run `/plugin`, select the plugin on the **Discover** tab, and press **Enter** to install it from its details. If the install fails there, the details view shows the whole error

### `Could not move the new copy of this plugin version into <path>`

When you install a plugin, Claude Code downloads a fresh copy of its files and moves it into that version's folder in the [plugin cache](/docs/en/plugins/loading#find-plugins-on-disk). This message means the move failed, usually because another program was using the folder while the install ran. The file-system code appears in parentheses:

```text theme={null}
Could not move the new copy of this plugin version into /home/user/.claude/plugins/cache/acme-tools/formatter/1.2.0: the new copy or the version folder stayed busy while the install ran (ENOTEMPTY) — usually a scanner still reading the freshly downloaded files, another program using that folder, or another process re-creating it. The previously installed copy was moved back. Run the install again once other Claude Code sessions or programs using that folder have finished.
```

The message says what happened to the copy that was installed before, which tells you whether the plugin still works:

* `The previously installed copy was moved back`: the version you had is still installed
* `had to be removed first`, `was not moved back`, or `could not be moved back`: that plugin version isn't installed until an install succeeds
* No such sentence: there was no earlier copy, so the version isn't installed yet

On Windows, when another program holds the installed copy itself, the message instead says that copy `could not be replaced` and that `It was not replaced and the new copy was discarded`, so the version you had is still installed.

A `Left on disk` list names set-aside folders inside the cache. A later install of that version or a plugin cache cleanup removes them, so you don't need to delete them.

To fix the install:

* Close other Claude Code sessions, editors, and terminals that are using the plugin's folder under `~/.claude/plugins/cache`, then run the install again
* When the message says to check the plugin cache folder's permissions, restore your write permission on the folder it names and free disk space, then run the install again
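
On macOS or Linux, a sketch like this one can check both causes at once. The `inspect_cache_dir` function name is hypothetical, and the open-file listing runs only if `lsof` is installed.

```shell theme={null}
# Hypothetical helper: inspect_cache_dir <folder>
inspect_cache_dir() {
  # Write permission on the folder.
  if [ -w "$1" ]; then echo "writable: $1"; else echo "not writable: $1"; fi
  # Free space on the file system that holds the folder.
  df -h "$1"
  # Processes with files open under the folder. Assumption: lsof may be
  # absent. Its exit code is ignored because finding nothing isn't an error here.
  if command -v lsof > /dev/null; then
    lsof +D "$1" 2> /dev/null || true
  fi
}
```

For the message above, you would run `inspect_cache_dir ~/.claude/plugins/cache/acme-tools/formatter`. Passing the plugin's folder instead of the version folder works even when the version folder was removed.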

### Dependency errors

A plugin that declares dependencies can fail to install, or install and stay disabled, when a dependency can't be satisfied. Most messages reach you at install time or at load time:

* **During install**: the refusal comes back as the install's error message
* **When the plugin loads**: the `/plugin` **Errors** tab shows the problem

The table lists common messages and their fixes. It quotes load-time messages as `claude plugin list` prints them. To declare dependencies as an author, see [Plugin dependencies](/docs/en/plugins/dependencies).

| Message | Meaning | How to resolve |
| :- | :- | :- |
| `Dependency "<dep>" is not installed` | A declared dependency isn't installed. | Install it in your shell with `claude plugin install <dep>@<marketplace>`, or uninstall the plugin. If the dependency's marketplace isn't registered yet, add it and run `/reload-plugins` in your session, which installs that dependency if it can be resolved. |
| `"<name>@synced" is loaded from your claude.ai account but meets a marketplace dependency only for other claude.ai plugins`, inside the `is not installed` message | The dependency names a marketplace, and a plugin of that name is loaded from your claude.ai account. The plugin that declares the dependency doesn't load from claude.ai, so the claude.ai plugin doesn't satisfy the dependency. | In your shell, run `claude plugin install <dep>@<marketplace>` to install the dependency from its marketplace. The marketplace copy then loads instead of the claude.ai one. |
| `Dependency "<dep>" is disabled` | The dependency is installed but turned off. | Enable the dependency, or uninstall the plugin that needs it. |
| `Requires "<dep>" <range>, installed <version>` | The installed dependency's version is outside the plugin's declared range. | Update the dependency to a version in the range, or uninstall the plugin. |
| `<Plugin or Dependency> "<name>" has conflicting version requirements` | No version satisfies every range that pins it. The message lists the ranges. | Uninstall or update one of the conflicting plugins, or ask the upstream author to widen its constraint. |
| `... has version requirements too complex to intersect` or `has an invalid version requirement` | A range isn't valid semver, or the combined ranges can't be intersected. | Fix the invalid range or simplify long `\|\|` chains. |
| `... has no git tag satisfying <range>` | The dependency's repository has no `<name>--v*` tag in the range. | Check that the upstream tags releases with that convention, or relax the range. |
| `Dependency "<dep>" (required by <plugin>) is in marketplace "<marketplace>", which is not in the allowlist` | The dependency is in a different marketplace, and cross-marketplace resolution is off by default. | Install the dependency yourself at the same scope, in your shell with `claude plugin install <dep>@<marketplace>` plus the `--scope` you're installing the plugin at, then retry. |
| `... still unresolved: <names>` | The named dependencies aren't met. | Run `claude plugin list` in your shell and match each error to a row in this table. |
| `Dependencies are not installed while non-essential traffic is turned off.`, after the `still unresolved` list | [`CLAUDE_CODE_DISABLE_NONESSENTIAL_TRAFFIC`](/docs/en/env-vars#variables) is set, so the plugin update installed no dependencies. | In your shell, install each listed dependency with `claude plugin install <dep>@<marketplace>`. |

To read dependency errors programmatically, run `claude plugin list --json` in your shell. Plugins with problems carry an `errors` field with the messages and an `errorDetails` field with a `type` for each. The table's first three rows have the type `dependency-unsatisfied`, and the fourth has `dependency-version-unsatisfied`.
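
Two small helpers can narrow down a dependency problem. This is a minimal sketch, and both function names are hypothetical. The first matches text in the JSON output, so it assumes only the `type` values named above. The second lists the `<name>--v*` tags that the `has no git tag satisfying` row refers to.

```shell theme={null}
# Hypothetical helper: count dependency errors by their errorDetails type.
dependency_error_counts() {
  claude plugin list --json |
    grep -o '"type" *: *"dependency-[a-z-]*"' |
    cut -d'"' -f4 | sort | uniq -c
}

# Hypothetical helper: release_tags <git-url> <dependency-name>
# --refs hides peeled tag entries, and sed keeps only the tag name.
release_tags() {
  git ls-remote --tags --refs "$1" "$2--v*" | sed 's|.*refs/tags/||'
}
```

If `release_tags` prints nothing, the repository has no tags in that convention. If it prints tags, compare them with the range in the message.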

## Plugin installed but not working

The install succeeded, but the plugin's skills, hooks, or servers aren't doing anything. Start with [Plugin doesn't appear or its skills don't show up](#plugin-doesnt-appear-or-its-skills-dont-show-up), which tells you where Claude Code reports what it loaded, then match the message.

### Plugin doesn't appear or its skills don't show up

You installed a plugin and typed `/` expecting its skills, or asked Claude to use it, and nothing happened.

Check the plugin's state before changing anything:

**1. Confirm the plugin is installed and enabled**

Run `/plugin` and open **Installed**. Confirm the plugin is listed and enabled. `claude plugin list` in your shell prints the same list with each plugin's version, scope, and `Status: ✔ enabled`.

**2. Read the Errors tab**

Open the **Errors** tab in the same panel. Each entry pairs a message with a guidance line. Most messages in the rest of this section come from that tab.

**3. Reload if you installed during this session**

If the plugin is listed with no errors but you installed it during this session, run `/reload-plugins`. It prints `Reloaded:` with counts of plugins, skills, agents, hooks, and servers. When something failed to load, it adds `N errors during load. Run /plugin for details.`

If the plugin loads with no error and its skills still don't appear, the next step differs for your own plugin and for someone else's:

* **A plugin you're building**: see [Plugin loads but its skills are missing](#plugin-loads-but-its-skills-are-missing)
* **A plugin someone else published**: open **Installed** in `/plugin` and open the plugin's details pane, which lists what the plugin contains. A plugin that lists no skills there has none to offer when you type `/`

### `Run /reload-plugins to apply.`

The install summary in `/plugin` ended with `Run /reload-plugins to apply.` instead of `Plugin is now active.` A `Plugins changed. Run /reload-plugins to activate.` notice can appear at the same time.

The `/plugin` panel closes and Claude Code runs `/reload-plugins` for you, or queues it until the response that's streaming finishes.

Read what that reload prints:

* **`Reloaded:` with counts of plugins, skills, agents, hooks, and servers**: the plugin is now active. When something failed to load, the line adds `N errors during load. Run /plugin for details.`
* **`This reload changes MCP tools (...) — your next message will re-read the whole conversation instead of using the cache. Run /reload-plugins --force to apply.`**: the reload would add or remove a plugin MCP server, or the `LSP` tool, and invalidate your prompt cache. For the LSP case the line starts `This reload adds the LSP tool` or `This reload removes the LSP tool`. Run it with `--force` to activate the plugin anyway, or start a new session

Before v2.1.268, a plugin that didn't activate during the install stayed pending until you ran `/reload-plugins` yourself.

Before v2.1.246, the skills count in that summary included only a plugin's `commands/` entries, so a reload could load a plugin's `SKILL.md` skills and still report `0 skills`.

### A plugin doesn't update in the desktop app

If a plugin you installed from a marketplace stays at an old version in the desktop app and isn't [on your claude.ai account](/docs/en/plugins/loading#synced-plugins), update it from a terminal:

1. Open a terminal in the session's folder. For an [SSH session](/docs/en/desktop-ssh), open that terminal on the SSH host and another on your computer, since the plugin can be on either.
2. In each terminal, [install Claude Code](/docs/en/setup#install-claude-code) if the machine has no `claude` command. Run `claude plugin list` to find the plugin's name and scopes.
3. In each terminal whose list shows the plugin, update it once for each scope, as in `claude plugin update formatter@my-marketplace --scope project`.
4. Start a new session in the desktop app to load the new version.
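
Step 3 can be sketched as a loop. The `update_scopes` function name is hypothetical, and it assumes you pass only the scopes that `claude plugin list` shows for the plugin.

```shell theme={null}
# Hypothetical helper: update_scopes <name@marketplace> <scope>...
update_scopes() {
  plugin=$1
  shift
  # One update per scope. Assumption: each scope came from claude plugin list.
  for scope in "$@"; do
    claude plugin update "$plugin" --scope "$scope"
  done
}
```

For example, run `update_scopes formatter@my-marketplace user project` from the session's folder.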

For automatic updates in [local sessions](/docs/en/desktop#environment-configuration), check [which marketplaces and plugins auto-update](/docs/en/plugins/loading#which-marketplaces-and-plugins-auto-update). Settings errors stop auto-update in those sessions, so run [`claude doctor`](/docs/en/debug-your-config#check-resolved-settings) in a terminal in the session's folder to find them. After changing auto-update or settings, quit and reopen the desktop app.

### `The packages it lists are not installed` or `were not installed, because ...`

`/plugin` and `claude plugin list` show one of these notes on a plugin whose dependency install left no `node_modules` directory. The plugin loads, but the parts that need the missing packages may not work.

* **`are not installed`**: the install can run for this plugin but didn't finish, for example because it failed or timed out. To retry the install, run the `claude plugin update` command that the note gives, in your shell, or update the plugin from `/plugin`

  ```shell theme={null}
  claude plugin update formatter@my-marketplace
  ```

  If the retry fails, the output gives the cause. While `CLAUDE_CODE_DISABLE_NONESSENTIAL_TRAFFIC` is set, `claude plugin update` and `/plugin` skip the retry and report that the plugin is at its latest version.

* **`were not installed, because ...`**: the install can't run for this plugin, and the note names the reason, such as a Yarn, pnpm, or `bun.lockb` lockfile, or a lockfile whose package manager isn't installed on this computer. Updating the plugin doesn't install the packages while that reason stands. If the reason is the lockfile, the plugin's author has to replace it. If it's a missing package manager, install it, then update the plugin
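
If you're the plugin's author, a check like this sketch finds the lockfiles named above. The `find_blocking_lockfiles` function name is hypothetical. It assumes the standard Yarn and pnpm file names at the plugin's root, and the note can name reasons it doesn't cover.

```shell theme={null}
# Hypothetical helper: find_blocking_lockfiles <plugin-directory>
find_blocking_lockfiles() {
  # Assumption: lockfiles use their standard names and sit at the plugin's root.
  for lock in yarn.lock pnpm-lock.yaml bun.lockb; do
    if [ -f "$1/$lock" ]; then echo "$lock"; fi
  done
}
```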

### `Plugin "<name>" not cached at <path>`

If you see this line in the `/plugin` **Errors** tab, Claude Code found no usable copy of the plugin, for example because you cleared the plugin cache. Before v2.1.323, the line could also appear for a plugin that only a repository's settings enable and you haven't installed.

Install the plugin from your shell. If you opened a repository whose `.claude/settings.json` enables the plugin, run this command from the project folder, using the plugin's key from `enabledPlugins`, as [Enabled in project settings but not installed](/docs/en/plugins/loading#enabled-in-project-settings-but-not-installed) describes:

```shell theme={null}
claude plugin install <name>@<marketplace> --scope project
```

Otherwise, run this command. It re-downloads a plugin that has an install record but no install directory:

```shell theme={null}
claude plugin install <name>@<marketplace>
```

Then run `/reload-plugins` in your session. The **Errors** tab entry disappears and the plugin is listed under **Installed**.

### `installed_plugins.json holds a record under "<id>" that this version of Claude Code cannot read`

The message surfaces in these forms:

* **`claude plugin list`**: prints it as a `Note:`
* **`claude plugin install`, `uninstall`, and `update`**: refuse with `Plugin "<name>" was not installed:`, `Plugin "<name>" was not uninstalled:`, or `Plugin "<name>" was not updated:`, followed by the same text
* **`--json` on any of those three commands**: the result line carries the same `message` and `failureCode: "install_records_unreadable"`
* **Several such records**: the message reads `holds records under`
* **The whole file declares a format this version doesn't know**: the message reads `installed_plugins.json is in a format (version <N>) that this version of Claude Code does not know` instead

The named record in `installed_plugins.json` is valid JSON under a valid plugin id, but its fields don't parse for this version. Most likely another version of Claude Code wrote it, perhaps a newer one.

While the record is there, this version doesn't rewrite the file, so the record isn't lost.

Take the message's options in order:

1. Update Claude Code with `claude update`.
2. If you can't update, uninstall the named plugin with the version of Claude Code that wrote the record.
3. If neither helps, delete the record from `installed_plugins.json` by hand, then restart Claude Code or run `/reload-plugins`.
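
Before the hand edit in step 3, a backup lets you undo a mistake. This is a minimal sketch: the `backup_installed_list` function name and the backup's location in your home folder are assumptions, not Claude Code conventions.

```shell theme={null}
# Hypothetical helper: backup_installed_list [file]
backup_installed_list() {
  src=${1:-"$HOME/.claude/plugins/installed_plugins.json"}
  # Assumption: a timestamped copy in the home folder, outside the plugins folder.
  dest="$HOME/installed_plugins.json.$(date +%Y%m%d%H%M%S).bak"
  # -p keeps the mode and timestamps. Print the path only when the copy worked.
  cp -p "$src" "$dest" && echo "$dest"
}
```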

### `installed_plugins.json could not be read and was rebuilt`

`claude plugin list` prints this note, with the path of a kept file named `installed_plugins.unreadable.<date>.<hash>.kept`, for as long as that file sits beside `installed_plugins.json`.

An `installed_plugins.json` that isn't valid JSON, or isn't a list of plugins, can't say what you installed, so Claude Code rebuilt it and kept the old contents in the `.kept` file.

Open the `.kept` file to see what the old file recorded, and reinstall the plugins you're missing. Claude Code never reads the file back, and the file ages out on the [`cleanupPeriodDays`](/docs/en/settings-reference#cleanupperioddays) schedule.
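
Because the kept file may not be valid JSON, a text search can recover plugin ids where a JSON parser would stop. In this sketch, the `list_kept_plugins` function name is hypothetical, and it assumes the records are keyed by `name@marketplace` ids.

```shell theme={null}
# Hypothetical helper: list_kept_plugins <path-to-.kept-file>
list_kept_plugins() {
  # Assumption: each record's key looks like "name@marketplace":
  # Matching text also works on a truncated or malformed file.
  grep -o '"[^"@ ]*@[^"@ ]*" *:' "$1" | cut -d'"' -f2 | sort -u
}
```

Compare the output with `claude plugin list`, then run `claude plugin install <name>@<marketplace>` for each plugin you're missing.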

### `install records under names that no version of Claude Code can use were removed from installed_plugins.json`

`claude plugin list` prints this note, with the path of a copy named `installed_plugins.set-aside.<date>.<hash>.json`, for as long as that copy sits beside `installed_plugins.json`. The note ends `Nothing needs doing about these copies.`

A record in `installed_plugins.json` sat under a key that isn't a valid plugin id, so no version of Claude Code can use it. The rest of the file loads normally.

Claude Code copies the unusable records into the `.set-aside` file and drops them from the list. It never reads the copies back, and they age out on the [`cleanupPeriodDays`](/docs/en/settings-reference#cleanupperioddays) schedule.

### `does not load (...), so Claude Code ignores the whole file`

The command worked. The settings file the warning names has an error, so Claude Code ignores the whole file, including anything the command wrote there, until you fix it.

Fix the error the warning names. For a value Claude Code doesn't accept, [Fix a broken settings file](/docs/en/settings#fix-a-broken-settings-file) says how. Then run the command again if its change is no longer in the file.

The warning follows the success line of `claude plugin install`, `enable`, `disable`, or `claude plugin marketplace add` in your shell:

```text theme={null}
⚠ /home/user/.claude/settings.json does not load (its "permissions" is not valid), so Claude Code ignores the whole file, including anything this command wrote there. Fix the file, then run this command again if its change is missing. If a newer Claude Code wrote the file, update Claude Code instead.
```

The text in parentheses names the error:

* **`its "<key>" is not valid`**: the quoted setting holds a value Claude Code doesn't accept. Look up the setting in the [settings reference](/docs/en/settings-reference) for the values it takes. When more than one value fails, the text names the first setting and counts the others, as in `its "permissions" and 1 other value are not valid`.
* **`it is not a JSON object`**: the file's top level isn't a JSON object, such as a file whose top level is an array.

### `Disabled in ~/.claude/settings.json but still loads`

You set a plugin to `false` in `~/.claude/settings.json`, and its row in `claude plugin list` or `/plugin` shows this message followed by the source that enables it, such as `— project settings enable it, which overrides your user setting`. A `true` in that higher-precedence source is overriding your user setting.

To opt out of a project-enabled plugin on your machine, set the id to `false` in `.claude/settings.local.json`, which has higher precedence than the project file. For the other sources the message can name, see [Disabled in user settings but still loads](/docs/en/plugins/loading#disabled-in-user-settings-but-still-loads).
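
A minimal sketch of that opt-out, run from the project folder. The `opt_out` function name is hypothetical, and it assumes the id goes under the `enabledPlugins` key. It writes the file only when none exists, so it can't overwrite other local settings.

```shell theme={null}
# Hypothetical helper: opt_out <name@marketplace>
opt_out() {
  file=.claude/settings.local.json
  # Leave an existing file alone, since it may hold other settings.
  if [ -e "$file" ]; then
    echo "$file exists; add the entry by hand" >&2
    return 1
  fi
  mkdir -p .claude
  # Assumption: the id is a key under enabledPlugins.
  printf '{\n  "enabledPlugins": {\n    "%s": false\n  }\n}\n' "$1" > "$file"
}
```

For example, run `opt_out formatter@my-marketplace`.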

### `Plugin "<name>" is on in project settings but isn't installed here`

The **Errors** tab shows this line for a plugin your project's `.claude/settings.json` enables, with the guidance `Run claude plugin install <name>@<marketplace> --scope project to install it for this project`.

A repository's settings can enable a plugin for everyone who opens it, but they don't install it. When the plugin comes from an external source such as a GitHub repository or an npm package, Claude Code doesn't download it until you install it yourself. Run the command from the guidance line in your shell, then reload:

```shell theme={null}
claude plugin install <name>@<marketplace> --scope project
```

After you run `/reload-plugins` in your session, the **Errors** tab entry is gone and the plugin is listed under **Installed**.

If your organization pre-installs plugins for you, it does so through managed settings instead. See [Pre-install and require plugins](/docs/en/plugins/org#pre-install-and-require-plugins).

### A plugin stays installed after `plugin uninstall` on Windows

On Windows, you ran `claude plugin uninstall` at project or local scope and it reported success, but `claude plugin list` or `/plugin` still lists the plugin.

`installed_plugins.json` held two install records of the plugin for the project folder, each spelling the folder's path differently, and the uninstall removed only one of them. To check, run `claude plugin list --json` in your shell. The plugin's remaining row has a `projectPath` that spells the folder differently from where you ran the uninstall, such as `c:\work\app` for `C:\work\app`.
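
To see only the recorded paths, you can filter the JSON output. This sketch assumes a POSIX shell such as Git Bash, and the `list_project_paths` function name is hypothetical.

```shell theme={null}
# Hypothetical helper. Assumption: a POSIX shell such as Git Bash.
list_project_paths() {
  # Print each distinct projectPath value across all installed plugins.
  claude plugin list --json |
    grep -o '"projectPath" *: *"[^"]*"' |
    cut -d'"' -f4 | sort -u
}
```

JSON escapes backslashes, so `c:\work\app` appears as `c:\\work\\app`.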

Run the same uninstall command again, with the same `--scope`, from the same folder. The second run finds no record under its own spelling of the path, so it removes the one under the other spelling. For a project-scope install:

```shell theme={null}
claude plugin uninstall <name>@<marketplace> --scope project
```

Then run `claude plugin list --json` again to confirm that the row is gone.

Before v2.1.295, the second run failed with `Plugin "<name>" is not installed in project scope`. On those versions, run `claude update`, then run the uninstall again.

### A plugin installed from a git repository shows version `unknown`

`Version: unknown` in `claude plugin list` can mean Claude Code couldn't read the commit that it uses as the version of a git-sourced plugin. This applies whether the plugin has its own repository or sits inside a git-hosted marketplace.

Run these commands in your shell. Replace `formatter@my-marketplace` with the plugin's `name@marketplace` id from `claude plugin list`, and `my-marketplace` with the part after the `@`:

**1. Update Claude Code**

[Update Claude Code](/docs/en/setup#update-claude-code) to v2.1.302 or later, which clones in a format it can read the commit from:

```shell theme={null}
claude update
```

**2. Update the marketplace**

Update Claude Code's copy of the marketplace, which holds the commit for plugins inside the marketplace repository:

```shell theme={null}
claude plugin marketplace update my-marketplace
```

**3. Update the plugin**

Update the plugin to rewrite its recorded version:

```shell theme={null}
claude plugin update formatter@my-marketplace
```

**4. Check the version**

Check the `Version:` line for a value such as a [12-character commit ID](/docs/en/plugins/loading#how-claude-code-computes-the-version):

```shell theme={null}
claude plugin list
```

`claude plugin update` [changes one scope's block per run](/docs/en/plugins/cli-reference#which-scope-the-command-updates), so other blocks in the `claude plugin list` output can still show `unknown`. At project or local scope, run it from the folder of each project that uses the plugin.

For each block that still shows `unknown`, rerun the update with that block's `Scope:` value:

```shell theme={null}
claude plugin update formatter@my-marketplace --scope project
```

If the block still shows `unknown` after the rerun, see [Get more help](/docs/en/troubleshooting#get-more-help).

### `Couldn't load hooks from <path>` and hooks that don't fire

A plugin's hooks don't run, or one of them blocks an action. The **Errors** tab shows a load failure for the hooks, or they load and the transcript shows `<hook name> hook failed` notices or a blocking error. A hook can also load without error and never fire.

#### Hooks fail to load

The **Errors** tab or `claude plugin list` shows messages such as these:

* **`Couldn't load hooks from <path>`**, **`Failed to load hooks from <path>`**, or **`Hook load failed`**: fix the named problem, such as invalid JSON or a missing top-level `hooks` key. To catch a JSON syntax problem in `hooks/hooks.json` before you publish the plugin, run `claude plugin validate <plugin-directory>` in your shell
* **`hooks path not found: <path>`** or **`Path not found: <path> (hooks)`**: no file exists at `<path>`. Fix the path or add the file
* **`hooks path escapes plugin directory: <path>`**: see [Path escapes plugin directory](/docs/en/errors#path-escapes-plugin-directory)
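
For comparison, here is a minimal sketch of a `hooks/hooks.json` with the top-level `hooks` key in place. The plugin directory, the `Write|Edit` matcher, and `scripts/format.sh` are hypothetical placeholders, so check the nested layout against the [hooks reference](/docs/en/hooks).

```shell theme={null}
# Hypothetical plugin directory, created in a temporary location
plugin="$(mktemp -d)/my-plugin"
mkdir -p "$plugin/hooks"

# Event names nest under the top-level "hooks" key.
# The quoted 'EOF' keeps the shell from expanding ${CLAUDE_PLUGIN_ROOT}.
# The matcher and script name are placeholders.
cat > "$plugin/hooks/hooks.json" <<'EOF'
{
  "hooks": {
    "PostToolUse": [
      {
        "matcher": "Write|Edit",
        "hooks": [
          { "type": "command", "command": "\"${CLAUDE_PLUGIN_ROOT}\"/scripts/format.sh" }
        ]
      }
    ]
  }
}
EOF
cat "$plugin/hooks/hooks.json"
```

A file that starts directly with `"PostToolUse"` is valid JSON but lacks the top-level key.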

#### `hook failed` notices in the transcript

To see what went wrong, read the stderr under a `<hook name> hook failed` notice or after `hook error: Failed with non-blocking status code:`.

The following errors each have their own fix:

* **`/bin/sh: node: command not found`**: install Node.js or add it to the `PATH` of the terminal you start `claude` from
* **The plugin's path cut off at a space**: wrap the `${CLAUDE_PLUGIN_ROOT}` variable in double quotes in the hook's shell-form command, or use [exec form](/docs/en/hooks#exec-form-and-shell-form). To find the unquoted variable, run `claude plugin validate` on the plugin's directory and look for its [quoting warning](/docs/en/plugins/manifest-reference#quoting-and-path-separators)
* **`Failed to run: Plugin directory does not exist: <path>`**: see [`Plugin directory does not exist`](#plugin-directory-does-not-exist)

For any other error, capture the full stderr with [debug logging](/docs/en/hooks#debug-hooks).
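
You can reproduce the path that's cut off at a space without Claude Code. This sketch assumes `sh -c` stands in for how a shell-form command runs, and the `my plugin` directory and `format.sh` script are hypothetical.

```shell theme={null}
# Hypothetical plugin root with a space in its path
CLAUDE_PLUGIN_ROOT="$(mktemp -d)/my plugin"
export CLAUDE_PLUGIN_ROOT
mkdir -p "$CLAUDE_PLUGIN_ROOT/scripts"
echo 'echo ok' > "$CLAUDE_PLUGIN_ROOT/scripts/format.sh"

# Unquoted: the shell splits the path at the space and looks for ".../my"
unquoted_code=0
sh -c 'sh ${CLAUDE_PLUGIN_ROOT}/scripts/format.sh' || unquoted_code=$?
echo "unquoted exit code: $unquoted_code"

# Quoted: the path stays one argument, so the script runs
quoted_output=$(sh -c 'sh "${CLAUDE_PLUGIN_ROOT}"/scripts/format.sh')
echo "quoted output: $quoted_output"
```

Inside `hooks/hooks.json`, the double quotes need JSON escaping, as in `\"${CLAUDE_PLUGIN_ROOT}\"`.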

#### A plugin hook blocks a tool call or prompt

A hook that exits with code 2 [blocks the action it ran for](/docs/en/hooks#exit-code-2). When a plugin's hook blocks this way and its stderr is the blocking message, the error ends with `This hook comes from the <plugin> plugin.` so that you know which plugin to disable or fix. Before v2.1.281, the error didn't name the plugin.

If that message shows the plugin's path cut off at a space, apply the [unquoted `${CLAUDE_PLUGIN_ROOT}` fix](#hook-error-notices-in-the-transcript).
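
To see whether a hook blocks on purpose, run its script by hand and read the exit code and stderr. In this sketch, `guard.sh` is a hypothetical hook, and the JSON is an assumed, trimmed stand-in for the input a hook receives on stdin.

```shell theme={null}
dir=$(mktemp -d)

# Hypothetical hook: exit with code 2 when the input mentions "rm -rf"
cat > "$dir/guard.sh" <<'EOF'
if grep -q 'rm -rf'; then
  echo "Blocked: recursive delete" >&2
  exit 2
fi
exit 0
EOF

# Assumed sample input; real hook input carries more fields
input='{"tool_name":"Bash","tool_input":{"command":"rm -rf build"}}'

# Capture the message and the exit code
code=0
message=$(printf '%s\n' "$input" | sh "$dir/guard.sh" 2>&1) || code=$?
echo "exit code $code: $message"
```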

#### Hook loads but never fires

If a hook loads without error but never fires, first run `/plugin` in your session and open the plugin's details. A note there that begins `Its hooks.json hooks do not run` means another enabled plugin with the same name registered its hooks instead. [Hooks when two enabled plugins share a name](/docs/en/plugins/loading#hooks-when-two-enabled-plugins-share-a-name) says which copy that is and how to switch.

Otherwise, check the hook's definition and then watch it run:

**1. Check the event name**

Event names are case-sensitive, so confirm yours matches exactly, for example `PostToolUse`.

**2. Check the matcher**

For a tool event such as `PostToolUse`, confirm the hook's `matcher` matches the tool name.

**3. Trigger the event on purpose**

Turn on debug logging as [Debug hooks](/docs/en/hooks#debug-hooks) describes, then trigger the event. For a `PostToolUse` hook that matches file edits, ask Claude to edit a file.

**4. Read the debug log**

Open the [debug log](/docs/en/hooks#debug-hooks). A hook that ran shows up there with its exit code.
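
For a rough check of the matcher in step 2, you can test it against tool names in your shell. This sketch swaps in `grep -Ex`, a case-sensitive whole-line match, for a matcher that lists exact tool names separated by `|`, and `matches` is a hypothetical helper. It doesn't cover regular-expression matchers such as `Edit.*`, which Claude Code evaluates as unanchored JavaScript regular expressions.

```shell theme={null}
# Hypothetical helper: checks a |-separated list of exact tool names with a whole-line match
matches() {
  if printf '%s\n' "$2" | grep -Eqx "$1"; then
    echo "match"
  else
    echo "no match"
  fi
}

matches 'Write|Edit' Edit   # match
matches 'write|edit' Edit   # no match, because the case differs
matches 'Write|Edit' Bash   # no match, because the tool isn't listed
```

The debug log remains the authority on whether the hook ran.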

### `Plugin directory does not exist: <path>`

A plugin's hook fails with `Failed to run: Plugin directory does not exist` and doesn't run when the directory your session loaded the plugin's hooks from is gone from disk. [`Plugin directory not found at path: <path>`](#plugin-directory-not-found-at-path) is a different message, about a marketplace entry.

Run `/reload-plugins` at the Claude Code prompt first, even if the message says to reinstall.

The reload loads the plugin's hooks from its current directory. The failure is shown once per session for each hook event and command, so the hook going quiet doesn't confirm the fix. Read the reload's output instead:

* **`Reloaded:` with no errors line**: the plugin's hooks no longer point at the missing directory
* **`N errors during load. Run /plugin for details.`**: open the **Errors** tab in `/plugin` and follow this page's entry for the message it shows
* **A line that ends `Run /reload-plugins --force to apply.`**: nothing reloaded, and the hooks keep failing. Run `/reload-plugins --force` at the Claude Code prompt

### `Invalid MCP server config for "<server>"` and MCP servers that don't start

A plugin bundles an MCP server, and the **Errors** tab shows `Invalid MCP server config for "<server>": <error>`, or the server is listed but `/mcp` never shows it connected.

#### `Invalid MCP server config for "<server>": <error>`

What you fix depends on the error after the server name, for example:

* **`Missing environment variables: <names>`**: set those variables in the shell you start Claude Code from, then start a new session
* **`URL is unset or invalid`**: a `${user_config.*}` option that the URL uses isn't set. Run `/plugin configure <plugin>` to set it
* **`has an invalid MCP url`** or **`headersHelper for MCP server '<server>' references ${user_config.*}`**: the plugin's own configuration is at fault. Fix the `url` or `headersHelper` in your plugin's MCP configuration, or report it to the plugin's author if the plugin isn't yours. The `headersHelper` case has its own entry under [plugin command references user_config](/docs/en/errors#plugin-command-references-user-config)
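
For `Missing environment variables`, a variable that's set but not exported doesn't reach the `claude` process. A minimal sketch of a check, where `missing_env` and the `DEMO_*` names are hypothetical and stand in for the names in your message:

```shell theme={null}
# Hypothetical helper: print each name a child process can't see
missing_env() {
  for name in "$@"; do
    printenv "$name" > /dev/null || echo "$name"
  done
}

# Placeholder variables
export DEMO_API_URL=https://example.com   # exported, so child processes see it
DEMO_API_TOKEN=placeholder                # set in this shell only

missing_env DEMO_API_URL DEMO_API_TOKEN   # prints DEMO_API_TOKEN
```

`printenv` runs as a child process, so it sees the same exported variables that `claude` would.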

#### `Bundled MCP server "<name>" was not started: it needs configuration`

The plugin includes the server as an [MCPB bundle](/docs/en/plugins/components#include-a-packaged-mcpb-server) that declares `user_config`, and a required setting has no saved value yet or a saved value fails the bundle's own validation, so Claude Code skips starting the server. The rest of the plugin works.

For a plugin from a marketplace, select it on `/plugin`'s **Installed** tab and choose **Configure** to supply the values. After you save, `/plugin` closes and Claude Code reloads plugins as described under [Manage installed plugins](/docs/en/plugins/install#manage-installed-plugins). The server starts once that reload applies. Before v2.1.285, Claude Code skipped the server without showing this line.

#### Server is configured but never connects

Run `/mcp` to see the server's status. When the server is healthy, `/mcp` lists it as connected.

To read the error the server printed while starting, run `claude --debug` and open the log at `~/.claude/debug/<session-id>.txt`. The `--debug` flag doesn't print to the terminal.

> [!NOTE]
>
> When a connection to a [plugin's stdio server](/docs/en/mcp#plugin-provided-mcp-servers) failed less than 15 minutes before you ran `claude --debug`, Claude Code [doesn't start the server](/docs/en/errors#skipping-connection-recent-failure-cached). In the new session, select **Reconnect** from the server's menu in `/mcp` to start it, then open the log.

If a server entry in the plugin's `.mcp.json` fails the schema, Claude Code drops that server and records `Invalid MCP server config for <server> in <path>` in the debug log. To find the entry without loading the plugin, run `claude plugin validate` in your shell on the plugin directory, which reports it as an error.

Before v2.1.281, `claude plugin validate` didn't check `.mcp.json`.
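
If you don't know the session ID, you can search the most recently modified log instead. This sketch assumes the newest file belongs to the session you just ran, and `latest_log` is a hypothetical helper.

```shell theme={null}
# Hypothetical helper: print the most recently modified .txt file in a directory
latest_log() {
  ls -t "$1"/*.txt 2> /dev/null | head -n 1 || true
}

# Assumption: the newest log is from your last claude --debug session
log=$(latest_log "$HOME/.claude/debug")
if [ -n "$log" ]; then
  grep -n -i 'mcp' "$log" || echo "No lines mention MCP in $log"
else
  echo "No debug log found"
fi
```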

#### Server works with `--plugin-dir` but fails after install

You're the plugin's author, and the server starts when you load the plugin from its source directory with `--plugin-dir` but fails once the plugin is installed.

Claude Code copies an installed plugin into its cache, so a path that only works from the source directory breaks. Write paths inside the plugin with `${CLAUDE_PLUGIN_ROOT}`.
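
A minimal sketch of a plugin `.mcp.json` written that way, assuming a Node.js stdio server. The `my-server` name and `servers/index.js` path are hypothetical.

```shell theme={null}
plugin=$(mktemp -d)

# Hypothetical server name and script path.
# A path such as ./servers/index.js would depend on the working directory.
cat > "$plugin/.mcp.json" <<'EOF'
{
  "mcpServers": {
    "my-server": {
      "command": "node",
      "args": ["${CLAUDE_PLUGIN_ROOT}/servers/index.js"]
    }
  }
}
EOF

# List any string values that start with ./ or ../
grep -nE '"\.\.?/' "$plugin/.mcp.json" || echo "No relative paths found"
```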

For paths that reach outside the plugin directory, see [Files the plugin references outside its directory aren't found](#files-the-plugin-references-outside-its-directory-arent-found).

### Language server doesn't start, uses too much memory, or reports wrong diagnostics

You installed a [code intelligence plugin](/docs/en/plugins/code-intelligence) and Claude isn't seeing diagnostics, or the language server is using too much memory or reporting errors that aren't real.

#### Language server doesn't start

The plugin connects to a language server binary you install separately, and Claude Code spawns it by command name from your `PATH`.

The `/plugin` **Errors** tab shows the failure with its reason, such as `Executable not found in $PATH: "<binary>"`, and `claude --debug` logs it as `LSP server <name> failed to start: <reason>`.

Install the binary and confirm it's on the `PATH` of the terminal you start `claude` from, for example with `which typescript-language-server`. Then start a new session.
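
To check several servers at once, a sketch like this one works in a POSIX shell. `check_binary` is a hypothetical helper, and the two names are examples to replace with the binary your error names.

```shell theme={null}
# Hypothetical helper: report whether a command name resolves in this shell
check_binary() {
  if found=$(command -v "$1"); then
    echo "found: $found"
  else
    echo "missing: $1"
  fi
}

# Example names; use the binary from your own error message
for binary in typescript-language-server rust-analyzer; do
  check_binary "$binary"
done
```

`command -v` also reports aliases and shell functions, so confirm that the result is a file path.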

#### Language server uses too much memory

Language servers such as `rust-analyzer` and `pyright` index the whole project, so they can use a lot of memory on a large one. Disable the plugin with `/plugin disable <plugin>` in a session and rely on Claude's built-in search tools instead.

#### False positive diagnostics in a monorepo

A language server that isn't configured for the workspace can report unresolved imports for internal packages. There's nothing to fix on the Claude Code side, and the diagnostics don't stop Claude from editing code.

## Build a plugin

These entries cover the failures you hit while developing a plugin that you load with `--plugin-dir` or install from a local marketplace. For the checks to run after each change, see [Test and debug](/docs/en/plugins/create#test-and-debug).

Two failures that also reach a plugin's users have their entries under [Plugin installed but not working](#plugin-installed-but-not-working):

* **A hook that doesn't fire**: see [hooks that don't fire](#failed-to-load-hooks-from-and-hooks-that-dont-fire)
* **An MCP server that doesn't start**: see [MCP servers that don't start](#invalid-mcp-server-config-for-and-mcp-servers-that-dont-start)

### `commands path not found: <path>`

The **Errors** tab shows `commands path not found: <absolute path>` with the guidance `Check that the path in your manifest or marketplace config is correct`. The same message appears for `skills`, `agents`, and `hooks`.

Claude Code resolved a path from your `plugin.json` or marketplace entry against the plugin root and found nothing there. The path in the message is the absolute path it checked, so compare it with what's on disk. Fix the path or create the directory, then run `/reload-plugins`.

> [!NOTE]
>
> Before v2.1.299, this message could appear at startup on a row labeled with a tag such as `synced[0]`, which marks a plugin [synced from claude.ai](/docs/en/plugins/loading#synced-plugins). It appeared when another Claude Code session on your machine had updated the plugin moments before and moved its files. Restart Claude Code to load the plugin, and update to v2.1.299 or later to stop the message from appearing for this reason.

Paths in the manifest are relative to the plugin root and start with `./`. A path that resolves outside the plugin root is reported as `<component> path escapes plugin directory` instead and is dropped.
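
These path rules can be sketched as a quick local check. `check_component` is a hypothetical helper that flags any `..` segment rather than resolving it, so it only approximates what the loader does.

```shell theme={null}
# Hypothetical helper: check_component <plugin-root> <manifest-path>
check_component() {
  case "$2" in
    .. | ../* | */.. | */../*) echo "contains .." ;;
    . | ./*)
      # Resolve the path against the plugin root
      if [ -e "$1/$2" ]; then echo "ok"; else echo "not found"; fi ;;
    *) echo "must start with ./" ;;
  esac
}

# Placeholder plugin that has a commands/ directory only
root=$(mktemp -d)
mkdir "$root/commands"

check_component "$root" ./commands   # ok
check_component "$root" ./agents     # not found
check_component "$root" ../shared    # contains ..
```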

### `--plugin-dir` at a marketplace root doesn't load the plugins under `plugins/`

You started `claude --plugin-dir <path>` and see no error, but the plugin's skills, agents, and hooks aren't there.

`--plugin-dir` takes the plugin's root directory, the one that contains `.claude-plugin/plugin.json` and the component directories such as `skills/`. If you point it at a marketplace root instead, Claude Code doesn't read `marketplace.json`, so a plugin under `plugins/` doesn't load, and you see no error. Before v2.1.281, Claude Code loaded a marketplace root as one empty plugin named after that directory. Point the flag at the plugin directory itself:

```shell theme={null}
claude --plugin-dir ./my-marketplace/plugins/my-plugin
```

Then open **Installed** in `/plugin`, where the plugin's details pane lists its components.
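
If you aren't sure which directory to pass, list the ones that hold a plugin manifest. This sketch builds a placeholder marketplace, and `plugin_roots` is a hypothetical helper that assumes each plugin has a `.claude-plugin/plugin.json`.

```shell theme={null}
# Placeholder marketplace with one plugin under plugins/
root="$(mktemp -d)/my-marketplace"
mkdir -p "$root/.claude-plugin" "$root/plugins/my-plugin/.claude-plugin"
echo '{}' > "$root/.claude-plugin/marketplace.json"
echo '{}' > "$root/plugins/my-plugin/.claude-plugin/plugin.json"

# Hypothetical helper: print each directory that contains a plugin manifest
plugin_roots() {
  find "$1" -path '*/.claude-plugin/plugin.json' |
    sed 's#/\.claude-plugin/plugin\.json$##'
}

plugin_roots "$root"
```

Each line it prints is a candidate value for `--plugin-dir`.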

### Files the plugin references outside its directory aren't found

A plugin works from its source directory with `--plugin-dir` but fails after install, with errors about a path such as `../shared-utils`.

Claude Code copies an installed plugin into its cache and loads it from there, so a path that reaches outside the plugin's own directory points at nothing in the cache. Move the shared files inside the plugin directory, or reference them through a symlink inside it. For where the cache is and how paths resolve, see [Find plugins on disk](/docs/en/plugins/loading#find-plugins-on-disk).
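
This sketch shows why the path breaks and why moving the files fixes it. It uses `cp -R` as a stand-in for the cache copy, and the directory layout and `lib.sh` are hypothetical.

```shell theme={null}
# Hypothetical layout: shared-utils sits next to the plugin
work=$(mktemp -d)
mkdir -p "$work/src/my-plugin" "$work/src/shared-utils" "$work/cache"
echo 'echo shared' > "$work/src/shared-utils/lib.sh"

# Only the plugin directory is copied, so ../shared-utils points at nothing
cp -R "$work/src/my-plugin" "$work/cache/before"
outside=missing
if [ -e "$work/cache/before/../shared-utils/lib.sh" ]; then outside=found; fi

# Move the shared files inside the plugin, then copy again
mv "$work/src/shared-utils" "$work/src/my-plugin/shared-utils"
cp -R "$work/src/my-plugin" "$work/cache/after"
inside=missing
if [ -e "$work/cache/after/shared-utils/lib.sh" ]; then inside=found; fi

echo "outside: $outside, inside: $inside"   # outside: missing, inside: found
```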

### `${CLAUDE_PLUGIN_ROOT}` shows forward slashes on Windows

On Windows, a plugin hook that runs through Git Bash receives `${CLAUDE_PLUGIN_ROOT}` as `C:/Users/you/...` rather than `C:\Users\you\...`, and a script that expected backslashes breaks.

With Git Bash installed, a [shell-form hook](/docs/en/hooks#exec-form-and-shell-form) runs through Git Bash by default. For a hook that runs through Git Bash, Claude Code passes the path with forward slashes so that Bash doesn't read backslashes as escapes. Bash builtins, MSYS tools, and native Windows binaries all accept that form.

If your script needs backslashes, switch the hook to one of the forms that keep native paths, described under [exec form and shell form](/docs/en/hooks#exec-form-and-shell-form):

* An exec-form hook, which spawns the process directly with an `args` array
* A hook with `"shell": "powershell"`
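
A minimal sketch of the exec form, assuming the executable goes in `command` and its arguments go in `args`. The `node` command and `scripts/format.js` are hypothetical, so confirm the fields on the linked page.

```shell theme={null}
plugin=$(mktemp -d)
mkdir -p "$plugin/hooks"

# Assumed exec-form layout; the script name and matcher are placeholders
cat > "$plugin/hooks/hooks.json" <<'EOF'
{
  "hooks": {
    "PostToolUse": [
      {
        "matcher": "Write|Edit",
        "hooks": [
          {
            "type": "command",
            "command": "node",
            "args": ["${CLAUDE_PLUGIN_ROOT}/scripts/format.js"]
          }
        ]
      }
    ]
  }
}
EOF
cat "$plugin/hooks/hooks.json"
```

Because no shell parses the `args` array, the path doesn't need extra quoting.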

### Plugin loads but its skills are missing

Your plugin is listed under **Installed** with no errors, but its skills aren't offered when you type `/`.

Skills load from `skills/` at the plugin root and commands from `commands/` at the plugin root. Only `plugin.json` belongs inside `.claude-plugin/`, and a `skills/` directory inside `.claude-plugin/` isn't scanned. Move the directories to the plugin root and run `/reload-plugins`. Afterward, the plugin's details pane in `/plugin` lists the skills, and typing `/` offers them.

Each skill is a directory containing `SKILL.md`. A `skills` entry in the manifest that points at a `SKILL.md` file rather than its directory is reported as `path is a file; skills entries must be directories containing SKILL.md`.
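
A minimal sketch of the move, using a placeholder plugin with a hypothetical `hello` skill. It assumes the plugin root has no `skills/` or `commands/` directory yet.

```shell theme={null}
# Placeholder plugin with skills/ in the wrong place
plugin=$(mktemp -d)
mkdir -p "$plugin/.claude-plugin/skills/hello"
echo '{}' > "$plugin/.claude-plugin/plugin.json"
touch "$plugin/.claude-plugin/skills/hello/SKILL.md"

# Move misplaced component directories up to the plugin root
for dir in skills commands; do
  if [ -d "$plugin/.claude-plugin/$dir" ]; then
    mv "$plugin/.claude-plugin/$dir" "$plugin/$dir"
  fi
done

ls "$plugin/.claude-plugin"   # plugin.json
```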

### Skill loads but Claude never invokes the skill

Your plugin's skill runs when you type its `/<plugin>:<skill>` command, but Claude never invokes it in response to a plain request.

Check these causes in order:

* **The skill sets `disable-model-invocation: true`**: the field stops Claude from invoking the skill on its own, and the template skill in [Create your first plugin](/docs/en/plugins/create#create-your-first-plugin) sets it. Remove the line from a skill you want Claude to invoke. [Control who invokes a skill](/docs/en/skills#control-who-invokes-a-skill) covers the field
* **The description doesn't match how people ask**: work through the checks in [Skill not triggering](/docs/en/skills#skill-not-triggering)
* **The description is truncated**: when many skills are installed, Claude Code shortens descriptions to fit the listing's character budget, which can strip the keywords Claude needs to match a request. See [Skill descriptions are cut short](/docs/en/skills#skill-descriptions-are-cut-short)
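
For the first cause, you can list every skill that sets the field. This sketch uses two hypothetical skills, `manual` and `auto`, and assumes the field is written on a line of its own.

```shell theme={null}
# Placeholder plugin with two hypothetical skills
plugin=$(mktemp -d)
mkdir -p "$plugin/skills/manual" "$plugin/skills/auto"
printf '%s\n' '---' 'disable-model-invocation: true' '---' > "$plugin/skills/manual/SKILL.md"
printf '%s\n' '---' 'description: Example skill' '---' > "$plugin/skills/auto/SKILL.md"

# List the SKILL.md files that turn off model invocation
manual_only=$(find "$plugin/skills" -name SKILL.md \
  -exec grep -l '^disable-model-invocation: *true' {} + || true)
echo "$manual_only"
```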

To measure how often the skill triggers across realistic prompts rather than checking one at a time, write an eval case with a [`tool_used: Skill` grader](/docs/en/plugin-evals#create-your-first-eval-suite) and run it with `claude plugin eval` after each description change.

### `<directory> is not a plugin or skill folder` from `claude plugin eval init`

You ran `claude plugin eval init` from a directory that isn't a plugin's root, such as your home directory or the root of a repository that keeps the plugin in a subdirectory. `init` writes the suite under the working directory, so it stops instead of creating an `evals/` directory the plugin would never see.

Change to the plugin's root, the directory that holds `.claude-plugin/plugin.json` or the skill's `SKILL.md`, and run the command again. To scaffold the suite somewhere else on purpose, pass `--eval-dir`. See [Test plugins with evals](/docs/en/plugin-evals).

### The `userConfig` dialog never appears

Your plugin declares `userConfig` options, but no configuration dialog appears when you install it.

Whether the install asks for the values depends on where you run it:

* **`/plugin install <plugin>` in a session, or the Discover tab in `/plugin`**: the dialog opens when an option marked `required` has no `default` value and isn't set yet
* **The VS Code extension's Manage plugins dialog**: after you install the plugin, a form asks for unset options that are marked `required` and have no `default` value. To set the other options, [open the plugin's options form](/docs/en/plugins/install#configure-a-plugin-in-vs-code). Before v2.1.285, installing there showed no options form. On those versions, set the values from a terminal session with `/plugin configure <plugin>@<marketplace>`
* **`claude plugin install` in your shell**: doesn't prompt for `userConfig` values. It saves any `--config KEY=VALUE` values you pass. If options remain unset, it can print `N userConfig options not yet set — run /plugin configure <plugin>@<marketplace> in Claude Code, or pass --config KEY=VALUE.` When any option that line counts is required, `(M required)` follows `not yet set`.

#### Set the `userConfig` values

If you installed from the shell, pass the values with `--config`, one flag per option:

```shell theme={null}
claude plugin install my-plugin@my-marketplace --config api_url=https://example.com
```

When every option is set, the install output carries no `not yet set` line.

To open the dialog after the install instead, run `/plugin configure my-plugin@my-marketplace` in a session. From the shell, [`claude plugin configure`](/docs/en/plugins/cli-reference#plugin-configure) shows which options are still unset and saves values piped in on stdin. The shell command requires Claude Code v2.1.285 or later.

If you pass a `--config` key the manifest doesn't declare, the plugin still installs, and the command prints `⚠ Installed, but --config not applied: --config key "<key>" isn't declared in this plugin's userConfig.` followed by the keys the plugin does declare.

For a plugin that ships an [MCPB bundle file](/docs/en/plugins/components#include-a-packaged-mcpb-server) declaring `user_config` of its own, the message reads `isn't declared in this plugin's userConfig or by its bundled MCP servers.` instead, and the known keys include that server's keys, written `<server>.<key>`. A bundle the manifest references by URL isn't read at install time, so its keys aren't listed and the message says to configure it in `/plugin`. Setting `<server>.<key>` keys requires Claude Code v2.1.285 or later.

### `claude plugin validate` reports errors

You ran `claude plugin validate <path>`, or `/plugin validate <path>` in a session, and it printed `Found N errors` and `Validation failed`, then exited with code 1.

The validator reads the manifest at the path you give it: `.claude-plugin/plugin.json` for a plugin directory, `.claude-plugin/marketplace.json` for a marketplace directory, or both for a directory that holds both. For a marketplace, it prefixes problems in an entry's own manifest with the entry index, as `plugins[1] plugin.json → json: ...`. Before v2.1.289, Claude Code validated a directory that holds both as a marketplace alone.

This table lists some of the messages `claude plugin validate` prints, including `No frontmatter block found` and `Unknown field '<key>'`, two warnings that fail validation only with `--strict`:

| Message | Cause | Fix |
| :- | :- | :- |
| `File not found: <path>` | The path has no manifest, or doesn't exist. | Run the command against the plugin or marketplace root, the directory that contains `.claude-plugin/`. |
| `No manifest found in directory. Expected .claude-plugin/marketplace.json or .claude-plugin/plugin.json` | The directory has no `.claude-plugin/` manifest. | Create the manifest, or point at the right directory. |
| `Invalid JSON syntax: <parse error>` | The manifest, or `hooks/hooks.json`, isn't valid JSON. | Fix the JSON. Until you fix `hooks/hooks.json`, a session loads the plugin without the hooks in that file. |
| `Path not found: <path>. The runtime loader will report this as a load failure.` | A component path in the manifest doesn't exist. | Fix the path or create the directory. |
| `Path contains ".." which could be a path traversal attempt: <path>` | A component path escapes the plugin directory. | Use paths inside the plugin root. |
| `Path is a file; skills entries must be directories containing SKILL.md` | A `skills` entry points at `SKILL.md` instead of its directory. | Point at the parent directory, or `.` for a root-level `SKILL.md`. |
| `differ only by letter case or Unicode form` or `Windows can open this path as another file` | The path can open a different file depending on the operating system. | Change the name or path as the message says. |
| `No frontmatter block found` or `YAML frontmatter failed to parse: <error>` | A skill, agent, or command file has missing or invalid YAML frontmatter. | Add or fix the frontmatter between `---` delimiters. Reported when validating a plugin directory. |
| `Plugin name "<name>" is reserved: it passes as one of Anthropic's own` | The plugin's `name` is one of the [reserved names](/docs/en/plugins/manifest-reference#name). | Rename the plugin for what it does. |
| `Must be a version range such as ">=2.1.0"; got "<value>". It will be ignored at load time.` | Claude Code can't read the `claude-code` value under `engines` as a semver range. | Set the value to a range of Claude Code versions, such as `">=2.1.0"`. See the [`engines` field](/docs/en/plugins/manifest-reference#fields). |
| `Unknown field '<key>'` | The manifest has a field the schema doesn't define. | Remove it, or use the name the message suggests. Claude Code ignores unknown fields at load time. For `privacyPolicyUrl` and the other directory listing fields in `plugin.json`, see [Directory listing fields](/docs/en/plugins/manifest-reference#directory-listing-fields). |

Run the command again after each fix until it prints no errors.
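
For `No frontmatter block found`, a quick check can show which files lack the delimiters. `has_frontmatter` is a hypothetical helper that looks only for the `---` lines and doesn't parse the YAML, so it doesn't replace the validator.

```shell theme={null}
# Hypothetical helper: succeed when line 1 is --- and a second --- line exists
has_frontmatter() {
  [ "$(head -n 1 "$1")" = "---" ] && [ "$(grep -c '^---$' "$1")" -ge 2 ]
}

# Placeholder files, one with a frontmatter block and one without
dir=$(mktemp -d)
printf '%s\n' '---' 'description: Example' '---' 'Body' > "$dir/good.md"
printf '%s\n' 'Body only' > "$dir/bad.md"

for file in "$dir"/*.md; do
  has_frontmatter "$file" || echo "No frontmatter delimiters: $file"
done
```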

`plugin.json` fields are on the [manifest reference](/docs/en/plugins/manifest-reference), and marketplace-level messages are under [Marketplace validation errors](#marketplace-validation-errors).

### `Plugin <name> has conflicting manifests`

The plugin fails to load with `Plugin <name> has conflicting manifests: both plugin.json and marketplace entry specify components.`

The plugin has its own `plugin.json`, and its marketplace entry sets `strict: false` while also declaring any of `commands`, `agents`, `skills`, `hooks`, `outputStyles`, or `themes`. Remove those fields from the entry, or set `strict: true` in the entry so Claude Code appends them to `plugin.json`. See [Strict mode](/docs/en/plugins/marketplace-reference#strict-mode).
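
A minimal sketch of the second fix, applied to a single entry saved in its own file. The plugin name and the `./extra-skills` path are hypothetical, and the `sed` pattern assumes the spacing shown.

```shell theme={null}
dir=$(mktemp -d)

# Hypothetical entry that conflicts: strict is false and skills is declared
cat > "$dir/entry.json" <<'EOF'
{
  "name": "my-plugin",
  "source": "./plugins/my-plugin",
  "strict": false,
  "skills": ["./extra-skills"]
}
EOF

# Set strict to true so the entry's skills are appended to plugin.json
sed 's/"strict": false/"strict": true/' "$dir/entry.json" > "$dir/fixed.json"
cat "$dir/fixed.json"
```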

### `Warning: No commands found in plugin <name> custom directory`

When the plugin loads, the `claude --debug` log at `~/.claude/debug/<session-id>.txt` records `Warning: No commands found in plugin <name> custom directory: <path>. Expected .md files or SKILL.md in subdirectories.` Nothing appears in the session or the **Errors** tab.

The `commands` path in the manifest exists but holds no `.md` files and no `SKILL.md` in a subdirectory. Add the command files, or remove the path from the manifest.
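
Because the warning appears only in the debug log, a local check can be quicker. `has_commands` is a hypothetical helper that treats any `.md` file under the directory as a command, which only approximates the loader's rule.

```shell theme={null}
# Hypothetical helper: succeed when the directory holds any .md file
has_commands() {
  [ -n "$(find "$1" -type f -name '*.md')" ]
}

# Placeholder directory that holds a .txt file only
commands="$(mktemp -d)/commands"
mkdir "$commands"
touch "$commands/deploy.txt"

has_commands "$commands" || echo "No .md files in $commands"
```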

## Host a marketplace

You publish a marketplace and a user reports an error, or your own validation fails. These entries are for the marketplace owner.

### Plugins with relative paths fail in URL-based marketplaces

Users added your marketplace with an `https://example.com/marketplace.json` URL. Installs of plugins whose `source` is a relative path, such as `./plugins/my-plugin`, fail with `its marketplace entry path does not stay inside the marketplace directory`. Already-installed plugins fail to load with `Plugin source path refused`. Both messages have an [error reference entry](/docs/en/errors#marketplace-entry-path-does-not-stay-inside-the-marketplace-directory).

When a user adds a URL-based marketplace, Claude Code downloads only the `marketplace.json` file itself. It doesn't fetch plugin files by relative path from that server, so a relative path in an entry points at a directory that was never fetched. Give each entry a source Claude Code can fetch on its own, such as a GitHub repository:

```json theme={null}
{ "name": "my-plugin", "source": { "source": "github", "repo": "owner/repo" } }
```

Alternatively, host the marketplace in a git repository and tell users to add it with the repository URL. For a git source, Claude Code clones the whole repository, so relative paths resolve. Source types are on the [marketplace reference](/docs/en/plugins/marketplace-reference).
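
Before you publish `marketplace.json` at a URL, you can list the entries that still use a relative path. This sketch uses a trimmed placeholder file with hypothetical plugin names, and the pattern assumes each `source` key and its value share a line.

```shell theme={null}
# Trimmed placeholder file with one relative source and one GitHub source
file="$(mktemp -d)/marketplace.json"
cat > "$file" <<'EOF'
{
  "plugins": [
    { "name": "local-plugin", "source": "./plugins/local-plugin" },
    { "name": "my-plugin", "source": { "source": "github", "repo": "owner/repo" } }
  ]
}
EOF

# Print each line whose source is a relative path
grep -nE '"source": *"\./' "$file"
```

Each line it prints is an entry to switch to a source Claude Code can fetch on its own.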

### A root plugin's files from a git submodule are missing after install

Your plugin is at the marketplace root and runs or reads a file from a git submodule of the repository. After install, the submodule's directory is empty. Before v2.1.295, Claude Code fetched every submodule, so the directory was populated.

When Claude Code clones your marketplace, it fetches only the [submodules that hold plugin files](/docs/en/plugins/marketplace-reference#git-submodules-in-the-marketplace-repository). For a plugin at the root, it decides by reading the paths in the plugin's configuration and the text of the plugin's files. It can't see a path that a script builds while it runs.

Write a path into the submodule out in full where Claude Code can read it, such as `${CLAUDE_PLUGIN_ROOT}/vendor/tool/run.sh` in a hook command. Claude Code then fetches every submodule in the repository for that plugin.
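
This sketch shows the difference between a path built at run time and one written out in full. It uses a plain text search as a stand-in for how Claude Code reads the plugin's files, and both script names are hypothetical.

```shell theme={null}
plugin=$(mktemp -d)

# Hypothetical script that assembles the path while it runs
cat > "$plugin/built.sh" <<'EOF'
dir=vendor
name=tool
sh "${CLAUDE_PLUGIN_ROOT}/$dir/$name/run.sh"
EOF

# Hypothetical script that writes the path out in full
cat > "$plugin/literal.sh" <<'EOF'
sh "${CLAUDE_PLUGIN_ROOT}/vendor/tool/run.sh"
EOF

# A text search finds the submodule path in the second script only
visible=$(cd "$plugin" && grep -lF 'vendor/tool' ./*.sh)
echo "$visible"   # ./literal.sh
```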

### Marketplace validation errors

You ran `claude plugin validate .` from your marketplace directory and it reported errors or warnings on the marketplace file itself.

`claude plugin validate` also validates each entry whose `source` is a local path and warns when the entry's `version` disagrees with the plugin's own manifest.

The table lists the marketplace-level messages. Entry-level messages are the plugin messages under [`claude plugin validate` reports errors](#claude-plugin-validate-reports-errors), prefixed with `plugins[N] plugin.json →`.

| Message | Kind | Fix |
| :- | :- | :- |
| `Duplicate plugin name "<name>" found in marketplace` | Error | Give each plugin a unique `name`. |
| `Path contains "..": <path>` under `plugins[N].source` | Error | Use paths relative to the marketplace root without `..` segments. |
| `Marketplace name cannot contain control or bidirectional-formatting characters` | Error | Remove the character, such as an escape or a newline, from the marketplace `name`. |
| `Plugin name cannot contain control or bidirectional-formatting characters` | Error | Remove the character from the plugin `name`. |
| `Claude Code cannot install plugins from marketplace "<name>". Each part of a plugin id (plugin@marketplace) may use only the letters a-z and A-Z, digits, ".", "_" and "-", and must start with a letter or digit. Change the marketplace's "name".` | Error | Rename the marketplace to fit the rule the message states. |
| `Claude Code cannot install plugin "<name>". Each part of a plugin id (plugin@marketplace) may use only the letters a-z and A-Z, digits, ".", "_" and "-", and must start with a letter or digit. Change this entry's "name".` | Error | Rename the entry to fit the rule the message states. |
| `Marketplace has no plugins defined` | Warning | Add at least one entry to `plugins`. |
| `No marketplace description provided` | Warning | Add a top-level `description`. |
| `Plugin name "<name>" is not kebab-case` under `plugins[N] plugin.json → name` | Warning | Rename to lowercase letters, digits, and hyphens; the claude.ai marketplace sync requires that form. |
| `Entry declares version "<a>" but <path>/plugin.json says "<b>"` | Warning | Update the entry to match `plugin.json`, which is authoritative at install time. |
| `Marketplace name "<name>" is reserved in Claude Desktop` | Warning | Rename the marketplace. Claude Desktop's managed marketplace sync rejects `org`, `org-provisioned`, and `unknown` in any casing. |
| `Marketplace name "<name>" is not accepted by Claude Desktop` or `Plugin name "<name>" is not accepted by Claude Desktop` | Warning | Rename to at most 128 characters of letters, digits, `.`, `_`, and `-`, starting with a letter or digit. |

Before v2.1.247, a marketplace name containing control or bidirectional-formatting characters was reported only as `Marketplace name impersonates an official Anthropic/Claude marketplace`.
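
The character, length, and kebab-case rules for plugin names in the table can be sketched as one check. `check_name` is a hypothetical helper built from the table's wording, and it doesn't cover duplicate names, reserved names, or names that contain a newline.

```shell theme={null}
# Hypothetical helper: report the first naming rule a plugin name breaks
check_name() {
  if ! printf '%s\n' "$1" | LC_ALL=C grep -Eqx '[A-Za-z0-9][A-Za-z0-9._-]*'; then
    echo "error: not a valid plugin id part"
  elif [ "${#1}" -gt 128 ]; then
    echo "warning: longer than 128 characters"
  elif ! printf '%s\n' "$1" | LC_ALL=C grep -Eqx '[a-z0-9-]+'; then
    echo "warning: not kebab-case"
  else
    echo "ok"
  fi
}

check_name my-plugin   # ok
check_name My_Plugin   # warning: not kebab-case
check_name -plugin     # error: not a valid plugin id part
```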

## Blocked by your organization

Your organization deploys managed settings that restrict plugins, and a command was refused with a policy message. These entries name the setting behind each refusal so you know what to ask your administrator for. For the admin side, see [Manage plugins for your organization](/docs/en/plugins/org).

### `Marketplace source '<source>' is blocked by enterprise policy`

You ran `/plugin marketplace add`, a marketplace `update`, or an install, and Claude Code refused with this line.

Your administrator set `blockedMarketplaces` or `strictKnownMarketplaces` in managed settings, and this source isn't permitted. Ask your administrator to allow the source, or add one of the allowed sources the message lists.

Match the rest of the message to see what kind of policy blocked the source:

* **`Allowed sources: <list>`**: the block comes from the `strictKnownMarketplaces` allowlist rather than the `blockedMarketplaces` blocklist
* **`No external marketplaces are allowed.`**: the `strictKnownMarketplaces` allowlist is empty
* **A `Tip:` that the shorthand assumes github.com**: the allowlist permits a git host by hostname, and the `owner/repo` shorthand you passed points at github.com. If the repository lives on your internal host, add it again with its full URL, such as `git@git.example.com:owner/repo.git`

A marketplace you added before the policy became more restrictive stops refreshing too, because the policy applies on every refresh.

### `Marketplace "<name>" is not in the allowed marketplace list`

The **Errors** tab shows this line, or `Marketplace "<name>" is blocked by enterprise policy`, for a marketplace you already have registered.

The same managed settings that block a [marketplace source](#marketplace-source-is-blocked-by-enterprise-policy) apply at load time. Either `strictKnownMarketplaces` doesn't include this marketplace or `blockedMarketplaces` names it, so Claude Code didn't load one or more of its plugins. For the allowlist variant, the guidance line shows the allowed sources, or `Contact your administrator to configure allowed marketplace sources`. For the blocklist variant, it reads `This marketplace source is explicitly blocked by your administrator`. In both cases, ask your administrator to allow the marketplace.

### `Plugin "<name>" is blocked by your organization's policy and cannot be installed`

An install was refused with this line, or an enable was refused with the same line ending `cannot be enabled`. An install or update can also be refused with a line that names the reason:

* `Plugin "<name>" is from marketplace "<marketplace>", which is blocked by your organization's policy`
* `Plugin "<name>" depends on "<dep>", which is blocked by your organization's policy`

Managed settings block this plugin, its marketplace, or a dependency it needs. Ask your administrator which entry applies.

When you install from `/plugin`, the message can take other forms that also call for your administrator, such as:

* `Plugin "<name>" is blocked by your organization's policy and can't be installed`
* `Can't install "<name>": dependency "<dep>" is blocked by your organization's policy`
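
These messages trace back to three possible causes: the plugin, its marketplace, or a dependency. The following sketch checks each one to list every cause that applies. The `find_blockers` helper, the catalog layout, and the plugin and marketplace names are hypothetical.

```python
def find_blockers(name, catalog, blocked_plugins, blocked_marketplaces):
    """List (kind, name) pairs that block `name` (hypothetical helper)."""
    blockers = []
    entry = catalog[name]
    if name in blocked_plugins:
        blockers.append(("plugin", name))
    if entry["marketplace"] in blocked_marketplaces:
        blockers.append(("marketplace", entry["marketplace"]))
    for dep in entry["dependencies"]:
        if dep in blocked_plugins:
            blockers.append(("dependency", dep))
    return blockers


# Hypothetical catalog layout and names.
catalog = {
    "deploy": {"marketplace": "internal", "dependencies": ["auth"]},
    "auth": {"marketplace": "internal", "dependencies": []},
}

print(find_blockers("deploy", catalog, {"auth"}, set()))
# [('dependency', 'auth')]
```

Here `deploy` itself is allowed, and the entry to raise with your administrator is the one for `auth`.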

### `--plugin-dir is disabled by your organization's managed settings (disableSideloadFlags)`

You started `claude` with `--plugin-dir`, `--plugin-url`, `--agents`, or `--mcp-config`, and Claude Code exited with this message plus the line `Plugins, custom agents, and MCP servers can only be loaded from sources your administrator has approved.`

Your administrator set `disableSideloadFlags` in managed settings, which turns off the flags that load plugins, agents, and servers from arbitrary paths. Load the plugin from an approved marketplace instead, or ask your administrator to remove the setting. If you see the message in Xcode, for either `--mcp-config` or `--plugin-dir`, ask your administrator to [allow Xcode's MCP server](/docs/en/settings-reference#allowedmcpconfigflagservers).
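
If an alias or wrapper script launches `claude` for you, it may not be obvious which flag triggered the message. This minimal sketch scans a command line for the four flags. The `sideload_flags` helper and the example paths are hypothetical.

```python
import shlex

# The flags that disableSideloadFlags turns off
SIDELOAD_FLAGS = {"--plugin-dir", "--plugin-url", "--agents", "--mcp-config"}


def sideload_flags(command: str) -> list:
    """Return the blocked flags in `command`, in order (hypothetical helper)."""
    found = []
    for token in shlex.split(command):
        if token in SIDELOAD_FLAGS and token not in found:
            found.append(token)
    return found


# Hypothetical file and directory names.
command = "claude --mcp-config servers.json --plugin-dir ./my-plugin"
print(sideload_flags(command))  # ['--mcp-config', '--plugin-dir']
```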

A related message in the `/plugin` **Errors** tab is `--plugin-dir copy of "<name>" ignored: plugin is locked by managed settings`. Managed settings enable or disable that plugin by name, and Claude Code ignores your `--plugin-dir` copy of it so the flag can't override the policy.

### `Plugins from ~/.claude/skills/ are blocked by your organization's managed settings`

You ran `claude plugin init` or `claude plugin enable`, and it stopped with this line. The message names `strictKnownMarketplaces or blockedMarketplaces` and asks your administrator to add `{"source":"skills-dir"}` to `strictKnownMarketplaces` or remove it from `blockedMarketplaces`.

The `skills-dir` source stands for plugins Claude Code loads from your `~/.claude/skills/` directory. Ask your administrator to make the change the message names.
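
For administrators, the change the message names can be sketched as an edit to the parsed managed settings. This is a minimal sketch, assuming both settings are JSON arrays of source objects. The `allow_skills_dir` helper is hypothetical.

```python
import copy
import json

SKILLS_DIR = {"source": "skills-dir"}


def allow_skills_dir(settings: dict) -> dict:
    """Return a copy that permits the skills-dir source (hypothetical helper)."""
    updated = copy.deepcopy(settings)
    # Assumption: both settings are arrays of source objects.
    allowed = updated.get("strictKnownMarketplaces")
    # Extend an existing allowlist, but never create one.
    if allowed is not None and SKILLS_DIR not in allowed:
        allowed.append(dict(SKILLS_DIR))
    # Drop the entry from the blocklist if it's there.
    if "blockedMarketplaces" in updated:
        updated["blockedMarketplaces"] = [
            entry for entry in updated["blockedMarketplaces"] if entry != SKILLS_DIR
        ]
    return updated


print(json.dumps(allow_skills_dir({"strictKnownMarketplaces": []})))
# {"strictKnownMarketplaces": [{"source": "skills-dir"}]}
```

The sketch leaves a missing allowlist alone, because a new `strictKnownMarketplaces` containing only `skills-dir` would exclude every other source.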

### `Command-sourced plugins are disabled by your organization's managed settings`

You installed or updated a plugin with a `command` source, and it stopped with this line and `The plugin was not installed or updated and its command was not run.`

Your administrator set `disableCommandPluginSources`, so Claude Code refuses to run the marketplace-declared command that produces the plugin. Setting `allowManagedHooksOnly` alone has the same effect when `disableCommandPluginSources` is unset. Ask your administrator whether the plugin can be published from a source type the policy allows.
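
The interaction between the two settings can be sketched as a fallback. The `command_sources_disabled` helper is hypothetical. The sketch assumes both settings are booleans and that an explicit `false` for `disableCommandPluginSources` takes priority over `allowManagedHooksOnly`.

```python
def command_sources_disabled(settings: dict) -> bool:
    """Report whether `command` sources are refused (hypothetical helper)."""
    explicit = settings.get("disableCommandPluginSources")
    # Assumption: any explicit value wins, including False.
    if explicit is not None:
        return bool(explicit)
    # When the setting is unset, allowManagedHooksOnly decides.
    return bool(settings.get("allowManagedHooksOnly", False))


print(command_sources_disabled({}))  # False
print(command_sources_disabled({"disableCommandPluginSources": True}))  # True
print(command_sources_disabled({"allowManagedHooksOnly": True}))  # True
```

The last case explains why the message can appear even when the managed settings never mention `disableCommandPluginSources`.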

### `Marketplace '<name>' is seed-managed`

You ran `claude plugin marketplace update <name>`, and it failed with `Marketplace '<name>' is seed-managed (<dir>)` and a hint to ask your admin.

An operator pre-populated this marketplace through `CLAUDE_CODE_PLUGIN_SEED_DIR`, and Claude Code treats a seed-managed marketplace as read-only. A bulk `marketplace update` doesn't fail on it: the command skips this marketplace and updates the others.
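
The difference between a named update and a bulk update can be modeled in a few lines. This is a minimal sketch, assuming you already know which marketplaces came from the seed directory. The `plan_update` helper, the exception type, and the marketplace names are hypothetical.

```python
def plan_update(registered, seeded, name=None):
    """Return the marketplaces an update would refresh (hypothetical helper)."""
    if name is None:
        # Bulk update: skip seed-managed marketplaces, refresh the rest
        return [m for m in registered if m not in seeded]
    if name in seeded:
        # Named update: a seed-managed marketplace is read-only, so this fails
        raise PermissionError(f"{name} is seed-managed")
    return [name]


# Assumption: hypothetical names; "base" came from the seed directory.
registered = ["base", "team-tools"]
seeded = {"base"}

print(plan_update(registered, seeded))  # ['team-tools']
```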

To change the marketplace's content, ask the person who maintains the seed image to update it. For the procedure, see [Seed containers and CI](/docs/en/plugins/org#seed-containers-and-ci).

## Next steps

* [Plugin loading reference](/docs/en/plugins/loading): why scopes, the cache, and precedence behave the way they do
* [Plugin commands reference](/docs/en/plugins/cli-reference): flags, defaults, output, and exit codes for the `claude plugin` commands
* [Install and manage plugins](/docs/en/plugins/install): the install steps from the start
* [Manage plugins for your organization](/docs/en/plugins/org#troubleshoot-policy): policy-side troubleshooting for administrators